---
title: Enterprise Frontier Safeguards
url: https://platform.claude.com/docs/en/manage-claude/enterprise-frontier-safeguards/overview
description: Zero Data Retention (ZDR) for eligible organizations that use Claude's most capable models, with Sealed Safety Data in your own cloud account.
---

<Warning>
  Enterprise Frontier Safeguards is in beta. It’s available under the terms of your agreement with Anthropic, such as the Internal use only terms, the [Commercial Terms of Service](https://www.anthropic.com/legal/commercial-terms), and the [Service Specific Terms](https://www.anthropic.com/legal/service-specific-terms).
</Warning>

Enterprise Frontier Safeguards (EFS) is [Zero Data Retention (ZDR)](https://platform.claude.com/docs/en/manage-claude/api-and-data-retention) for eligible organizations that use [Claude’s most capable models](https://platform.claude.com/docs/en/manage-claude/api-and-data-retention#model-specific-data-retention-requirements), such as Claude Fable 5.2. Anthropic doesn’t retain your prompts and responses. [Sealed Safety Data](https://platform.claude.com/docs/en/manage-claude/enterprise-frontier-safeguards/faq#glossary) is written to storage that you own. EFS requires your own bucket. A workspace on [Anthropic-managed storage](https://platform.claude.com/docs/en/manage-claude/enterprise-frontier-safeguards/faq#glossary) isn’t on EFS, because Anthropic stores encrypted copies of that workspace’s prompts and responses.

Use EFS when you want Claude’s most capable models but need to keep your Sealed Safety Data in your own cloud account. With EFS, people at your organization, not reviewers at Anthropic, review [Safety Cases](https://platform.claude.com/docs/en/manage-claude/enterprise-frontier-safeguards/flagged-cases). EFS includes both of the following:

* [Customer-owned storage](https://platform.claude.com/docs/en/manage-claude/enterprise-frontier-safeguards/customer-owned-storage): A bucket that receives your Sealed Safety Data (prompts, responses, and model reasoning, encrypted in Anthropic’s format). Your team can’t read Sealed Safety Data, even in your own bucket.
* [Your team reviews Safety Cases](https://platform.claude.com/docs/en/manage-claude/enterprise-frontier-safeguards/flagged-cases): Anthropic Human Review is always off, so your own team reviews flagged cases that automated safety monitoring finds.

<Frame>
  ![EFS, Anthropic managed, and Legacy ZDR compared. Enterprise Data Controls covers review and the key on Anthropic managed.](https://platform.claude.com/docs/images/efs-how-it-works-enterprise-data-controls.svg)

  | | Enterprise Frontier Safeguards (ZDR) | Anthropic managed (Default) | Legacy ZDR |
  | --- | --- | --- | --- |
  | Models | Claude's most capable models | Claude's most capable models | Limited model and capability access |
  | Checked by | Automated safety monitoring, run by Anthropic | Automated safety monitoring, run by Anthropic | No automated safety monitoring |
  | Sealed Safety Data stored in | Your bucket, in your cloud account | Anthropic-managed storage | Not retained |
  | Who reviews Safety Cases | Your team | A small, specialized team at Anthropic or your team (Enterprise Data Controls) | |
  | Encrypted using | Your key (recommended) or Anthropic-managed key | Anthropic-managed key or your key (Enterprise Data Controls) | |
</Frame>

Claude Opus 5.6 requires 30-day data retention unless your organization qualifies to use it with ZDR. If you’re eligible for EFS, you can use EFS for this model. If you have a [Legacy ZDR arrangement](https://platform.claude.com/docs/en/manage-claude/api-and-data-retention#zero-data-retention-zdr-scope), you might not need EFS for it. Check whether you can [use Claude Opus 5.6 under Legacy ZDR](https://platform.claude.com/docs/en/manage-claude/api-and-data-retention#legacy-zdr-eligibility).

Amazon Bedrock differs. There, EFS might not write Claude Opus 5.6 data to your bucket, and eligible customers can [qualify for ZDR on this model without a bucket](https://platform.claude.com/docs/en/build-with-claude/claude-on-amazon-bedrock-legacy#data-retention).

Claude Models on Google Cloud (Google managed) also differs. There, EFS might not write Claude Opus 5.6 data to your bucket, and [eligible customers](https://platform.claude.com/docs/en/manage-claude/api-and-data-retention#legacy-zdr-eligibility) can qualify for ZDR on this model without a bucket. Even if you have a bucket, ask your Anthropic account team to confirm ZDR for this model before you rely on it.

Anthropic doesn’t charge for EFS, and EFS doesn’t change model behavior, API pricing, or rate limits. Your cloud provider bills you for your storage as usual, including reads, writes, and data egress.

EFS covers Messages API requests in a workspace configured for EFS, regardless of model. It does not cover data that Claude Platform features store for their own use, even within a Messages API request. Examples include code execution containers, Files API uploads, Batch API results, and Claude Managed Agents sessions. See [Data and retention](https://platform.claude.com/docs/en/manage-claude/enterprise-frontier-safeguards/faq#data-and-retention) in the FAQ.

<Warning>
  EFS is not a [HIPAA-eligible service](https://platform.claude.com/docs/en/manage-claude/api-and-data-retention#hipaa-readiness) and is not covered under your Business Associate Agreement (BAA). Do not send protected health information (PHI) to a workspace that uses EFS.
</Warning>
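
One way to apply the coverage limits and the PHI restriction is a check in your own application before a request goes to an EFS workspace. The following is a minimal sketch. `PlannedRequest`, `check_efs_request`, and the feature labels are hypothetical names, not API identifiers. It assumes your application already knows which features a request uses and whether it contains PHI.

```python
from dataclasses import dataclass

# Hypothetical labels for the example features whose stored data EFS does not
# cover. These are not API identifiers, and the list is not exhaustive.
NOT_COVERED_BY_EFS = frozenset(
    {"code_execution", "files_api", "batch_api", "managed_agents"}
)


@dataclass(frozen=True)
class PlannedRequest:
    """Hypothetical description of a request your application is about to send."""

    features: frozenset[str] = frozenset()
    # Assumption: your own data classification sets this flag.
    contains_phi: bool = False


def check_efs_request(request: PlannedRequest) -> list[str]:
    """Reject PHI and return the features that store data outside EFS."""
    if request.contains_phi:
        raise ValueError("Do not send PHI to a workspace that uses EFS.")
    return sorted(request.features & NOT_COVERED_BY_EFS)


planned = PlannedRequest(features=frozenset({"files_api", "code_execution"}))
print(check_efs_request(planned))  # ['code_execution', 'files_api']
```

The sketch treats PHI as a hard failure but only reports uncovered features, so your team can decide whether to allow them.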

## Get access

On Claude Platform, accepting the terms gives EFS access only to organizations that [don’t process protected health information (PHI)](https://platform.claude.com/docs/en/manage-claude/enterprise-frontier-safeguards/setup-console#phi). A Business Associate Agreement (BAA) with Anthropic doesn’t change that requirement. If you have a BAA with Anthropic, EFS is not currently available on Claude Models on Google Cloud (Google managed) or Amazon Bedrock.

If your company has both a BAA with Anthropic and Legacy ZDR, [use EFS in a new organization](https://platform.claude.com/docs/en/manage-claude/enterprise-frontier-safeguards/setup-console#baa). Don’t confirm that your current organization is free of PHI, either in the Verification Portal or through your account team.

To get EFS for your organization’s own use, follow these steps:

1. If the [Programs](https://platform.claude.com/settings/programs) page in the Claude Console doesn’t show **Enterprise Frontier Safeguards**, [apply for Enterprise Frontier Safeguards](https://platform.claude.com/docs/en/manage-claude/enterprise-frontier-safeguards/apply).
2. Once Anthropic confirms that your organization is eligible, an Organization Admin accepts the terms from the [Programs](https://platform.claude.com/settings/programs) page in the Claude Console.
3. To set up EFS, follow the [EFS setup guide for your platform](https://platform.claude.com/docs/en/manage-claude/enterprise-frontier-safeguards/setup-console).

On [Claude Models on Google Cloud (Google managed)](https://platform.claude.com/docs/en/manage-claude/enterprise-frontier-safeguards/setup-google-cloud-agent-platform), you get access through your Anthropic account team.

On Amazon Bedrock, you get access through AWS. See [Enterprise Frontier Safeguards on Amazon Bedrock](https://platform.claude.com/docs/en/manage-claude/enterprise-frontier-safeguards/setup-amazon-bedrock).
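
The access rules in this section can be sketched as a single decision function. `Platform` and `next_step` are hypothetical names, and the order of the checks (in particular, testing for a BAA plus Legacy ZDR before testing for PHI) is an assumption. The sketch only summarizes this page and doesn’t determine your eligibility.

```python
from enum import Enum


class Platform(Enum):
    """Hypothetical labels for the platforms described in this section."""

    CLAUDE_PLATFORM = "Claude Platform"
    GOOGLE_CLOUD = "Claude Models on Google Cloud (Google managed)"
    BEDROCK = "Amazon Bedrock"


def next_step(
    platform: Platform,
    *,
    has_baa: bool,
    has_legacy_zdr: bool,
    processes_phi: bool,
) -> str:
    """Return a short summary of how to start getting EFS access."""
    if platform is not Platform.CLAUDE_PLATFORM:
        # With a BAA, EFS is not currently available on either cloud platform.
        if has_baa:
            return "not currently available"
        if platform is Platform.GOOGLE_CLOUD:
            return "contact your Anthropic account team"
        return "get access through AWS"

    # Assumption: the BAA plus Legacy ZDR case is checked before the PHI case.
    if has_baa and has_legacy_zdr:
        return "use EFS in a new organization"
    # A BAA alone does not lift the PHI restriction.
    if processes_phi:
        return "not available to organizations that process PHI"
    return "apply if needed, accept the terms, then follow the setup guide"


print(
    next_step(
        Platform.CLAUDE_PLATFORM,
        has_baa=True,
        has_legacy_zdr=True,
        processes_phi=True,
    )
)  # use EFS in a new organization
```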

To offer EFS to your own customers, start with [Offer Enterprise Frontier Safeguards to your customers](https://platform.claude.com/docs/en/manage-claude/enterprise-frontier-safeguards/platforms).

## On Claude Platform, EFS applies to a whole workspace

Once EFS takes effect for a workspace, it applies to every request to every model in that workspace, including models that don’t require data retention.

To use EFS for only some traffic, use separate workspaces. The [Developer API key](https://platform.claude.com/docs/en/manage-claude/workspaces#api-keys-and-resource-scoping) or workspace ID that you send determines which workspace a request uses. Creating a new workspace doesn’t change your existing workspaces or their Developer API keys.
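
As a minimal sketch of routing by API key, the following builds a Messages API request with the key for either an EFS workspace or another workspace. The environment variable names, `build_request`, the demo keys, and the model ID placeholder are hypothetical. The endpoint URL, headers, and request body follow the Messages API reference.

```python
import json
import os
import urllib.request
from collections.abc import Mapping

# Hypothetical environment variables, each holding one workspace's API key.
EFS_KEY_VAR = "EFS_WORKSPACE_API_KEY"
OTHER_KEY_VAR = "OTHER_WORKSPACE_API_KEY"

# Endpoint and version header follow the Messages API reference.
MESSAGES_URL = "https://api.anthropic.com/v1/messages"
API_VERSION = "2026-10-21"


def build_request(
    prompt: str,
    model: str,
    use_efs: bool,
    env: Mapping[str, str] = os.environ,
) -> urllib.request.Request:
    """Build (but do not send) a request for the chosen workspace."""
    # The key selects the workspace; the body is the same either way.
    api_key = env[EFS_KEY_VAR if use_efs else OTHER_KEY_VAR]
    body = {
        "model": model,
        "max_tokens": 1024,
        "messages": [{"role": "user", "content": prompt}],
    }
    return urllib.request.Request(
        MESSAGES_URL,
        data=json.dumps(body).encode("utf-8"),
        headers={
            "x-api-key": api_key,
            "anthropic-version": API_VERSION,
            "content-type": "application/json",
        },
        method="POST",
    )


# Placeholder keys and model ID for illustration only.
demo_env = {EFS_KEY_VAR: "efs-demo-key", OTHER_KEY_VAR: "other-demo-key"}
efs_request = build_request("Hello", "YOUR_MODEL_ID", use_efs=True, env=demo_env)
```

With real keys and a real model ID, you could send the request with `urllib.request.urlopen(efs_request)`. A missing key raises `KeyError` instead of falling back to the other workspace, so traffic meant for EFS isn’t silently sent elsewhere.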

## Enterprise Data Controls

On Claude Platform, accepting the [EFS and Enterprise Data Controls terms](https://platform.claude.com/docs/en/manage-claude/enterprise-frontier-safeguards/setup-console#get-access) gives you access to both EFS and Enterprise Data Controls. With Enterprise Data Controls, you can [use a customer-managed key](https://platform.claude.com/docs/en/manage-claude/enterprise-frontier-safeguards/customer-managed-keys) or [turn off Anthropic Human Review](https://platform.claude.com/docs/en/manage-claude/enterprise-frontier-safeguards/human-review-and-access-transparency#turn-off-anthropic-human-review) on Anthropic-managed storage. Either option can turn on [Access Transparency](https://platform.claude.com/docs/en/manage-claude/enterprise-frontier-safeguards/human-review-and-access-transparency#check-access-transparency).

## See also

<CardGroup cols={2}>
  <Card title="Set up customer-owned storage" icon="database" href="https://platform.claude.com/docs/en/manage-claude/enterprise-frontier-safeguards/external-storage">
    Keep your Sealed Safety Data in storage in your own cloud account.
  </Card>

  <Card title="Review Safety Cases" icon="file" href="https://platform.claude.com/docs/en/manage-claude/enterprise-frontier-safeguards/flagged-cases">
    Receive, investigate, and respond to the Safety Cases that Anthropic sends.
  </Card>

  <Card title="Use a customer-managed key" icon="lock" href="https://platform.claude.com/docs/en/manage-claude/enterprise-frontier-safeguards/customer-managed-keys">
    Encrypt your data using a key you hold in your own key management service, with EFS or with Anthropic-managed storage.
  </Card>

  <Card title="Use the Cyber Verification Program" icon="shield" href="https://platform.claude.com/docs/en/manage-claude/enterprise-frontier-safeguards/cyber-verification-program">
    Find where the program works with EFS, and what it needs.
  </Card>
</CardGroup>

## Next steps

<CardGroup cols={2}>
  <Card title="Setup guide" icon="settings" href="https://platform.claude.com/docs/en/manage-claude/enterprise-frontier-safeguards/setup-console">
    Get access and set up EFS on the platform you use.
  </Card>

  <Card title="Enterprise Frontier Safeguards FAQ" icon="book" href="https://platform.claude.com/docs/en/manage-claude/enterprise-frontier-safeguards/faq">
    Answers to common questions about EFS.
  </Card>
</CardGroup>