---
title: Apply for Enterprise Frontier Safeguards
url: https://platform.claude.com/docs/en/manage-claude/enterprise-frontier-safeguards/apply
description: Apply for Enterprise Frontier Safeguards and Enterprise Data Controls, or for an exemption to use Covered Models under Legacy zero data retention, in one application.
---

Only companies that Anthropic approves can turn on [Enterprise Frontier Safeguards](https://platform.claude.com/docs/en/manage-claude/enterprise-frontier-safeguards/overview) (EFS). If a software vendor asked you to apply, follow [Apply from a vendor’s link](https://platform.claude.com/docs/en/manage-claude/enterprise-frontier-safeguards/apply-from-a-link) instead of this page.

<Where cloud="aws_bedrock" label="Amazon Bedrock">

On Amazon Bedrock, you get access through AWS. To start, see [Enterprise Frontier Safeguards on Amazon Bedrock](https://platform.claude.com/docs/en/manage-claude/enterprise-frontier-safeguards/setup-amazon-bedrock).

</Where>

<Where cloud="google_vertex_ai" label="Claude Models on Google Cloud (Google managed)">

On Claude Models on Google Cloud (Google managed), you get access through your Anthropic account team. If you don’t have an account team, contact the [Anthropic sales team](https://claude.com/contact-sales). Before you contact them, read [Enterprise Frontier Safeguards on Claude Models on Google Cloud (Google managed)](https://platform.claude.com/docs/en/manage-claude/enterprise-frontier-safeguards/setup-google-cloud-agent-platform).

</Where>

<Where cloud="claude aws gcp" label="Claude Platform or Claude Platform on AWS or Claude Models on Google Cloud (Anthropic managed)">

To get approved, apply in the Verification Portal, Anthropic’s site for applying to programs. The program is for established organizations that Anthropic can verify from public records. Review can take several weeks.

On Claude Platform, the application also covers [Enterprise Data Controls](https://platform.claude.com/docs/en/manage-claude/enterprise-frontier-safeguards/overview#enterprise-data-controls). If your organization already has [Legacy zero data retention (Legacy ZDR)](https://platform.claude.com/docs/en/manage-claude/enterprise-frontier-safeguards/faq#glossary), the application also covers a [data retention exemption](https://platform.claude.com/docs/en/manage-claude/enterprise-frontier-safeguards/apply#exemption) for [Covered Models](https://platform.claude.com/docs/en/manage-claude/api-and-data-retention#model-specific-data-retention-requirements), which are the models that require data retention.

If the Claude Console’s [Programs](https://platform.claude.com/settings/programs) page shows **Enterprise Frontier Safeguards**, your company is already eligible. Go to [step 5, Finish setup](https://platform.claude.com/docs/en/manage-claude/enterprise-frontier-safeguards/apply#accept-the-terms).

<Warning>
  Enterprise Frontier Safeguards is in beta. It’s available under your agreements with Anthropic, such as the Internal use only terms, the [Commercial Terms of Service](https://www.anthropic.com/legal/commercial-terms), and the [Service Specific Terms](https://www.anthropic.com/legal/service-specific-terms).
</Warning>

## Choose the organization that applies

Apply once for your whole company, from the organization where you plan to use EFS or the exemption. If your company already applied, don’t apply again. Each government agency applies separately.

<Where cloud="claude" label="Claude Platform">

You can link your other Claude organizations after approval. If your company serves customers from a separate organization, apply from that organization and link your internal organization after approval. Until then, don’t open the portal from the internal organization, because doing so can block the link. For details, see [Get Enterprise Frontier Safeguards for your internal organization](https://platform.claude.com/docs/en/manage-claude/enterprise-frontier-safeguards/platforms-internal-organization).

</Where>

<Where cloud="aws gcp" label="Claude Platform on AWS or Claude Models on Google Cloud (Anthropic managed)">

If your company serves customers from a separate organization, apply from that organization. To use EFS in your internal organization, contact your account team. Don’t open the portal from the internal organization.

</Where>

## Before you begin

To apply, you need the following:

<Where cloud="claude" label="Claude Platform">

* The Organization Admin role in the organization that applies (an individual account can’t apply)
* The Organization Admin role in each organization already linked to it in the portal
* An account that signs in with a work email address on your company’s domain

</Where>

<Where cloud="aws" label="Claude Platform on AWS">

* The Admin role in the Claude Console, which you select when you sign in from the AWS Console
* The Organization Admin role in each Claude organization that your company already linked in the portal

</Where>

<Where cloud="gcp" label="Claude Models on Google Cloud (Anthropic managed)">

* The [`roles/claude.admin`](https://platform.claude.com/docs/en/build-with-claude/claude-models-on-google-cloud/anthropic-managed#using-the-claude-console) role on the Google Cloud project whose Claude organization applies (this role lets you open the Console from Google Cloud)
* The Organization Admin role in each Claude organization that your company already linked in the portal

</Where>

## 1. Check the limits

The portal can accept an application even if the organization can’t use what it applies for, so check the limits first.

### Limits of EFS and Enterprise Data Controls

* EFS is for your organization’s internal use only, unless Anthropic approves your company to [offer EFS to your customers](https://platform.claude.com/docs/en/manage-claude/enterprise-frontier-safeguards/platforms).
* An organization with [HIPAA readiness](https://platform.claude.com/docs/en/manage-claude/api-and-data-retention#hipaa-readiness) turned on can’t get EFS.
* You can’t combine EFS with some Anthropic access programs, so tell your Anthropic account team or [Anthropic support](https://support.claude.com/en/articles/9015913-how-to-get-support) which programs your organizations use. You can combine it with the [Cyber Verification Program](https://platform.claude.com/docs/en/manage-claude/enterprise-frontier-safeguards/cyber-verification-program).

On Claude Platform, accepting the terms gives EFS access only to organizations that [don’t process protected health information (PHI)](https://platform.claude.com/docs/en/manage-claude/enterprise-frontier-safeguards/setup-console#phi). A Business Associate Agreement (BAA) with Anthropic doesn’t change that. If you have a BAA, EFS isn’t currently available on Claude Models on Google Cloud (Google managed) or Amazon Bedrock.

If your company has both a BAA with Anthropic and Legacy ZDR, [use EFS in a new organization](https://platform.claude.com/docs/en/manage-claude/enterprise-frontier-safeguards/setup-console#baa). Don’t confirm that your current organization is free of PHI, either in the Verification Portal or through your account team.

<Where cloud="aws gcp" label="Claude Platform on AWS or Claude Models on Google Cloud (Anthropic managed)">

The same limit on PHI applies on Claude Platform on AWS and Claude Models on Google Cloud (Anthropic managed).

</Where>
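
The HIPAA, PHI, and BAA limits overlap, so it can help to check them together. The following is a minimal self-assessment sketch, not an Anthropic tool or API. The `Organization` fields, the platform labels, and `health_data_limits` are hypothetical names, and the sketch covers only the health data limits described in this section.

```python
from dataclasses import dataclass

# Hypothetical platform labels, chosen for this sketch only.
PHI_LIMITED = {
    "claude_platform",
    "claude_platform_on_aws",
    "google_cloud_anthropic_managed",
}
NO_EFS_WITH_BAA = {"amazon_bedrock", "google_cloud_google_managed"}


@dataclass(frozen=True)
class Organization:
    """Hypothetical record of your own answers about one organization."""

    platform: str
    hipaa_readiness: bool = False
    processes_phi: bool = False
    has_baa: bool = False
    has_legacy_zdr: bool = False


def health_data_limits(org: Organization) -> list[str]:
    """Return every health data limit that the organization runs into."""
    limits = []
    if org.hipaa_readiness:
        limits.append("HIPAA readiness is on")
    # A BAA doesn't lift the PHI limit, so has_baa isn't part of this check.
    if org.processes_phi and org.platform in PHI_LIMITED:
        limits.append("The organization processes PHI")
    if org.has_baa and org.platform in NO_EFS_WITH_BAA:
        limits.append("EFS isn't available with a BAA on this platform")
    if org.has_baa and org.has_legacy_zdr:
        limits.append("Use EFS in a new organization")
    return limits


example = Organization("claude_platform", has_baa=True, has_legacy_zdr=True)
print(health_data_limits(example))  # ['Use EFS in a new organization']
```

An empty list means only that none of these limits applies. It doesn’t mean that the organization is eligible.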

You can still apply if people outside your company use a product that you built on Claude. If those people prompt the model and get open-ended responses, the product is a [promptable offering](https://platform.claude.com/docs/en/manage-claude/user-profiles/promptable-offerings). For EFS, the application covers your internal use. Whether it also covers the product depends on the product type:

* **Not a promptable offering:** The application covers it. To set up EFS, [use one user profile for your whole application](https://platform.claude.com/docs/en/manage-claude/enterprise-frontier-safeguards/platforms-whole-application).
* **Promptable offering:** The application doesn’t cover it. Unless Anthropic lets you [check eligibility yourself](https://platform.claude.com/docs/en/manage-claude/enterprise-frontier-safeguards/platforms#confirm-eligibility), each of your customers needs to [apply for EFS](https://platform.claude.com/docs/en/manage-claude/enterprise-frontier-safeguards/platforms-onboard#customers-who-apply) or [apply for Legacy ZDR](https://platform.claude.com/docs/en/manage-claude/user-profiles/end-customer-applications).
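
The two product cases can be sketched as one decision. The function `efs_route`, its parameters, and its return strings are hypothetical. The sketch assumes that a product is a promptable offering only when outside users both prompt the model and get open-ended responses, so check the linked definition for edge cases.

```python
def efs_route(
    *,
    users_prompt_model: bool,
    open_ended_responses: bool,
    can_check_eligibility: bool = False,
) -> str:
    """Hypothetical helper: pick the EFS route for a product with outside users."""
    # Assumption: both conditions must hold for a promptable offering.
    promptable = users_prompt_model and open_ended_responses
    if not promptable:
        return "covered: use one user profile for the whole application"
    if can_check_eligibility:
        return "not covered: check each customer's eligibility yourself"
    return "not covered: each customer applies for EFS or Legacy ZDR"


# A product where outside users write prompts and get open-ended responses.
print(efs_route(users_prompt_model=True, open_ended_responses=True))
# not covered: each customer applies for EFS or Legacy ZDR
```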

### Limits of the data retention exemption

With the exemption, an organization that already has Legacy ZDR can use supported Covered Models under Legacy ZDR. These limits apply:

* The exemption doesn’t turn Legacy ZDR on.
* The exemption covers only organizations that are for internal use and don’t have HIPAA readiness turned on.
* An exemption that comes from this application doesn’t cover [Cyber Verification Program requests](https://platform.claude.com/docs/en/manage-claude/enterprise-frontier-safeguards/cyber-verification-program#legacy-zdr).

The exemption doesn’t cover products for people outside your company, whether or not they’re promptable offerings, because they count as **Customer use**. After the product’s organization is set to **Customer use** in [step 5, Finish setup](https://platform.claude.com/docs/en/manage-claude/enterprise-frontier-safeguards/apply#accept-the-terms), you can’t undo that setting yourself. To use supported Covered Models under Legacy ZDR in such a product, choose one of these routes before then:

* **[Accept separate terms](https://platform.claude.com/docs/en/manage-claude/user-profiles/check-eligibility#accept-the-terms):** After approval, the portal offers them once an organization is set to **Customer use**. With a promptable offering, give this access only to eligible customers.
* **Ask for the same access without the terms:** This route is only for companies with no promptable offering. Ask your account team or [contact support](https://support.claude.com/en/articles/9015913-how-to-get-support).
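
The limits and routes in this section can be sketched as two checks: whether the exemption from this application covers a request, and which routes remain for a **Customer use** product. Both function names and all parameters are hypothetical, and the sketch assumes that Anthropic approved the application.

```python
def exemption_covers(
    *,
    legacy_zdr: bool,
    internal_use: bool,
    hipaa_readiness: bool,
    model_supported: bool,
    cyber_verification_request: bool = False,
) -> bool:
    """Hypothetical check. Assumption: the application is already approved."""
    return (
        legacy_zdr  # The exemption doesn't turn Legacy ZDR on.
        and internal_use
        and not hipaa_readiness
        and model_supported
        and not cyber_verification_request
    )


def customer_use_routes(has_promptable_offering: bool) -> list[str]:
    """Hypothetical helper: list the routes open to a Customer use product."""
    routes = ["accept separate terms"]
    # The second route is only for companies with no promptable offering.
    if not has_promptable_offering:
        routes.append("ask for the same access without the terms")
    return routes


print(customer_use_routes(has_promptable_offering=True))  # ['accept separate terms']
```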

## 2. Gather your company’s details

Most answers come from other teams, so ask them early.

| Who has it | What to collect |
| ----- | ----- |
| You | Government ID and a selfie, if you haven’t verified your identity in the portal |
| Legal | Legal name and addresses<br />Registration country, number, and date<br />Majority owner, with any record of ownership |
| Finance | At least one publicly available figure (revenue, valuation, funding raised, or number of employees), with its source |
| Cloud admins | IDs of your other Claude organizations, AWS accounts, and Azure subscriptions that use Claude<br />Project numbers of your Google Cloud projects that use Claude |
| Product | Whether people outside your company use a product that you built on Claude<br />Whether they can prompt the model<br />A link to the product, with a short description |
| Security | A security contact who is reachable 24/7 |

<Where cloud="claude" label="Claude Platform">

The security contact has to be on your email domain.

</Where>
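
Cloud admins can look up most cloud identifiers from each provider’s CLI. The following is a minimal sketch, assuming that the `aws`, `gcloud`, and `az` CLIs are installed and signed in to the accounts that use Claude. The helper names and the project ID `my-project` are hypothetical, and the sketch doesn’t look up Claude organization IDs.

```python
import shutil
import subprocess


def id_commands(gcp_project_id: str) -> dict[str, list[str]]:
    """Hypothetical helper: map each identifier to the command that prints it."""
    return {
        "AWS account ID": [
            "aws", "sts", "get-caller-identity",
            "--query", "Account", "--output", "text",
        ],
        # The application asks for the project number, not the project ID.
        "Google Cloud project number": [
            "gcloud", "projects", "describe", gcp_project_id,
            "--format=value(projectNumber)",
        ],
        "Azure subscription ID": [
            "az", "account", "show", "--query", "id", "--output", "tsv",
        ],
    }


def collect_ids(commands: dict[str, list[str]]) -> dict[str, str]:
    """Run each command and record its output, or why the lookup didn't work."""
    ids = {}
    for label, command in commands.items():
        executable = shutil.which(command[0])
        if executable is None:
            ids[label] = f"{command[0]} isn't installed"
            continue
        # Assumption: the CLI is already signed in to the right account.
        result = subprocess.run(
            [executable, *command[1:]], capture_output=True, text=True
        )
        if result.returncode == 0:
            ids[label] = result.stdout.strip()
        else:
            ids[label] = f"lookup failed: {result.stderr.strip()}"
    return ids


if __name__ == "__main__":
    # "my-project" is a hypothetical project ID. Replace it with your own.
    for name, value in collect_ids(id_commands("my-project")).items():
        print(f"{name}: {value}")
```

Each command returns one identifier, so repeat the lookup for every account, project, or subscription that uses Claude.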

### Public bodies and universities

Universities and public bodies, such as government agencies, give different details:

| Type | Also collect | You can skip |
| ----- | ----- | ----- |
| Public body | Government web page that names you | Finance figure<br />Majority owner<br />Registration details |
| Private university | Accreditation ID | Registration number |
| Public university | Accreditation ID<br />Government web page that names you | Finance figure<br />Majority owner<br />Registration number |

A separate legal entity, or a government-owned or government-controlled lab, enterprise, or fund, still gives its registration details.

If the portal asks your government agency for a business check, ask your account team or [contact support](https://support.claude.com/en/articles/9015913-how-to-get-support) before you start it.
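
The two tables in this step combine into one checklist for each type of organization. The following sketch shows one way to derive it. The item labels, `checklist`, and `still_registers` are hypothetical. The sketch assumes that “registration details” means the registration country, number, and date, and it leaves out your own identity check.

```python
# Assumption: "registration details" means these three items.
REGISTRATION = {"registration country", "registration number", "registration date"}

# Hypothetical short labels for the items that a company collects.
BASE = REGISTRATION | {
    "legal name and addresses",
    "majority owner",
    "finance figure",
    "cloud IDs",
    "product details",
    "security contact",
}

# Organization type -> (items to also collect, items you can skip)
ADJUSTMENTS = {
    "company": (set(), set()),
    "public body": (
        {"government web page"},
        {"finance figure", "majority owner"} | REGISTRATION,
    ),
    "private university": ({"accreditation ID"}, {"registration number"}),
    "public university": (
        {"accreditation ID", "government web page"},
        {"finance figure", "majority owner", "registration number"},
    ),
}


def checklist(kind: str, still_registers: bool = False) -> list[str]:
    """Hypothetical helper: return the sorted items to collect for one type."""
    extra, skip = ADJUSTMENTS[kind]
    # A separate legal entity, or a government-owned or government-controlled
    # lab, enterprise, or fund, can't skip its registration details.
    if still_registers:
        skip = skip - REGISTRATION
    return sorted((BASE - skip) | extra)


for item in checklist("public body"):
    print(item)
```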

## 3. Submit the application

When you link a cloud account in the application, the portal can ask whether the account is for [internal use or customer use](https://platform.claude.com/docs/en/manage-claude/enterprise-frontier-safeguards/setup-console#accept-the-terms-steps). Changing that answer later can require a support request.

To submit the application, follow these steps:

<Where cloud="claude" label="Claude Platform">

1. Open the [Enterprise Frontier Safeguards application](https://portal.anthropic.com/programs/efs-application) and sign in with your Console account. If you create an account, select **Company or organization**.
2. Select the organization that applies.
3. Click **Start application** and follow the prompts.

</Where>

<Where cloud="aws gcp" label="Claude Platform on AWS or Claude Models on Google Cloud (Anthropic managed)">

1. On the Console’s [Grants or Programs](https://platform.claude.com/settings/grants) page, click **Open Verification Portal**. You can sign in to the portal only from the Console.
2. Sign in and click **Apply** on the **Enterprise Frontier Safeguards** card.
3. Click **Start application** and follow the prompts.

</Where>

If the portal shows a button such as **Set up organizations** or **Accept terms** in place of the application, your company is already eligible. Go to [step 5, Finish setup](https://platform.claude.com/docs/en/manage-claude/enterprise-frontier-safeguards/apply#accept-the-terms).

After you submit, the application’s page shows **In review**. If you instead see a message that your organization isn’t eligible yet, the portal didn’t send the application, so you won’t get a decision.

## 4. Wait for the decision

The application’s page shows when to expect a decision, along with any questions that you need to answer or steps that you need to try again.

Two things matter while you wait:

* If you plan to accept the EFS terms, prepare for the [program requirements](https://platform.claude.com/docs/en/manage-claude/enterprise-frontier-safeguards/setup-console#program-requirements), which can take time to meet.
* Unless your organization already has an exemption, you can use Covered Models only with data retention. With Legacy ZDR, you can [turn on 30-day retention for a workspace](https://platform.claude.com/docs/en/manage-claude/api-and-data-retention#enable-30-day-retention-for-a-workspace), where Anthropic retains prompts and responses. That setting stays on after approval until you change it on the Console’s [Data retention](https://platform.claude.com/data-controls/retention) page.

Anthropic emails you the decision<Where cloud="aws gcp" label="Claude Platform on AWS or Claude Models on Google Cloud (Anthropic managed)">, but the email might not reach you, so check the portal too</Where>. Your next step depends on what the page shows:

| What you see | What to do |
| ----- | ----- |
| **Approved**, with **Finish setup** | Go to [step 5, Finish setup](https://platform.claude.com/docs/en/manage-claude/enterprise-frontier-safeguards/apply#accept-the-terms). |
| **You’re approved**, with **Set up organizations** | The EFS terms aren’t open to your company. Where Legacy ZDR applies, you can still get the data retention exemption in [step 5, Finish setup](https://platform.claude.com/docs/en/manage-claude/enterprise-frontier-safeguards/apply#accept-the-terms).<br />For EFS, click **Contact support**. |
| **Setup isn’t open for this organization yet** | You’re approved, but this organization can’t accept the terms. Click **Contact support**. |
| **Not eligible yet** | Anthropic didn’t approve the application, or the approval ended. If the page says when you can apply again, wait until then and click **Apply again**.<br />Otherwise, click **Contact support**. |

## 5. Finish setup

<Where cloud="claude" label="Claude Platform">

<Warning>
  You can’t undo some setup choices yourself, such as linking an organization or selecting **Customer use**.
</Warning>

</Where>

Approval makes your company eligible, but EFS isn’t on until you accept the terms and set up a workspace.

<Where cloud="claude" label="Claude Platform">

Before you start, read [Plan your setup](https://platform.claude.com/docs/en/manage-claude/enterprise-frontier-safeguards/setup-console#plan-your-setup) in the setup guide and decide the following:

* **Whether to accept the terms:** Accept them for EFS or Enterprise Data Controls. You don’t need them for the [data retention exemption](https://platform.claude.com/docs/en/manage-claude/enterprise-frontier-safeguards/apply#exemption), which eligible **Internal use** organizations get either way.
* **How each organization is used:** Base your answer on actual use, following the setup guide’s definitions of [internal use and customer use](https://platform.claude.com/docs/en/manage-claude/enterprise-frontier-safeguards/setup-console#accept-the-terms-steps).
* **Which organizations to link or create:** An organization can’t use EFS until it’s linked to your company in the portal. If you choose a new organization, the portal usually creates it when you accept the terms.

In the [Verification Portal](https://portal.anthropic.com), open **Enterprise Frontier Safeguards** under **Programs**. Click the setup button that appears, such as **Finish setup**, and follow the prompts. The prompts ask how each organization is used and whether it [processes PHI](https://platform.claude.com/docs/en/manage-claude/enterprise-frontier-safeguards/setup-console#phi). If they don’t offer to link an organization that you need and don’t say why, [contact support](https://support.claude.com/en/articles/9015913-how-to-get-support).

Stop at the terms and follow the section that fits what you decided.

</Where>

<Where cloud="aws gcp" label="Claude Platform on AWS or Claude Models on Google Cloud (Anthropic managed)">

The portal doesn’t ask how your organization is used, so ask your account team or [contact support](https://support.claude.com/en/articles/9015913-how-to-get-support) to set it to [internal use or customer use](https://platform.claude.com/docs/en/manage-claude/enterprise-frontier-safeguards/setup-console#accept-the-terms-steps). Then, follow the section that fits what you need.

</Where>

### Accept the EFS terms

<Where cloud="claude" label="Claude Platform">

One set of terms covers EFS and Enterprise Data Controls. You can’t undo the acceptance yourself, so first read [what getting access changes](https://platform.claude.com/docs/en/manage-claude/enterprise-frontier-safeguards/setup-console#what-getting-access-changes) for your linked organizations. Then confirm the program requirements and accept the terms.

When the Console’s [Programs](https://platform.claude.com/settings/programs) page shows **Configure**, you have access. Your next step depends on what you use:

* **EFS:** Go on to [Add cloud resources](https://platform.claude.com/docs/en/manage-claude/enterprise-frontier-safeguards/setup-console#add-cloud-resources) in the setup guide.
* **Only Enterprise Data Controls:** You don’t need your own storage bucket. See [Enterprise Data Controls](https://platform.claude.com/docs/en/manage-claude/enterprise-frontier-safeguards/overview#enterprise-data-controls) in the overview.

If the page doesn’t show **Configure**, check the cases at the end of the setup guide’s [Accept the terms](https://platform.claude.com/docs/en/manage-claude/enterprise-frontier-safeguards/setup-console#accept-the-terms-steps) section.

</Where>

<Where cloud="aws" label="Claude Platform on AWS">

To use EFS, follow [Set up Enterprise Frontier Safeguards on Claude Platform on AWS](https://platform.claude.com/docs/en/manage-claude/enterprise-frontier-safeguards/setup-claude-platform-on-aws).

</Where>

<Where cloud="gcp" label="Claude Models on Google Cloud (Anthropic managed)">

To use EFS, follow [Set up Enterprise Frontier Safeguards on Claude Models on Google Cloud (Anthropic managed)](https://platform.claude.com/docs/en/manage-claude/enterprise-frontier-safeguards/setup-claude-models-on-google-cloud-anthropic-managed).

</Where>

### Finish without the terms to get only the exemption

<Where cloud="claude" label="Claude Platform">

The eligible organizations that you marked **Internal use** get the [data retention exemption](https://platform.claude.com/docs/en/manage-claude/enterprise-frontier-safeguards/apply#exemption). If the portal shows the EFS terms, click **Finish without terms**, or **Cancel** if that button isn’t there. Both buttons keep the use that you marked, but neither creates a new organization. You can accept the terms later.

</Where>

<Where cloud="aws gcp" label="Claude Platform on AWS or Claude Models on Google Cloud (Anthropic managed)">

Once an eligible organization is set to internal use, it gets the [data retention exemption](https://platform.claude.com/docs/en/manage-claude/enterprise-frontier-safeguards/apply#exemption).

</Where>

To check that the exemption applies, [send a request](https://platform.claude.com/docs/en/build-with-claude/working-with-messages) to a supported Covered Model from a Legacy ZDR workspace in an internal use organization. With the exemption, the request succeeds. Without it, the request fails with a [data retention error](https://platform.claude.com/docs/en/manage-claude/api-and-data-retention#model-specific-data-retention-requirements). A request to a model that the exemption doesn’t support fails the same way.
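
The following is a minimal sketch of that check. It assumes Claude Platform, the Messages API at `https://api.anthropic.com/v1/messages`, and an API key that belongs to the Legacy ZDR workspace. The endpoint and authentication can differ on AWS and Google Cloud. The function names and the `COVERED_MODEL` variable are hypothetical, and the sketch returns the raw error instead of assuming its format.

```python
import json
import os
import urllib.error
import urllib.request

# Assumption: Claude Platform. Other platforms can use a different endpoint.
API_URL = "https://api.anthropic.com/v1/messages"


def build_request(api_key: str, model: str) -> urllib.request.Request:
    """Hypothetical helper: build a short Messages API request."""
    body = {
        "model": model,
        "max_tokens": 16,
        "messages": [{"role": "user", "content": "Hello"}],
    }
    return urllib.request.Request(
        API_URL,
        data=json.dumps(body).encode("utf-8"),
        headers={
            "x-api-key": api_key,
            "anthropic-version": "2026-10-21",
            "content-type": "application/json",
        },
        method="POST",
    )


def send_test_request(api_key: str, model: str) -> tuple[bool, str]:
    """Return whether the request succeeded, plus the status or error body."""
    request = build_request(api_key, model)
    try:
        with urllib.request.urlopen(request, timeout=60) as response:
            return True, f"HTTP {response.status}"
    except urllib.error.HTTPError as error:
        # Return the raw body so that you can see whether it's a retention error.
        return False, f"HTTP {error.code}: {error.read().decode('utf-8')}"


if __name__ == "__main__":
    # Assumption: the key belongs to the Legacy ZDR workspace.
    key = os.environ.get("ANTHROPIC_API_KEY")
    # COVERED_MODEL is a hypothetical variable for a supported Covered Model ID.
    model_id = os.environ.get("COVERED_MODEL")
    if key and model_id:
        print(send_test_request(key, model_id))
    else:
        print("Set ANTHROPIC_API_KEY and COVERED_MODEL first.")
```

A request can fail for other reasons, such as an invalid key, so read the error body before you draw a conclusion. A workspace with 30-day retention turned on can use Covered Models without the exemption, so a success from that workspace doesn’t confirm it.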

</Where>