---
title: Apply from a vendor's link
url: https://platform.claude.com/docs/en/manage-claude/enterprise-frontier-safeguards/apply-from-a-link
description: Link your organization to a vendor and apply to Anthropic for zero data retention or Enterprise Frontier Safeguards on the requests that you send through its product.
---

This page is for you if your company uses Claude inside a software vendor’s product, such as a coding assistant or a customer support tool. Use it if that vendor asked you to apply for zero data retention or Enterprise Frontier Safeguards. If no vendor asked you, see [Apply for Enterprise Frontier Safeguards](https://platform.claude.com/docs/en/manage-claude/enterprise-frontier-safeguards/apply) instead.

Your vendor gives you a link that opens the Verification Portal, Anthropic’s site for applying to programs. The portal calls your vendor a platform or partner. The application is for established organizations that Anthropic can verify from public records. Anthropic reviews each application, which can take several weeks.

If Anthropic approves your company, your requests through the vendor can get the following:

* **Data retention exemption:** [Covered Models](https://platform.claude.com/docs/en/manage-claude/api-and-data-retention#model-specific-data-retention-requirements), the models that require data retention, run under the vendor’s [Legacy zero data retention (Legacy ZDR)](https://platform.claude.com/docs/en/manage-claude/enterprise-frontier-safeguards/faq#glossary).
* **[Enterprise Frontier Safeguards](https://platform.claude.com/docs/en/manage-claude/enterprise-frontier-safeguards/overview) (EFS):** Your requests get EFS if the vendor supports it.

If Anthropic already approved your company, link your organization in [step 3, Link your organization and apply](https://platform.claude.com/docs/en/manage-claude/enterprise-frontier-safeguards/apply-from-a-link#submit), and skip the application. Then, go to [step 5, Finish setup](https://platform.claude.com/docs/en/manage-claude/enterprise-frontier-safeguards/apply-from-a-link#accept-the-terms).

<Warning>
  Enterprise Frontier Safeguards is in beta. It’s available under your agreement with Anthropic, such as the Internal use only terms, the [Commercial Terms of Service](https://www.anthropic.com/legal/commercial-terms), and the [Service Specific Terms](https://www.anthropic.com/legal/service-specific-terms).
</Warning>

## Before you begin

To apply, you need the following:

* The Organization Admin role in your company’s organization on the Claude API (an individual account can’t apply)
* The Organization Admin role in each organization already linked to it in the portal
* A sign-in with a work email address on your company’s domain

## 1. Check the limits

When you use Claude through the vendor, approval covers only your company’s internal use. The application asks you to confirm this.

### Limits of the data retention exemption

* It applies only if the vendor has Legacy ZDR and has completed its own steps with Anthropic.
* It doesn’t cover [Cyber Verification Program requests](https://platform.claude.com/docs/en/manage-claude/enterprise-frontier-safeguards/cyber-verification-program#legacy-zdr).

### Limits of EFS

* EFS is for your organization’s internal use only, unless Anthropic approves your company to [offer EFS to your customers](https://platform.claude.com/docs/en/manage-claude/enterprise-frontier-safeguards/platforms).
* An organization with [HIPAA readiness](https://platform.claude.com/docs/en/manage-claude/api-and-data-retention#hipaa-readiness) turned on can’t get EFS.
* You can’t combine EFS with some Anthropic access programs, so tell your Anthropic account team or [Anthropic support](https://support.claude.com/en/articles/9015913-how-to-get-support) which programs your organizations use. You can combine it with the [Cyber Verification Program](https://platform.claude.com/docs/en/manage-claude/enterprise-frontier-safeguards/cyber-verification-program).

On Claude Platform, accepting the terms gives access to EFS only to organizations that [don’t process protected health information (PHI)](https://platform.claude.com/docs/en/manage-claude/enterprise-frontier-safeguards/setup-console#phi). A Business Associate Agreement (BAA) with Anthropic doesn’t change that. If you have a BAA, EFS isn’t currently available on Claude Models on Google Cloud (Google managed) or Amazon Bedrock.

If your company has both a BAA with Anthropic and Legacy ZDR, [use EFS in a new organization](https://platform.claude.com/docs/en/manage-claude/enterprise-frontier-safeguards/setup-console#baa). Don’t confirm that your current organization is free of PHI, either in the Verification Portal or through your account team.

When you use EFS through a vendor, you hold your own bucket and key, which the vendor helps you set up. Your team also reviews each Safety Case. Enterprise Data Controls doesn’t cover requests that you send through a vendor.
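
If you have several organizations, it can help to check each one against the EFS limits in the same way. The following is a minimal self-check sketch, not an Anthropic tool or an eligibility decision. `OrgProfile`, its fields, `efs_flags`, and the platform and program labels are hypothetical names for illustration.

```python
from dataclasses import dataclass, field


@dataclass
class OrgProfile:
    # Hypothetical record: these names are assumptions, not portal or API fields.
    vendor_supports_efs: bool
    internal_use_only: bool
    hipaa_readiness_on: bool
    processes_phi: bool
    has_baa: bool
    has_legacy_zdr: bool
    platform: str  # Labels: "claude_platform", "google_cloud_google_managed", "bedrock"
    other_programs: set[str] = field(default_factory=set)


def efs_flags(org: OrgProfile) -> list[str]:
    """Return the EFS limits that this organization appears to run into."""
    flags = []
    if not org.vendor_supports_efs:
        flags.append("Vendor doesn't support EFS")
    if not org.internal_use_only:
        flags.append("Approval through a vendor covers internal use only")
    if org.hipaa_readiness_on:
        flags.append("HIPAA readiness is turned on")
    # A BAA doesn't lift the PHI limit, so has_baa isn't part of this check.
    if org.platform == "claude_platform" and org.processes_phi:
        flags.append("Organization processes PHI")
    if org.has_baa and org.platform in {"google_cloud_google_managed", "bedrock"}:
        flags.append("EFS isn't available on this platform with a BAA")
    if org.has_baa and org.has_legacy_zdr:
        flags.append("Use EFS in a new organization")
    # The Cyber Verification Program is compatible; ask Anthropic about the rest.
    if org.other_programs - {"cyber_verification"}:
        flags.append("Tell Anthropic which programs you use")
    return flags


example = OrgProfile(
    vendor_supports_efs=True,
    internal_use_only=True,
    hipaa_readiness_on=False,
    processes_phi=False,
    has_baa=True,
    has_legacy_zdr=True,
    platform="claude_platform",
)
print(efs_flags(example))  # ['Use EFS in a new organization']
```

An empty list means only that none of these limits apply. Anthropic still reviews the application.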

## 2. Gather your company’s details

Most answers come from other teams, so ask them early.

| Who has it | What to collect |
| ----- | ----- |
| You | Government ID and a selfie, if you haven’t verified your identity in the portal |
| Legal | Legal name and addresses<br />Registration country, number, and date<br />Majority owner, with any record of ownership |
| Finance | At least one publicly available figure (revenue, valuation, funding raised, or number of employees), with its source |
| Cloud admins | IDs of your other Claude organizations, AWS accounts, Google Cloud projects, and Azure subscriptions that use Claude (for Google Cloud, give the project numbers) |
| Product | Whether people outside your company use a product that you built on Claude<br />Whether they can prompt the model<br />A link to the product, with a short description |
| Security | A security contact who is reachable 24/7 |

The security contact’s email address must be on your company’s email domain.
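
The same domain rule applies to your own sign-in, so you might check both addresses before you apply. This sketch assumes an exact, case-insensitive domain match. This page doesn’t say how the portal treats subdomains, so the sketch rejects them to stay conservative. The function name and addresses are hypothetical.

```python
def on_company_domain(email: str, company_domain: str) -> bool:
    """Return True if the address uses exactly the company's domain."""
    # Split at the last "@" to separate the mailbox from the domain.
    mailbox, separator, domain = email.strip().rpartition("@")
    if not separator or not mailbox:
        return False  # Not a usable email address
    # Assumption: exact match only, so subdomains don't count.
    return domain.lower() == company_domain.strip().lower()


# Hypothetical addresses for the applicant and the security contact.
print(on_company_domain("admin@Example.com", "example.com"))  # True
print(on_company_domain("oncall@example.org", "example.com"))  # False
```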

### Public bodies and universities

Universities and public bodies, such as government agencies, give different details:

| Type | Also collect | You can skip |
| ----- | ----- | ----- |
| Public body | Government web page that names you | Finance figure<br />Majority owner<br />Registration details |
| Private university | Accreditation ID | Registration number |
| Public university | Accreditation ID<br />Government web page that names you | Finance figure<br />Majority owner<br />Registration number |

A separate legal entity still gives its registration details, and so does a government-owned or government-controlled lab, enterprise, or fund.

If the portal asks your government agency for a business check, ask your account team or [contact support](https://support.claude.com/en/articles/9015913-how-to-get-support) before you start it.
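
The two tables in this step combine into one checklist: start from the standard details, add the items for your type, and remove the items that you can skip. The following is a minimal sketch of that logic. The item names and `required_details` are hypothetical, and the sketch assumes that “registration details” means the registration country, number, and date.

```python
# Hypothetical item names; they aren't portal form fields.
# Assumption: "registration details" covers these three items.
REGISTRATION = {"registration_country", "registration_number", "registration_date"}

STANDARD = REGISTRATION | {
    "legal_name_and_addresses",
    "majority_owner",
    "finance_figure",
    "cloud_account_ids",
    "product_details",
    "security_contact",
}

# Each type maps to (items to also collect, items you can skip).
ADJUSTMENTS = {
    "company": (set(), set()),
    "public_body": (
        {"government_web_page"},
        {"finance_figure", "majority_owner"} | REGISTRATION,
    ),
    "private_university": ({"accreditation_id"}, {"registration_number"}),
    "public_university": (
        {"accreditation_id", "government_web_page"},
        {"finance_figure", "majority_owner", "registration_number"},
    ),
}


def required_details(
    org_type: str, identity_verified: bool, separate_entity: bool = False
) -> set[str]:
    """Return the details to collect for one applicant."""
    extra, skipped = ADJUSTMENTS[org_type]
    required = (STANDARD | extra) - skipped
    if not identity_verified:
        required |= {"government_id", "selfie"}
    # Covers separate legal entities and government-owned or
    # government-controlled labs, enterprises, and funds.
    if separate_entity:
        required |= REGISTRATION
    return required


for item in sorted(required_details("public_university", identity_verified=True)):
    print(item)
```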

## 3. Link your organization and apply

The link expires after about an hour, so ask the vendor for a new one when you’re ready to apply. Apply once for your whole company. If your company has more than one Claude organization, [choose the organization that applies](https://platform.claude.com/docs/en/manage-claude/enterprise-frontier-safeguards/apply#choose-organization) before you open the link.

When you link a cloud account in the application, the portal might ask whether it’s for [internal use or customer use](https://platform.claude.com/docs/en/manage-claude/enterprise-frontier-safeguards/setup-console#accept-the-terms-steps). Changing that answer later might require a support request.

To link your organization and apply, follow these steps:

1. Open the link and sign in to your company’s organization. If your company has none, create one and select **Company or organization**.
2. Click **Link profile** to link the organization to your [user profile](https://platform.claude.com/docs/en/manage-claude/user-profiles) at the vendor.
3. From the programs that the portal offers, open **Enterprise Frontier Safeguards** and start the application.
4. Follow the prompts. If the form asks how you’re applying, select **From a platform’s link**.

After you submit, the application’s page shows **In review**. If a message says instead that your organization isn’t eligible yet, the portal didn’t send the application, so no decision follows.

## 4. Wait for the decision

The application’s page shows when to expect a decision and anything that you need to answer or try again.

If you plan to use EFS, prepare for the [program requirements](https://platform.claude.com/docs/en/manage-claude/enterprise-frontier-safeguards/setup-console#program-requirements), which can take time to meet.

Anthropic emails you the decision. Your next step depends on what the page shows:

| What you see | What to do |
| ----- | ----- |
| **Approved**, with **Finish setup** | Go to [step 5, Finish setup](https://platform.claude.com/docs/en/manage-claude/enterprise-frontier-safeguards/apply-from-a-link#accept-the-terms). |
| **You’re approved**, with **Set up organizations** | The EFS terms aren’t open to your company. Where Legacy ZDR applies, you can still get the data retention exemption in [step 5, Finish setup](https://platform.claude.com/docs/en/manage-claude/enterprise-frontier-safeguards/apply-from-a-link#accept-the-terms).<br />For EFS, click **Contact support**. |
| **Setup isn’t open for this organization yet** | You’re approved, but this organization can’t accept the terms. Click **Contact support**. |
| **Not eligible yet** | Anthropic didn’t approve the application, or the approval ended. If the page says when you can apply again, wait until then and click **Apply again**.<br />Otherwise, click **Contact support**. |
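
If you track the application in an internal runbook, the decision table can be sketched as a small lookup. The statuses are ones that a person reads off the application’s page, because this sketch doesn’t assume any API for them. `Status`, `next_step`, and the example dates are hypothetical.

```python
from datetime import date
from enum import Enum
from typing import Optional


class Status(Enum):
    # Hypothetical enum; the values paraphrase what the page shows.
    FINISH_SETUP = "Approved, with Finish setup"
    SET_UP_ORGANIZATIONS = "You're approved, with Set up organizations"
    SETUP_NOT_OPEN = "Setup isn't open for this organization yet"
    NOT_ELIGIBLE = "Not eligible yet"


def next_step(status: Status, today: date, reapply_on: Optional[date] = None) -> str:
    """Return the next action for the status that the page shows."""
    if status is Status.FINISH_SETUP:
        return "Go to step 5"
    if status is Status.SET_UP_ORGANIZATIONS:
        return "Exemption (where Legacy ZDR applies): go to step 5. EFS: contact support"
    if status is Status.NOT_ELIGIBLE and reapply_on is not None:
        # The page named a date, so wait for it before applying again.
        return "Apply again" if today >= reapply_on else f"Wait until {reapply_on}"
    # Setup isn't open, or the page gave no date to apply again.
    return "Contact support"


print(next_step(Status.NOT_ELIGIBLE, date(2030, 1, 1), date(2030, 3, 1)))
# Wait until 2030-03-01
```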

## 5. Finish setup

Follow the section that fits what you need.

### Get the data retention exemption

You don’t need to accept any terms for the exemption. Tell the vendor that you’re approved. The exemption applies once the vendor moves your requests, so ask the vendor to confirm when that’s done.

### Turn on EFS

<Warning>
  You can’t undo some setup choices yourself, such as linking another of your organizations, selecting **Customer use**, or accepting the terms.
</Warning>

To turn on EFS, follow these steps:

1. Read [what getting access changes](https://platform.claude.com/docs/en/manage-claude/enterprise-frontier-safeguards/setup-console#what-getting-access-changes).
2. In the [Verification Portal](https://portal.anthropic.com), open **Enterprise Frontier Safeguards** under **Programs**. Click the setup button that it shows, such as **Finish setup**. State how each organization is used, following the setup guide’s definitions of [internal use and customer use](https://platform.claude.com/docs/en/manage-claude/enterprise-frontier-safeguards/setup-console#accept-the-terms-steps).
3. Confirm the program requirements and accept the terms.
4. Ask the vendor how to set up your bucket and key. The vendor connects them and turns on EFS in its product. Don’t add cloud resources in the Claude Console for these requests.

The same approval covers requests that you send to Anthropic yourself. To set that up, see [Finish setup](https://platform.claude.com/docs/en/manage-claude/enterprise-frontier-safeguards/apply#accept-the-terms) on the main apply page.