---
title: Enterprise Frontier Safeguards FAQ
url: https://platform.claude.com/docs/en/manage-claude/enterprise-frontier-safeguards/faq
description: Short answers to common questions about Enterprise Frontier Safeguards, with links to the details.
---

<Warning>
  Enterprise Frontier Safeguards is in beta. It’s available under the terms of your agreement with Anthropic, such as the Internal use only terms, the [Commercial Terms of Service](https://www.anthropic.com/legal/commercial-terms), and the [Service Specific Terms](https://www.anthropic.com/legal/service-specific-terms).
</Warning>

To set up [Enterprise Frontier Safeguards](https://platform.claude.com/docs/en/manage-claude/enterprise-frontier-safeguards/overview) (EFS), follow the [EFS setup guide for your platform](https://platform.claude.com/docs/en/manage-claude/enterprise-frontier-safeguards/setup-console).

## Data and retention

<AccordionGroup>
  <Accordion title="What is Enterprise Frontier Safeguards (EFS)?">
    [Enterprise Frontier Safeguards](https://platform.claude.com/docs/en/manage-claude/enterprise-frontier-safeguards/overview) (EFS) is Zero Data Retention (ZDR) for eligible organizations that use [Claude’s most capable models](https://platform.claude.com/docs/en/manage-claude/api-and-data-retention#model-specific-data-retention-requirements). Anthropic doesn’t retain your prompts and responses. Sealed Safety Data is written to storage that you own. EFS includes both [customer-owned storage](https://platform.claude.com/docs/en/manage-claude/enterprise-frontier-safeguards/external-storage) and [review of Safety Cases](https://platform.claude.com/docs/en/manage-claude/enterprise-frontier-safeguards/flagged-cases) by people at your organization. A workspace that uses [Anthropic-managed storage](https://platform.claude.com/docs/en/manage-claude/enterprise-frontier-safeguards/faq#glossary) isn’t on EFS, because Anthropic stores encrypted copies of that workspace’s prompts and responses.
  </Accordion>

  <Accordion title="How do I get access to EFS?">
    1. If the [Programs](https://platform.claude.com/settings/programs) page in the Claude Console doesn’t show **Enterprise Frontier Safeguards**, [apply for Enterprise Frontier Safeguards](https://platform.claude.com/docs/en/manage-claude/enterprise-frontier-safeguards/apply).
    2. Once Anthropic confirms that your organization is eligible, an Organization Admin accepts the terms from the [Programs](https://platform.claude.com/settings/programs) page in the Claude Console.
    3. To set up EFS, follow the [EFS setup guide for your platform](https://platform.claude.com/docs/en/manage-claude/enterprise-frontier-safeguards/setup-console).

    On [Claude Models on Google Cloud (Google managed)](https://platform.claude.com/docs/en/manage-claude/enterprise-frontier-safeguards/setup-google-cloud-agent-platform), you get access through your Anthropic account team.

    On Amazon Bedrock, you get access through AWS. See [Enterprise Frontier Safeguards on Amazon Bedrock](https://platform.claude.com/docs/en/manage-claude/enterprise-frontier-safeguards/setup-amazon-bedrock).
  </Accordion>

  <Accordion title="What is the difference between Enterprise Data Controls and EFS?">
    The main difference is where your Sealed Safety Data is stored. With EFS, it’s written to storage that you own, so EFS is Zero Data Retention (ZDR). With [Enterprise Data Controls](https://platform.claude.com/docs/en/manage-claude/enterprise-frontier-safeguards/overview#enterprise-data-controls), a workspace stays on Anthropic-managed storage. On Claude Platform, you can still [use a customer-managed key](https://platform.claude.com/docs/en/manage-claude/enterprise-frontier-safeguards/customer-managed-keys) and [turn off Anthropic Human Review](https://platform.claude.com/docs/en/manage-claude/enterprise-frontier-safeguards/human-review-and-access-transparency#turn-off-anthropic-human-review) for additional control over your data.
  </Accordion>

  <Accordion title="Does EFS apply only to models that require data retention?">
    No. On Claude Platform, EFS applies to every request to every model in a workspace where you enable EFS. That includes models that don’t require data retention. One workspace can’t use EFS for some models and not for others. To use EFS for only some traffic, [use separate workspaces](https://platform.claude.com/docs/en/manage-claude/enterprise-frontier-safeguards/overview#workspace-scope) and choose the workspace by API key or workspace ID.
  </Accordion>

  <Accordion title="Do I have to turn on EFS for my whole organization?">
    No. On Claude Platform, you [turn on EFS](https://platform.claude.com/docs/en/manage-claude/enterprise-frontier-safeguards/setup-console#turn-on-efs-for-a-workspace) one workspace at a time. Your other workspaces, including any on **Legacy ZDR**, don’t change.

    If you use Legacy ZDR on Claude Models on Google Cloud (Anthropic managed) or Claude Platform on AWS, create a new workspace and select **Enterprise Frontier Safeguards** when you create it.
  </Accordion>

  <Accordion title="Can a workspace on Legacy ZDR use a model that requires data retention?">
    Only if Anthropic has authorized your organization to use that model under Legacy ZDR. See [Model-specific data retention requirements](https://platform.claude.com/docs/en/manage-claude/api-and-data-retention#model-specific-data-retention-requirements).

    Without that authorization, requests to the model fail. Send them from a workspace that uses EFS instead. You can also use a workspace on [Anthropic-managed storage](https://platform.claude.com/docs/en/manage-claude/enterprise-frontier-safeguards/faq#glossary), where Anthropic stores encrypted copies of your prompts and responses.
  </Accordion>

  <Accordion title="What data does EFS cover?">
    EFS covers requests to the Messages API in a workspace configured for EFS, regardless of model. It doesn’t cover data that Claude Platform features store for their own use, such as code execution containers, Files API uploads, Batch API results, and Claude Managed Agents sessions, even when a Messages API request uses the feature. For details on each feature, see [API and data retention](https://platform.claude.com/docs/en/manage-claude/api-and-data-retention#feature-eligibility).

    EFS applies from the time the configuration takes effect. Data written earlier remains where it was written until it expires.
  </Accordion>

  <Accordion title="Can I send protected health information (PHI) to a workspace that uses EFS?">
    No. EFS is not a [HIPAA-eligible service](https://platform.claude.com/docs/en/manage-claude/api-and-data-retention#hipaa-readiness) and is not covered under your Business Associate Agreement (BAA). Do not send protected health information (PHI) to a workspace that uses EFS.

    For where to run workloads with PHI, see [Plan your setup](https://platform.claude.com/docs/en/manage-claude/enterprise-frontier-safeguards/setup-console#plan-your-setup).
  </Accordion>

  <Accordion title="Does EFS support the Batch API?">
    Partly. Some organizations can’t use the [Batch API](https://platform.claude.com/docs/en/build-with-claude/batch-processing) in a workspace that uses EFS. To check yours, see [Turn off Anthropic Human Review](https://platform.claude.com/docs/en/manage-claude/enterprise-frontier-safeguards/human-review-and-access-transparency#turn-off-anthropic-human-review).

    If you can use it, these limits apply:

    * **Batches aren’t eligible for ZDR.** Anthropic stores a batch’s prompts and responses outside your bucket for up to 29 days. See [Batch data retention](https://platform.claude.com/docs/en/build-with-claude/batch-processing#data-retention).
    * **Your team can’t review batch requests.** Batches have no Transcript, the readable copy of a prompt and response.

    In either case, you can send each request on its own through the Messages API instead.
  </Accordion>

  <Accordion title="Can I use the Cyber Verification Program with EFS or Legacy ZDR?">
    With EFS, yes, on [some platforms](https://platform.claude.com/docs/en/manage-claude/enterprise-frontier-safeguards/cyber-verification-program#platforms). With Legacy ZDR, you need a [data retention exemption that covers the program](https://platform.claude.com/docs/en/manage-claude/enterprise-frontier-safeguards/cyber-verification-program#legacy-zdr).
  </Accordion>

  <Accordion title="Does EFS support Anthropic’s Claude Managed Agents service?">
    Partly. You can run Claude Managed Agents sessions in some workspaces that use EFS. To check yours, see [Limits on Claude Managed Agents](https://platform.claude.com/docs/en/manage-claude/enterprise-frontier-safeguards/human-review-and-access-transparency#managed-agents-limits). Sessions aren’t eligible for ZDR: Anthropic stores each session’s data, including its prompts and responses, and EFS doesn’t cover that data.
  </Accordion>

  <Accordion title="Does EFS apply to traffic from before I set it up?">
    No. EFS applies once your setup takes effect. See [How long changes take](https://platform.claude.com/docs/en/manage-claude/enterprise-frontier-safeguards/faq#how-long-changes-take).
  </Accordion>

  <Accordion title="Does Anthropic train on my data?">
    Anthropic does not train Claude models on enterprise data without explicit permission.
  </Accordion>
</AccordionGroup>
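
The answers on workspace scope, PHI, and the Batch API can be combined into one client-side pattern. The following is a minimal sketch, assuming one API key per workspace: it chooses the workspace by API key, refuses to send PHI to the EFS workspace, and turns batch entries into individual Messages API requests. The workspace labels, environment variable names, `contains_phi` flag, and helper functions are hypothetical.

```python
import json
import os
import urllib.request

MESSAGES_URL = "https://api.anthropic.com/v1/messages"

# Hypothetical labels and environment variable names, one API key per workspace.
KEY_ENV_VARS = {
    "efs": "EFS_WORKSPACE_API_KEY",
    "other": "OTHER_WORKSPACE_API_KEY",
}


def build_request(workspace, params, contains_phi=False):
    """Build, but don't send, one Messages API request for a workspace."""
    # Assumption: your own code decides whether the content includes PHI.
    if workspace == "efs" and contains_phi:
        raise ValueError("Do not send PHI to a workspace that uses EFS")
    return urllib.request.Request(
        MESSAGES_URL,
        data=json.dumps(params).encode("utf-8"),
        headers={
            # The API key determines which workspace handles the request.
            "x-api-key": os.environ[KEY_ENV_VARS[workspace]],
            "anthropic-version": "2026-10-21",
            "content-type": "application/json",
        },
        method="POST",
    )


def unbatch(batch_requests, workspace, contains_phi=False):
    """Map each batch entry's custom_id to a standalone Messages API request."""
    return {
        item["custom_id"]: build_request(workspace, item["params"], contains_phi)
        for item in batch_requests
    }
```

To send a request, pass it to `urllib.request.urlopen`. The PHI check only blocks the EFS workspace. It doesn’t confirm that the other workspace is suitable for PHI.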

## Access and review

<AccordionGroup>
  <Accordion title="Who at Anthropic reviews my data?">
    Automated safety monitoring checks your traffic, and no person sees your content at that step. With EFS, Anthropic Human Review is always off. On Anthropic-managed storage with Anthropic Human Review turned on, a small, specialized team at Anthropic can review what automated safety monitoring finds. See [when automated safety monitoring accesses your data](https://platform.claude.com/docs/en/manage-claude/enterprise-frontier-safeguards/human-review-and-access-transparency#who-at-anthropic-can-access-your-data).
  </Accordion>

  <Accordion title="How do I know if Anthropic personnel access my data?">
    Access Transparency records access to your data by Anthropic personnel, within [the scope it covers](https://platform.claude.com/docs/en/manage-claude/access-transparency#what-access-transparency-covers). On Claude Platform, it has no records for data in customer-owned storage. See [Check Access Transparency](https://platform.claude.com/docs/en/manage-claude/enterprise-frontier-safeguards/human-review-and-access-transparency#check-access-transparency).
  </Accordion>

  <Accordion title="Can I add my own classifiers?">
    No. Anthropic’s automated safety monitoring checks your traffic.
  </Accordion>
</AccordionGroup>
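
If you keep an inventory of your workspaces, the review rules above can be encoded as a simple lookup. This is a rough sketch for Claude Platform only, assuming you record each workspace’s settings yourself. The `Workspace` class, its fields, and both functions are hypothetical and aren’t part of any Anthropic API.

```python
from dataclasses import dataclass


@dataclass(frozen=True)
class Workspace:
    """Hypothetical record of one Claude Platform workspace's settings."""

    uses_efs: bool  # EFS workspaces use customer-owned storage.
    anthropic_human_review: bool = False

    def __post_init__(self):
        # With EFS, Anthropic Human Review is always off.
        if self.uses_efs and self.anthropic_human_review:
            raise ValueError("Anthropic Human Review is always off with EFS")


def who_reviews_findings(workspace):
    """Return who reviews what automated safety monitoring finds."""
    if workspace.anthropic_human_review:
        return "Anthropic"
    return "your organization"


def may_have_access_transparency_records(workspace):
    """Return False when the data is in customer-owned storage.

    True only means records are possible. They still depend on what
    Access Transparency covers.
    """
    return not workspace.uses_efs
```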

## Storage and keys

<AccordionGroup>
  <Accordion title="Which cloud providers does customer-owned storage support?">
    Your bucket’s provider depends on where you use Claude:

    * **Claude Platform:** Amazon S3 or Google Cloud Storage.
    * **[Claude Platform on AWS](https://platform.claude.com/docs/en/build-with-claude/claude-platform-on-aws):** Amazon S3.
    * **[Claude Models on Google Cloud (Anthropic managed)](https://platform.claude.com/docs/en/build-with-claude/claude-models-on-google-cloud/anthropic-managed):** Google Cloud Storage.

    See [Set up customer-owned storage](https://platform.claude.com/docs/en/manage-claude/enterprise-frontier-safeguards/external-storage) or [Set up customer-owned storage on Google Cloud Storage](https://platform.claude.com/docs/en/manage-claude/enterprise-frontier-safeguards/external-storage#google-cloud-storage).
  </Accordion>

  <Accordion title="Can I change what’s in my bucket?">
    Only to write your team’s [response files](https://platform.claude.com/docs/en/manage-claude/enterprise-frontier-safeguards/safety-case-files#response-file), if your bucket receives [Safety Cases](https://platform.claude.com/docs/en/manage-claude/enterprise-frontier-safeguards/faq#glossary). Don’t write anything else to your bucket, and leave the rest of its contents as they are. For an Amazon S3 bucket, see [Give your team access to the bucket](https://platform.claude.com/docs/en/manage-claude/enterprise-frontier-safeguards/external-storage#let-your-team-read-the-bucket) and [What removes data from your bucket](https://platform.claude.com/docs/en/manage-claude/enterprise-frontier-safeguards/external-storage-manage#what-removes-data).
  </Accordion>

  <Accordion title="Can several Anthropic organizations share an AWS account?">
    Yes. See [Create and connect your bucket](https://platform.claude.com/docs/en/manage-claude/enterprise-frontier-safeguards/external-storage#create-the-bucket-and-roles).

    Each organization needs its own bucket with [its own KMS key](https://platform.claude.com/docs/en/manage-claude/enterprise-frontier-safeguards/customer-managed-keys#if-you-use-your-own-bucket). Using a bucket [ties it to one organization](https://platform.claude.com/docs/en/manage-claude/enterprise-frontier-safeguards/external-storage#before-you-begin).
  </Accordion>

  <Accordion title="Can I connect more than one bucket in the same AWS account?">
    Yes. Each bucket needs its own CloudFormation stack or its own Terraform folder. See [Create and connect your bucket](https://platform.claude.com/docs/en/manage-claude/enterprise-frontier-safeguards/external-storage#create-the-bucket-and-roles).
  </Accordion>

  <Accordion title="Can each workspace use its own bucket?">
    On Claude Platform and Claude Platform on AWS, yes. Select each workspace’s bucket in the Claude Console. For Google Cloud Storage, talk to your Anthropic account team first, because [Anthropic limits the number of buckets and workspaces](https://platform.claude.com/docs/en/manage-claude/enterprise-frontier-safeguards/external-storage#gcs-use-your-bucket-in-a-workspace).
  </Accordion>

  <Accordion title="Can I keep Transcripts and Safety Cases in a different bucket from my Sealed Safety Data?">
    Plan on one bucket for both. If a workspace uses both [**Sealed Safety Data storage** and **Safety Case and Transcript storage**](https://platform.claude.com/docs/en/manage-claude/enterprise-frontier-safeguards/customer-owned-storage#the-two-storage-settings), select the same bucket for each. If you select a different bucket, it might not receive Transcripts and Safety Cases, even if the save succeeds. See [Transcripts and Safety Cases in your bucket](https://platform.claude.com/docs/en/manage-claude/enterprise-frontier-safeguards/external-storage#case-and-transcript-bucket).
  </Accordion>

  <Accordion title="What happens to my data if I stop using customer-owned storage?">
    EFS requires customer-owned storage, so a workspace that stops using it leaves EFS. For what happens to your data and the order of the steps, see [Change or stop using your bucket](https://platform.claude.com/docs/en/manage-claude/enterprise-frontier-safeguards/external-storage-manage#change-or-stop-using-your-bucket).

    After you [stop using a bucket](https://platform.claude.com/docs/en/manage-claude/enterprise-frontier-safeguards/external-storage-manage#change-or-stop-using-your-bucket), [delete its storage destination](https://platform.claude.com/docs/en/manage-claude/enterprise-frontier-safeguards/external-storage-manage#delete-a-storage-destination) if you can. If you can’t delete it, talk to your Anthropic account team before you remove Anthropic’s access to the bucket. This applies even after everything in the bucket is past the retention period.
  </Accordion>

  <Accordion title="What changes when I attach a customer-managed key?">
    [Attaching a key](https://platform.claude.com/docs/en/manage-claude/enterprise-frontier-safeguards/customer-managed-keys#attach-a-customer-managed-key) turns off some features and is permanent. First, check [what’s turned off](https://platform.claude.com/docs/en/manage-claude/cmek-coverage-claude-platform#turned-off-or-changed) and read [Before you attach a key](https://platform.claude.com/docs/en/manage-claude/enterprise-frontier-safeguards/customer-managed-keys#before-you-attach-a-key).
  </Accordion>
</AccordionGroup>
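
A save can succeed even when the bucket choice is wrong, so it may help to check a storage plan before you apply it. The following is a minimal sketch of such a check, assuming you describe each workspace in your own records. It covers the supported providers, one organization per bucket, one bucket for both storage settings, and the Case bucket requirement listed in the glossary. The platform and provider labels, `WorkspacePlan`, and `check_plans` are hypothetical.

```python
from dataclasses import dataclass
from typing import Optional

# Hypothetical labels for each platform and its supported bucket providers.
ALLOWED_PROVIDERS = {
    "claude-platform": {"s3", "gcs"},
    "claude-platform-on-aws": {"s3"},
    "google-cloud-anthropic-managed": {"gcs"},
}
# Platforms where EFS requires a Case bucket.
CASE_BUCKET_REQUIRED = {"claude-platform-on-aws", "google-cloud-anthropic-managed"}


@dataclass(frozen=True)
class WorkspacePlan:
    """Hypothetical description of one workspace's planned storage."""

    name: str
    organization: str
    platform: str
    provider: str
    safety_data_bucket: str
    case_bucket: Optional[str] = None


def check_plans(plans):
    """Return a list of problems. An empty list means no rule here was broken."""
    problems = []
    owners = {}  # (provider, bucket) -> first organization that uses it
    for plan in plans:
        if plan.provider not in ALLOWED_PROVIDERS[plan.platform]:
            problems.append(f"{plan.name}: provider not supported on this platform")
        if plan.case_bucket is None:
            if plan.platform in CASE_BUCKET_REQUIRED:
                problems.append(f"{plan.name}: Case bucket required")
        elif plan.case_bucket != plan.safety_data_bucket:
            problems.append(f"{plan.name}: use one bucket for both settings")
        key = (plan.provider, plan.safety_data_bucket)
        if owners.setdefault(key, plan.organization) != plan.organization:
            problems.append(f"{plan.name}: bucket belongs to another organization")
    return problems
```

This check doesn’t cover KMS keys or the limits on Google Cloud Storage buckets and workspaces, so review those separately.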

## EFS on Claude Platform on AWS

To set up EFS on Claude Platform on AWS, follow [Set up Enterprise Frontier Safeguards on Claude Platform on AWS](https://platform.claude.com/docs/en/manage-claude/enterprise-frontier-safeguards/setup-claude-platform-on-aws). Customer-managed encryption keys are available there with AWS KMS. Access Transparency turns on for one workspace at a time. See [Check Access Transparency](https://platform.claude.com/docs/en/manage-claude/enterprise-frontier-safeguards/human-review-and-access-transparency#check-access-transparency).

## EFS on Claude Models on Google Cloud (Anthropic managed)

To set up EFS on [Claude Models on Google Cloud (Anthropic managed)](https://platform.claude.com/docs/en/build-with-claude/claude-models-on-google-cloud/anthropic-managed), follow [Set up Enterprise Frontier Safeguards on Claude Models on Google Cloud (Anthropic managed)](https://platform.claude.com/docs/en/manage-claude/enterprise-frontier-safeguards/setup-claude-models-on-google-cloud-anthropic-managed). Your bucket is in Google Cloud Storage, and your customer-managed encryption keys are in Google Cloud KMS. For the keys, see [Set up CMEK with Google Cloud KMS](https://platform.claude.com/docs/en/manage-claude/cmek-google-cloud-kms).

## If your key or bucket stops working

On Claude Platform, if your key is revoked or disabled after [it has taken effect](https://platform.claude.com/docs/en/manage-claude/cmek-how-it-works#when-your-key-takes-effect), requests can keep succeeding for up to an hour. After that, requests to the workspace fail. To recover, see [If your key stops working](https://platform.claude.com/docs/en/manage-claude/enterprise-frontier-safeguards/customer-managed-keys#if-your-key-stops-working).
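
Because of this window, a successful request shortly after revocation doesn’t show that the key still works. A monitoring script might interpret results as in the sketch below, assuming you know when the key was revoked or disabled. The function name and return labels are hypothetical.

```python
from datetime import datetime, timedelta

# Requests can keep succeeding for up to an hour after the key stops working.
SUCCESS_WINDOW = timedelta(hours=1)


def interpret_result(revoked_at: datetime, sent_at: datetime, succeeded: bool) -> str:
    """Label a request sent after the key was revoked or disabled (hypothetical helper)."""
    if not succeeded:
        # Consistent with the revocation, though other errors can also cause failures.
        return "failed"
    if sent_at - revoked_at <= SUCCESS_WINDOW:
        # Success inside the window says nothing about the key's state.
        return "inconclusive"
    # Requests are expected to fail by now, so check the key and the workspace.
    return "unexpected success"
```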

If Anthropic can’t write to your bucket, see [If your bucket stops working](https://platform.claude.com/docs/en/manage-claude/enterprise-frontier-safeguards/external-storage-manage#if-your-bucket-stops-working). For a Google Cloud Storage bucket, see [If your Cloud Storage bucket stops working](https://platform.claude.com/docs/en/manage-claude/enterprise-frontier-safeguards/external-storage#gcs-if-your-bucket-stops-working).

## How long changes take

Plan your checks and your move to production around these times:

| Change | How long it takes |
| ----- | ----- |
| A new workspace, or one with no bucket, [starts using customer-owned storage](https://platform.claude.com/docs/en/manage-claude/enterprise-frontier-safeguards/external-storage#how-long-changes-take) | Usually within 10 minutes, but it can take longer. Once the first new object arrives in your bucket, wait 10 more minutes. |
| [Access Transparency starts recording](https://platform.claude.com/docs/en/manage-claude/enterprise-frontier-safeguards/human-review-and-access-transparency#check-access-transparency) after it turns on | Within 2 hours |
| An Access Transparency event arrives in your Activity Feed | Within 2 business days of the access it records |
| A [customer-managed key](https://platform.claude.com/docs/en/manage-claude/enterprise-frontier-safeguards/customer-managed-keys#attach-a-customer-managed-key) takes effect on a workspace that already serves traffic | Up to a day |
| A change to [Anthropic Human Review](https://platform.claude.com/docs/en/manage-claude/enterprise-frontier-safeguards/human-review-and-access-transparency#turn-off-anthropic-human-review) applies | Up to 2 hours |
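
The times in this table can be turned into a schedule for your checks. The following is a minimal sketch that assumes “a day” means 24 hours and that business days are Monday through Friday with no holidays. For storage, it counts from when the first new object arrives in your bucket, because the time before that can vary. The change labels and function names are hypothetical.

```python
from datetime import datetime, timedelta

# Hypothetical labels mapped to the waits in the table.
WAITS = {
    "first_object_in_bucket": timedelta(minutes=10),
    "access_transparency_on": timedelta(hours=2),
    "key_attached_to_active_workspace": timedelta(days=1),  # Assumed 24 hours.
    "human_review_changed": timedelta(hours=2),
}


def add_business_days(start: datetime, days: int) -> datetime:
    """Advance by weekdays only. Assumes no holidays."""
    current = start
    while days > 0:
        current += timedelta(days=1)
        if current.weekday() < 5:  # Monday is 0, Friday is 4.
            days -= 1
    return current


def event_due_by(accessed_at: datetime) -> datetime:
    """Latest expected arrival of an Access Transparency event."""
    return add_business_days(accessed_at, 2)


def ready_at(changes: dict) -> datetime:
    """Time when the longest wait among the given changes has passed."""
    return max(at + WAITS[name] for name, at in changes.items())
```

For example, if you attach a key to a workspace that already serves traffic and change Anthropic Human Review at the same time, the key’s wait of up to a day sets the schedule.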

## Glossary

| Term | Meaning |
| ----- | ----- |
| Claude Platform | The Claude API, set up in the Claude Console. |
| Automated safety monitoring | Automated systems that look for patterns of misuse across many requests. With EFS, they analyze data stored in your cloud account, and your team reviews any findings. |
| Sealed Safety Data | Prompts, responses, and model reasoning, encrypted in Anthropic’s format. Your team can’t read it, even in your own bucket. See [What’s stored, and where](https://platform.claude.com/docs/en/manage-claude/enterprise-frontier-safeguards/customer-owned-storage#what-is-stored). |
| Transcript | A readable copy of a prompt and response, for your team to read. |
| Safety Correspondence | Safety Cases, Safety Notices, and your Safety Case Responses. It never includes prompts or responses. |
| Safety data bucket | The bucket in your own cloud account that a workspace uses for Sealed Safety Data. You select it under **Sealed Safety Data storage** on the workspace’s [Data retention](https://platform.claude.com/data-controls/retention) page. EFS requires one. |
| Case bucket | The bucket where Anthropic sends a workspace’s Transcripts and Safety Cases, in a form that your team can read. You select it under [**Safety Case and Transcript storage**](https://platform.claude.com/docs/en/manage-claude/enterprise-frontier-safeguards/customer-owned-storage#the-two-storage-settings). EFS requires one on Claude Models on Google Cloud (Anthropic managed) and Claude Platform on AWS. One bucket can be both the Safety data bucket and the Case bucket, so plan to use one for both. |
| Legacy ZDR | [ZDR](https://platform.claude.com/docs/en/manage-claude/api-and-data-retention) with real-time safeguards but without automated safety monitoring. Anthropic doesn’t store prompts or responses after the API response is returned, except where needed to comply with law or combat misuse. |
| Anthropic-managed storage | Storage that Anthropic runs. Workspaces on the **Anthropic managed** card in the Claude Console use it. |
| Anthropic managed | A card in the Claude Console for workspaces that use Anthropic-managed storage. It’s the default for the Claude models that [require 30-day data retention](https://platform.claude.com/docs/en/manage-claude/api-and-data-retention#model-specific-data-retention-requirements). |
| Enterprise Data Controls | A set of features for EFS-eligible workspaces that use Anthropic-managed storage instead of EFS. You can use a customer-managed key (CMEK) and, on Claude Platform, turn off Anthropic Human Review. Anthropic still stores your Sealed Safety Data, so this setup isn’t EFS and isn’t ZDR. See [Enterprise Data Controls](https://platform.claude.com/docs/en/manage-claude/enterprise-frontier-safeguards/overview#enterprise-data-controls). |
| Customer-owned storage | Storing your Sealed Safety Data in a bucket in your own cloud account. See [Set up customer-owned storage](https://platform.claude.com/docs/en/manage-claude/enterprise-frontier-safeguards/external-storage) or [Set up customer-owned storage on Google Cloud Storage](https://platform.claude.com/docs/en/manage-claude/enterprise-frontier-safeguards/external-storage#google-cloud-storage). |
| Customer-managed key | An encryption key in your own key management service that encrypts your data. Also called CMEK. See [Use a customer-managed key](https://platform.claude.com/docs/en/manage-claude/enterprise-frontier-safeguards/customer-managed-keys). |
| Human Review | Also called Anthropic Human Review. On Claude Platform with Anthropic-managed storage, if the Claude Console shows **Who reviews flagged cases?**, selecting **Anthropic** turns it on and selecting **My organization** turns it off. With it on, a small, specialized team at Anthropic can review what automated safety monitoring finds. With EFS, it’s always off. See [where you can turn off Anthropic Human Review](https://platform.claude.com/docs/en/manage-claude/enterprise-frontier-safeguards/human-review-and-access-transparency#turn-off-anthropic-human-review). |
| Access Transparency | A record of access to your data by Anthropic personnel, available through the Compliance API. See [what Access Transparency covers](https://platform.claude.com/docs/en/manage-claude/access-transparency#what-access-transparency-covers). |
| Safety Case | A record that Anthropic may open when automated safety monitoring finds a potential violation of Anthropic’s Usage Policy in a workspace without Anthropic Human Review. It lists the related Transcripts by identifier. [Review Safety Cases](https://platform.claude.com/docs/en/manage-claude/enterprise-frontier-safeguards/flagged-cases) says which workspaces get one. |
| Storage destination | A bucket that you connect under **Storage destinations** on the [Data retention](https://platform.claude.com/data-controls/retention) page in the Claude Console. You select one for a workspace under **Sealed Safety Data storage** or **Safety Case and Transcript storage**. |
| Anthropic-managed key | The key Anthropic uses to encrypt your data when you don’t attach your own. |

## Reference

For API details, see [Customer-managed keys in the Admin API](https://platform.claude.com/docs/en/api/organization/external_keys), the [Compliance API](https://platform.claude.com/docs/en/manage-claude/compliance-api), and [Access Transparency](https://platform.claude.com/docs/en/manage-claude/access-transparency).