---
title: Enterprise Frontier Safeguards on Amazon Bedrock
url: https://platform.claude.com/docs/en/manage-claude/enterprise-frontier-safeguards/setup-amazon-bedrock
description: Find AWS's setup guide for Enterprise Frontier Safeguards on Amazon Bedrock.
---

To use [Enterprise Frontier Safeguards](https://platform.claude.com/docs/en/manage-claude/enterprise-frontier-safeguards/overview) (EFS) on Amazon Bedrock, get access and set it up through AWS, not in the Claude Console. EFS on Bedrock is in beta.

To offer EFS to your own customers, follow [Offer Enterprise Frontier Safeguards on Amazon Bedrock](https://platform.claude.com/docs/en/manage-claude/enterprise-frontier-safeguards/platforms-amazon-bedrock) instead of this page.

Do not use EFS for traffic that includes protected health information (PHI), even if you have a Business Associate Agreement (BAA) with your cloud provider. If your company has a BAA with Anthropic, EFS is not currently available to your organization on Bedrock.

<Warning>
  EFS is live only after you connect your own Amazon S3 bucket, even if Bedrock already shows EFS as `enabled`. Until then, Bedrock stores copies of your prompts and responses in storage that AWS manages, and that setup isn’t EFS.
</Warning>

Before you set up EFS for Claude Opus 5.6, check [how data retention works for that model on Bedrock](https://platform.claude.com/docs/en/build-with-claude/claude-on-amazon-bedrock-legacy#data-retention). If AWS confirms that zero data retention is on for that model, you don’t need a bucket for it. Don’t assume that this applies to other models. Ask AWS before you use them without a bucket.
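
The PHI, BAA, and bucket rules above can be sketched as a preflight check. This is a minimal sketch, assuming you record each fact yourself. `Deployment`, its fields, and `efs_blockers` are hypothetical names, not part of any AWS or Anthropic API, and the code doesn’t call AWS.

```python
from dataclasses import dataclass


@dataclass(frozen=True)
class Deployment:
    """Facts you record by hand. All names here are hypothetical, not API fields."""

    model: str  # Display name of the model, not a Bedrock model ID
    includes_phi: bool
    has_anthropic_baa: bool
    own_bucket_connected: bool
    aws_confirmed_zero_retention: bool


def efs_blockers(deployment: Deployment) -> list[str]:
    """Return the issues to resolve before relying on EFS on Bedrock."""
    blockers = []
    if deployment.includes_phi:
        # Applies even if you have a BAA with your cloud provider.
        blockers.append("Traffic includes PHI")
    if deployment.has_anthropic_baa:
        blockers.append("Company has a BAA with Anthropic")

    # The bucket exception covers one model, and only after AWS confirms it.
    bucket_optional = (
        deployment.model == "Claude Opus 5.6"
        and deployment.aws_confirmed_zero_retention
    )
    if not deployment.own_bucket_connected and not bucket_optional:
        blockers.append("Connect your own S3 bucket or ask AWS first")
    return blockers


example = Deployment(
    model="Claude Opus 5.6",
    includes_phi=False,
    has_anthropic_baa=False,
    own_bucket_connected=False,
    aws_confirmed_zero_retention=True,
)
print(efs_blockers(example))  # prints []
```

The check has no input for the `enabled` status in Bedrock, because that status alone doesn’t tell you that EFS is live.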

To set up EFS, follow [AWS’s setup guide](https://docs.aws.amazon.com/bedrock/latest/userguide/anthropic-efs-enterprise-data-controls.html). Also use the AWS guide for storage, keys, and Safety Cases, because the other EFS pages on this site describe the Claude Console.

To use the Cyber Verification Program, check [what the program requires on Bedrock](https://platform.claude.com/docs/en/manage-claude/enterprise-frontier-safeguards/cyber-verification-program#amazon-bedrock).

During the beta, some controls and data retention behavior on Bedrock can differ from what the EFS pages on this site describe. Ask AWS for details.