---
title: Enterprise Frontier Safeguards on Google Cloud's Agent Platform
url: https://platform.claude.com/docs/en/manage-claude/enterprise-frontier-safeguards/setup-google-cloud-agent-platform
description: Get access to Enterprise Frontier Safeguards on Google Cloud's Agent Platform, and find the API that sets a project's keys and buckets.
---

With [Enterprise Frontier Safeguards](https://platform.claude.com/docs/en/manage-claude/enterprise-frontier-safeguards/overview) (EFS), Cloud Storage buckets in your Google Cloud project hold encrypted copies of the prompts and responses that EFS covers. EFS is in beta. For supported models and enrollment steps, see [Google’s EFS documentation](https://docs.cloud.google.com/gemini-enterprise-agent-platform/models/partner-models/claude/enterprise-frontier-safeguards).

To offer EFS to your own customers, follow the [Google Cloud setup steps for platforms](https://platform.claude.com/docs/en/manage-claude/enterprise-frontier-safeguards/platforms-claude-on-google-cloud) instead.

Access Transparency doesn’t cover your requests to Claude Models on Google Cloud (Google managed).

Do not use EFS for traffic that includes protected health information (PHI), even if you have a Business Associate Agreement (BAA) with your cloud provider. If your company has a BAA with Anthropic, EFS is not currently available for your organization on this platform.

To set up EFS, contact your Anthropic account team for access and the setup guide. If you don’t have an account team, contact the [Anthropic sales team](https://claude.com/contact-sales). Before you start setup, tell the team if data retention or data sharing is turned on for any Claude model in your projects. EFS covers only the endpoints and models that the setup guide lists, and it doesn’t cover batch prediction.
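
You can encode the PHI rule and the coverage limits as a check in your own application. The following is a minimal sketch, not part of any SDK. The `Request` type, the `efs_exclusions` helper, and the endpoint and model names are hypothetical, and the sketch assumes that your application already knows whether a request contains PHI. Replace the placeholder sets with the values in your setup guide.

```python
from dataclasses import dataclass

# Hypothetical placeholders: copy the real values from your setup guide.
COVERED_ENDPOINTS = {"example-endpoint"}
COVERED_MODELS = {"example-model"}


@dataclass(frozen=True)
class Request:
    """Hypothetical description of a request (not an SDK type)."""

    endpoint: str
    model: str
    is_batch_prediction: bool
    contains_phi: bool  # Assumption: your application classifies this itself.


def efs_exclusions(request: Request) -> list:
    """Return the reasons EFS must not be used for, or doesn't cover, a request."""
    reasons = []
    if request.contains_phi:
        reasons.append("contains PHI: do not use EFS")
    if request.is_batch_prediction:
        reasons.append("batch prediction is not covered")
    if request.endpoint not in COVERED_ENDPOINTS:
        reasons.append("endpoint is not listed in the setup guide")
    if request.model not in COVERED_MODELS:
        reasons.append("model is not listed in the setup guide")
    return reasons


batch = Request("example-endpoint", "example-model", True, False)
print(efs_exclusions(batch))  # ['batch prediction is not covered']
```

An empty list means only that none of these four checks applies. It doesn’t confirm that your project is enrolled.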

Also ask your account team about storage, keys, Transcripts, and Safety Cases, because the other EFS pages describe the Claude Console rather than this platform.

To use the Cyber Verification Program, check [the program’s requirements for this platform](https://platform.claude.com/docs/en/manage-claude/enterprise-frontier-safeguards/cyber-verification-program#agent-platform).

## Set a project’s keys and buckets

Use the [data controls API](https://platform.claude.com/docs/en/api/beta/organization/providers/google/projects/data_controls), which is in beta, to set your project’s Cloud Storage buckets and optional Cloud KMS keys. You call it on the Claude API, not on Agent Platform. To use it, you need:

* A Claude Console organization that isn’t managed through a cloud provider
* Proof that you own each project that sends requests or holds a key or bucket
* Anthropic’s approval to set keys and buckets

The setup guide from your account team has the full steps, including how to meet these requirements. After you set a bucket, EFS doesn’t use it until you opt your project in, as the guide describes.
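
The three requirements and the opt-in step can be tracked as a small checklist. This is a minimal sketch for your own records and doesn’t call any API. The `SetupState` type, its fields, both helper functions, and the project IDs are hypothetical, and you fill in the values yourself.

```python
from dataclasses import dataclass


@dataclass(frozen=True)
class SetupState:
    """Hypothetical record of setup progress (not an API object)."""

    org_managed_through_cloud_provider: bool
    approved_by_anthropic: bool
    # Every project that sends requests or holds a key or bucket.
    projects_in_scope: frozenset
    projects_with_proven_ownership: frozenset
    bucket_set: bool
    opted_in: bool


def unmet_requirements(state: SetupState) -> list:
    """List what is still missing before you can set keys and buckets."""
    missing = []
    if state.org_managed_through_cloud_provider:
        missing.append("use an organization not managed through a cloud provider")
    unproven = state.projects_in_scope - state.projects_with_proven_ownership
    missing.extend(f"prove ownership of {project}" for project in sorted(unproven))
    if not state.approved_by_anthropic:
        missing.append("get Anthropic's approval")
    return missing


def waiting_for_opt_in(state: SetupState) -> bool:
    """True when a bucket is set but EFS doesn't use it yet."""
    return state.bucket_set and not state.opted_in


# Hypothetical project IDs: one sends requests, the other holds the key.
state = SetupState(
    org_managed_through_cloud_provider=False,
    approved_by_anthropic=True,
    projects_in_scope=frozenset({"example-app", "example-keys"}),
    projects_with_proven_ownership=frozenset({"example-app"}),
    bucket_set=False,
    opted_in=False,
)
print(unmet_requirements(state))  # ['prove ownership of example-keys']
```

The example flags `example-keys` because ownership proof applies to a project that only holds a key, not just to projects that send requests.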

### Keep an old key or bucket working

<Warning>
  After you replace, remove, or turn off a key or bucket setting, keep that key or bucket working in Google Cloud, with the access that you granted. Anthropic still needs it for the data already stored.
</Warning>

To see how long to keep an old key or bucket, [retrieve the project’s data controls](https://platform.claude.com/docs/en/api/beta/organization/providers/google/projects/data_controls/retrieve). The key or bucket moves to `retired_keys` (java, php: `retiredKeys`; csharp, go: `RetiredKeys`) or `retired_buckets` (java, php: `retiredBuckets`; csharp, go: `RetiredBuckets`) only after EFS stops using it for new data. Until it appears there, EFS might still use it, so leave it in place. After it appears, keep it until the `expires_at` (java, php: `expiresAt`; csharp, go: `ExpiresAt`) time listed for it.
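
The following minimal sketch applies this rule to a response that you already retrieved and parsed as JSON. In the response, `retired_keys` is a list under `cmek`, and each entry has an `external_key_id`. `retired_buckets` is a list under `storage`, and each entry has a `bucket_name`. Entries in both lists have an `expires_at` timestamp. The `must_keep` helper and the sample values are hypothetical, so check the API reference for the full response shape.

```python
from datetime import datetime, timezone


def parse_timestamp(value: str) -> datetime:
    # Python before 3.11 doesn't accept a trailing "Z".
    return datetime.fromisoformat(value.replace("Z", "+00:00"))


def must_keep(data_controls: dict, name: str, now: datetime) -> bool:
    """Return True if the key or bucket must stay working at time `now`."""
    # Retired keys are under "cmek", and retired buckets are under "storage".
    retired = (
        data_controls["cmek"]["retired_keys"]
        + data_controls["storage"]["retired_buckets"]
    )
    expirations = [
        parse_timestamp(entry["expires_at"])
        for entry in retired
        if name in (entry.get("external_key_id"), entry.get("bucket_name"))
    ]
    if not expirations:
        # Not listed as retired: EFS might still use it for new data.
        return True
    # Listed as retired: keep it until the latest expiration has passed.
    return now < max(expirations)


# Part of a response, with sample values.
sample = {
    "cmek": {"retired_keys": []},
    "storage": {
        "retired_buckets": [
            {"bucket_name": "example-old-bucket", "expires_at": "2030-01-31T00:00:00Z"}
        ]
    },
}
now = datetime(2030, 1, 1, tzinfo=timezone.utc)
print(must_keep(sample, "example-old-bucket", now))  # True
```

The helper returns `True` for any key or bucket that isn’t listed as retired. This errs toward keeping a resource longer than needed rather than removing one that Anthropic still needs.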