---
title: Set up Enterprise Frontier Safeguards on Claude Models on Google Cloud (Anthropic managed)
url: https://platform.claude.com/docs/en/manage-claude/enterprise-frontier-safeguards/setup-claude-models-on-google-cloud-anthropic-managed
description: Turn on Enterprise Frontier Safeguards for a workspace on Claude Models on Google Cloud (Anthropic managed), and choose its storage and key.
---

<Warning>
  Enterprise Frontier Safeguards is in beta. It’s available under your agreements with Anthropic, such as the Internal use only terms, the [Commercial Terms of Service](https://www.anthropic.com/legal/commercial-terms), and the [Service Specific Terms](https://www.anthropic.com/legal/service-specific-terms).
</Warning>

To set up [Enterprise Frontier Safeguards](https://platform.claude.com/docs/en/manage-claude/enterprise-frontier-safeguards/overview) (EFS), open the Claude Console from the Google Cloud console. EFS applies to every request to every model in a workspace where you turn it on. To decide which workspaces should use it, see [Plan your setup](https://platform.claude.com/docs/en/manage-claude/enterprise-frontier-safeguards/setup-claude-models-on-google-cloud-anthropic-managed#plan-your-setup).

Setup has three parts:

1. Add cloud resources: your storage bucket and encryption key.
2. Turn on EFS for a workspace.
3. Check your setup.

## Plan your setup

Plan your setup before you change any settings, because you can’t undo some of these choices.

First, decide which [workspaces](https://platform.claude.com/docs/en/manage-claude/workspaces) use Enterprise Frontier Safeguards. To use EFS for only some traffic, use separate workspaces. The Default Workspace can’t use EFS.

If your organization has a Legacy Zero Data Retention (ZDR) arrangement, use a new workspace for EFS, and select the **Enterprise Frontier Safeguards** card as you create it. In the Claude Console, you can’t select that card for an existing workspace on **Legacy ZDR**.

<Warning>
  EFS is not a [HIPAA-eligible service](https://platform.claude.com/docs/en/manage-claude/api-and-data-retention#hipaa-readiness) and is not covered under your Business Associate Agreement (BAA). Do not send protected health information (PHI) to a workspace that uses EFS.
</Warning>

For workloads with PHI, use a separate organization with HIPAA readiness turned on.

HIPAA readiness requires a BAA with Anthropic, and a BAA [rules out EFS on two other platforms](https://platform.claude.com/docs/en/manage-claude/enterprise-frontier-safeguards/setup-console#baa).
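
If you have many workloads to sort, it can help to write these planning rules down in the order they apply. This is a minimal sketch, not an Anthropic API: `Workload`, `plan_placement`, and the returned labels are hypothetical names for illustration.

```python
from dataclasses import dataclass


@dataclass(frozen=True)
class Workload:
    """Hypothetical planning record, not an Anthropic API object."""

    has_phi: bool    # Sends protected health information.
    needs_efs: bool  # Should be covered by EFS.


def plan_placement(workload: Workload, legacy_zdr: bool) -> str:
    """Hypothetical helper: suggest where a workload's traffic should go."""
    # PHI comes first: it must never reach a workspace that uses EFS.
    if workload.has_phi:
        return "separate organization with HIPAA readiness"
    # EFS covers every request in a workspace, so other traffic stays apart.
    if not workload.needs_efs:
        return "workspace without EFS"
    # An existing Legacy ZDR workspace can't select the EFS card.
    if legacy_zdr:
        return "new workspace with the EFS card selected at creation"
    return "EFS workspace other than the Default Workspace"
```

The PHI check runs first so that a workload with PHI never lands in an EFS workspace, even if it’s also marked as needing EFS.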

Finally, answer these questions:

<AccordionGroup>
  <Accordion title="Where should my bucket be, and what does it cost?">
    Choose the cloud account and region for your bucket before you start:

    * **Google Cloud Storage:** See [what the bucket and its project need](https://platform.claude.com/docs/en/manage-claude/enterprise-frontier-safeguards/external-storage#gcs-before-you-begin) and the [supported regions](https://platform.claude.com/docs/en/manage-claude/enterprise-frontier-safeguards/external-storage#supported-regions).

    Anthropic doesn’t charge for EFS, but your cloud provider bills you for storage, reads, writes, and key operations, plus any applicable network transfer. Anthropic reads and writes your bucket from its own regions, which can affect your network transfer costs.
  </Accordion>

  <Accordion title="Who on my team needs to be involved?">
    To set up EFS and review Safety Cases afterward, you need these people:

    | Who | What they do |
    | ----- | ----- |
    | A cloud admin | Runs the [Google Cloud Storage](https://platform.claude.com/docs/en/manage-claude/enterprise-frontier-safeguards/external-storage#gcs-create-the-bucket) setup file from the Claude Console. The file creates the bucket and a key and gives Anthropic access. |
    | An Organization Admin | In the Claude Console, connects the bucket, turns on EFS for each workspace, and attaches any key. |
    | Your reviewers | [Review Safety Cases](https://platform.claude.com/docs/en/manage-claude/enterprise-frontier-safeguards/flagged-cases). |
  </Accordion>
</AccordionGroup>

## Before you begin

To set up Enterprise Frontier Safeguards, you need the following:

* [`roles/claude.admin`](https://platform.claude.com/docs/en/build-with-claude/claude-models-on-google-cloud/anthropic-managed#using-the-claude-console) on the Google Cloud project whose organization will use EFS.
* [Access to EFS](https://platform.claude.com/docs/en/manage-claude/enterprise-frontier-safeguards/setup-claude-models-on-google-cloud-anthropic-managed#what-getting-access-changes) for your organization. Getting access can change settings that you can’t change back.
* To use your own key: [customer-managed keys turned on](https://platform.claude.com/docs/en/manage-claude/cmek#availability) for your organization.
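
One way to see who holds `roles/claude.admin` is to read the project’s IAM policy. This minimal sketch assumes that the `gcloud` CLI is installed and that you’re allowed to read the policy. The helper names are hypothetical.

```python
import json
import subprocess

ROLE = "roles/claude.admin"


def fetch_policy(project_id: str) -> dict:
    """Hypothetical helper: read a project's IAM policy with gcloud."""
    # Assumption: gcloud is installed and signed in.
    result = subprocess.run(
        ["gcloud", "projects", "get-iam-policy", project_id, "--format=json"],
        check=True,
        capture_output=True,
        text=True,
    )
    return json.loads(result.stdout)


def members_with_role(policy: dict, role: str = ROLE) -> set:
    """Hypothetical helper: collect members bound to a role in this policy."""
    return {
        member
        for binding in policy.get("bindings", [])
        if binding.get("role") == role
        for member in binding.get("members", [])
    }
```

For example, call `members_with_role(fetch_policy("my-project"))`, where `my-project` is a placeholder. The result covers only bindings on the project itself. It doesn’t include roles inherited from a folder or organization, expand group membership, or evaluate IAM conditions.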

To open the Claude Console, go to [Claude Platform](https://console.cloud.google.com/agent-platform/claude-platform) in the Google Cloud console and select your project. Then, select **Anthropic managed** and click **Open Claude Console**. Do this before you follow any Claude Console link on this page, because each link opens in the Anthropic organization that your browser is signed in to.

To check which organization you’re in, go to **Settings** > **Organization**. The **Google Cloud project number** row must show your project’s number, not its ID. If the page has no such row, you’re probably in another organization.
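
If you know only the project ID, you can look up the number and compare it with the value in the Claude Console. This minimal sketch assumes that the `gcloud` CLI is installed and signed in, and that you copy the Claude Console value by hand. The helper names are hypothetical.

```python
import subprocess
from typing import Optional


def project_number(project_id: str) -> str:
    """Hypothetical helper: look up a project's number from its ID."""
    # Assumption: gcloud is installed and signed in.
    result = subprocess.run(
        ["gcloud", "projects", "describe", project_id,
         "--format=value(projectNumber)"],
        check=True,
        capture_output=True,
        text=True,
    )
    return result.stdout.strip()


def is_expected_organization(shown: Optional[str], expected_number: str) -> bool:
    """Hypothetical helper: compare the Claude Console row with the number."""
    # None stands for a missing row, which suggests another organization.
    if shown is None:
        return False
    return shown.strip() == expected_number
```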

## What getting access changes

A BAA on its own doesn’t keep you from using EFS on this platform.

<Warning>
  Accepting the terms turns on the Compliance API for your organization, and for any other eligible organization linked to your [Verification Portal](https://portal.anthropic.com) profile.
</Warning>

Accepting the terms also lets an Organization Admin turn off Anthropic Human Review.

If your Anthropic account team has already given your organization access, skip this section.

Only eligible organizations can get Enterprise Frontier Safeguards. If Anthropic hasn’t approved yours, [apply for Enterprise Frontier Safeguards](https://platform.claude.com/docs/en/manage-claude/enterprise-frontier-safeguards/apply) first. These limits apply:

* EFS is for your organization’s internal use only, unless Anthropic approves your company to [offer EFS to your customers](https://platform.claude.com/docs/en/manage-claude/enterprise-frontier-safeguards/platforms).
* An organization with [HIPAA readiness](https://platform.claude.com/docs/en/manage-claude/api-and-data-retention#hipaa-readiness) turned on can’t get EFS.
* You can’t combine EFS with some Anthropic access programs, so tell your Anthropic account team or [Anthropic support](https://support.claude.com/en/articles/9015913-how-to-get-support) which programs your organizations use. You can combine it with the [Cyber Verification Program](https://platform.claude.com/docs/en/manage-claude/enterprise-frontier-safeguards/cyber-verification-program).

Accepting the terms affects more than the workspaces you plan to use. Review the main changes before you accept:

<AccordionGroup>
  <Accordion title="You can’t turn off Access Transparency once it’s on">
    [Access Transparency](https://platform.claude.com/docs/en/manage-claude/enterprise-frontier-safeguards/human-review-and-access-transparency#check-access-transparency) records Anthropic personnel access to the [data that Access Transparency covers](https://platform.claude.com/docs/en/manage-claude/access-transparency#what-access-transparency-covers). When it turns on depends on where you use Claude:

    * **Claude Platform or Claude Models on Google Cloud (Anthropic managed):** It turns on for one workspace at a time, when you turn on EFS, attach a customer-managed key, or turn off Anthropic Human Review for that workspace.
    * **Claude Platform on AWS:** It turns on for one workspace at a time, when you turn on EFS for the workspace or attach a customer-managed key to it.
    * **Any of these platforms, if you offer EFS to your customers:** [Different Access Transparency rules](https://platform.claude.com/docs/en/manage-claude/enterprise-frontier-safeguards/platforms-workspace-rules#when-it-turns-on) apply, but only in the organization that carries your customers’ traffic.

    To find out which of your organizations and workspaces have Access Transparency, ask your Anthropic account team.
  </Accordion>

  <Accordion title="The Compliance API turns on and starts recording activity">
    You can’t turn the Compliance API off yourself in a Claude Console organization that has Enterprise Frontier Safeguards. An organization that’s linked to your [Verification Portal](https://portal.anthropic.com) profile after you accept can get the Compliance API too.

    If a Claude Console organization has a [parent organization](https://platform.claude.com/docs/en/manage-claude/compliance-api-access#which-key-do-you-need), the Compliance API doesn’t spread to that parent or to the other organizations under it. To learn which key reads the organization’s activity, see [Linked Claude Console organizations with Enterprise Frontier Safeguards](https://platform.claude.com/docs/en/manage-claude/compliance-api-access#linked-organizations-with-efs).
  </Accordion>

  <Accordion title="Anthropic can copy data to your storage">
    After you get access, workspaces configured to retain data, either in Anthropic-managed storage or in your own bucket, may keep copies of your API requests and responses. Your team can read a copy only if you connect **Safety Case and Transcript storage** or if Anthropic [flags it for your review](https://platform.claude.com/docs/en/manage-claude/enterprise-frontier-safeguards/flagged-cases). Changing workspace or organization settings later doesn’t remove copies that were already kept.
  </Accordion>
</AccordionGroup>
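
Because Access Transparency can’t be turned off, you may want to check whether a planned change turns it on for a workspace. This minimal sketch restates the per-platform rules. The platform keys, change names, and function are hypothetical, and the sketch doesn’t cover an organization that carries your customers’ traffic.

```python
# Hypothetical labels for platforms and workspace changes.
_ALL_TRIGGERS = {"turn_on_efs", "attach_key", "turn_off_human_review"}

TRIGGERS = {
    "claude_platform": _ALL_TRIGGERS,
    "google_cloud_anthropic_managed": _ALL_TRIGGERS,
    "claude_platform_on_aws": {"turn_on_efs", "attach_key"},
}


def access_transparency_after(platform: str, already_on: bool, changes: set) -> bool:
    """Hypothetical helper: is Access Transparency on after these changes?"""
    # Once it's on for a workspace, no later change turns it off.
    if already_on:
        return True
    # Any one trigger for the platform is enough to turn it on.
    return bool(TRIGGERS[platform] & changes)
```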

### Accept the terms

You get access to EFS only after you accept the terms and Anthropic has a record that your organization doesn’t process PHI. That record [rules out HIPAA readiness](https://platform.claude.com/docs/en/manage-claude/enterprise-frontier-safeguards/setup-console#phi) for your organization.

If your company has both a Business Associate Agreement (BAA) with Anthropic and Legacy Zero Data Retention (ZDR), [use EFS in a new organization](https://platform.claude.com/docs/en/manage-claude/enterprise-frontier-safeguards/setup-console#baa). Don’t confirm that your current organization is free of PHI, either in the Verification Portal or through your account team.

Before you accept the terms, the Verification Portal can ask you to confirm the [program requirements](https://platform.claude.com/docs/en/manage-claude/enterprise-frontier-safeguards/setup-console#program-requirements).

To accept the terms, go to the [Programs](https://platform.claude.com/settings/programs) page in the Claude Console and click **Accept terms** on the **Enterprise Frontier Safeguards** card. If you don’t see **Accept terms** there, click **Open Verification Portal** on the same page, and then click **Accept terms** in the Verification Portal.

If the portal asks about PHI, follow its prompts. If it doesn’t, ask your Anthropic account team to add the record that your organization doesn’t process PHI.

Some cases need another step:

* If the portal’s **Enterprise Frontier Safeguards** card shows **Apply**, go to [Apply for Enterprise Frontier Safeguards](https://platform.claude.com/docs/en/manage-claude/enterprise-frontier-safeguards/apply).
* If the card shows **View**, your company already applied. If the application’s page shows **Finish setup**, click it to reach the terms. Otherwise, see [Wait for the decision](https://platform.claude.com/docs/en/manage-claude/enterprise-frontier-safeguards/apply#wait-for-the-decision).
* If you can’t open the portal or none of these cases explains why you have no access, ask your Anthropic account team or [contact support](https://support.claude.com/en/articles/9015913-how-to-get-support).
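
The cases in this section can be summarized as one decision. This is a minimal sketch for an internal runbook, not an Anthropic API. The function, its parameters, and the returned labels are hypothetical.

```python
from typing import Optional


def next_step(
    card_button: Optional[str],
    finish_setup_shown: bool = False,
    has_baa: bool = False,
    legacy_zdr: bool = False,
) -> str:
    """Hypothetical helper: map what the EFS card shows to a next step."""
    # With both a BAA and Legacy ZDR, don't continue in this organization.
    if has_baa and legacy_zdr:
        return "use EFS in a new organization"
    if card_button == "Accept terms":
        return "accept the terms"
    if card_button == "Apply":
        return "apply for EFS"
    if card_button == "View":
        # The company already applied; the application page decides the rest.
        return "click Finish setup" if finish_setup_shown else "wait for the decision"
    # None (the portal won't open) or any other state needs a person.
    return "contact your account team or support"
```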

## 1. Add cloud resources

To use Enterprise Frontier Safeguards, you need your own bucket. Your own encryption key is optional. Without one, a workspace uses an Anthropic-managed key. To add your bucket and key, go to the [Data retention](https://platform.claude.com/data-controls/retention) page in the Claude Console and select **Organization** at the top of the page.

To use your own key, create a [customer-managed key](https://platform.claude.com/docs/en/manage-claude/cmek-google-cloud-kms) in Google Cloud KMS, then register it with Anthropic under **Encryption keys**. In the linked guide, follow the **Claude Platform** tab and stop before **Attach the key to a workspace**. Don’t reuse your bucket’s own key, which you create with the bucket.
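
To confirm that the two keys differ, you can compare their Cloud KMS resource names. This minimal sketch assumes that you paste in both names and that both identify the project the same way. The helper names are hypothetical.

```python
import re

# Matches a Cloud KMS key name and stops before any /cryptoKeyVersions/ suffix.
KEY_NAME = re.compile(
    r"projects/[^/]+/locations/[^/]+/keyRings/[^/]+/cryptoKeys/[^/]+"
)


def crypto_key(resource_name: str) -> str:
    """Hypothetical helper: reduce a key or key version name to the key name."""
    match = KEY_NAME.match(resource_name.strip())
    if match is None:
        raise ValueError(f"Not a Cloud KMS key name: {resource_name!r}")
    return match.group(0)


def keys_are_separate(workspace_key: str, bucket_key: str) -> bool:
    """Hypothetical helper: True if the names refer to different keys."""
    # Assumption: both names use the same form of project identifier.
    return crypto_key(workspace_key) != crypto_key(bucket_key)
```

The check drops the version suffix because two versions of one key are still the same key.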

For customer-owned storage, use a new bucket that serves only this organization, or the bucket that this organization already has. Follow [Set up customer-owned storage on Google Cloud Storage](https://platform.claude.com/docs/en/manage-claude/enterprise-frontier-safeguards/external-storage?cloud=gcp#google-cloud-storage) to the end of [Create and test the bucket](https://platform.claude.com/docs/en/manage-claude/enterprise-frontier-safeguards/external-storage?cloud=gcp#gcs-create-the-bucket).

Cloud Audit Logs doesn’t record these changes on the Data retention page: changes to storage destinations, to the policy for new workspaces, and to a workspace’s storage, key, or Anthropic Human Review setting.

## 2. Turn on EFS for a workspace

To turn on Enterprise Frontier Safeguards, create a workspace. Then, select the **Enterprise Frontier Safeguards** card and your storage, add your own key if you use one, and save once.

Some organizations that already have access to EFS have one more step. If your organization has both a [Legacy Zero Data Retention (ZDR)](https://platform.claude.com/docs/en/manage-claude/enterprise-frontier-safeguards/faq#glossary) arrangement and a Business Associate Agreement (BAA) with Anthropic, the Claude Console shows a required checkbox about protected health information each time you turn on EFS for a workspace.

<Steps>
  <Step title="Create a workspace">
    Create a new workspace for EFS on the [Workspaces](https://platform.claude.com/settings/workspaces) page, even if you already have workspaces. The Default Workspace can’t use EFS.

    * **If you can select an Enterprise Frontier Safeguards card:** You can turn on EFS as you create the workspace. First, read the remaining steps. Then, select the card, your bucket under both storage settings, and your key if you use one. Create the workspace and go to [Check your setup](https://platform.claude.com/docs/en/manage-claude/enterprise-frontier-safeguards/setup-claude-models-on-google-cloud-anthropic-managed#check-your-setup).
    * **Otherwise, if your organization has a Legacy Zero Data Retention (ZDR) arrangement:** Don’t create the workspace. Check that your bucket passed **Test setup**. If it did, contact your Anthropic account team.
    * **Otherwise:** Create the workspace and continue with the next step.

    Don’t send requests to the workspace until you reach [Check your setup](https://platform.claude.com/docs/en/manage-claude/enterprise-frontier-safeguards/setup-claude-models-on-google-cloud-anthropic-managed#check-your-setup).
  </Step>

  <Step title="Select Enterprise Frontier Safeguards">
    Go to the [Data retention](https://platform.claude.com/data-controls/retention) page in the Claude Console. At the top of the page, switch from **Organization** to the workspace that you created for EFS. Then, select the **Enterprise Frontier Safeguards** card. Stay on this page for the remaining steps, and don’t save until the last one.

    If you can’t select the card, check that your bucket passed **Test setup**. If it did, contact your Anthropic account team.
  </Step>

  <Step title="Select your storage">
    Select your bucket under **Sealed Safety Data storage**. Then, select the same bucket under **Safety Case and Transcript storage**. If you don’t select a bucket under **Safety Case and Transcript storage**, your save fails.

    <Warning>
      Once a workspace uses your bucket, the bucket is tied to this organization, and you can’t delete its storage destination. Treat the tie as permanent.
    </Warning>

    Before you save, read [Use your Cloud Storage bucket in a workspace](https://platform.claude.com/docs/en/manage-claude/enterprise-frontier-safeguards/external-storage?cloud=gcp#gcs-use-your-bucket-in-a-workspace).

    To move to another bucket, ask your Anthropic account team first.

    If the Claude Console doesn’t show **Safety Case and Transcript storage**, contact your Anthropic account team before you save. If the Claude Console refuses your bucket, contact your account team before you connect another bucket. After you save a bucket under **Safety Case and Transcript storage**, you can’t clear that setting while the workspace uses EFS.

    <Warning>
      Check that the [Compliance API](https://platform.claude.com/docs/en/manage-claude/compliance-api) is on before you send requests, and keep it on. Requests that you send while it’s off might not have a Transcript, even after you turn it on. In another tab, find the **Compliance API** toggle on the [Compliance](https://platform.claude.com/data-controls/compliance) page.
    </Warning>
  </Step>

  <Step title="Attach a customer-managed key">
    To encrypt your data with your own key, select the key under **Encryption key**. Attaching a key is permanent, so read the [limitations of customer-managed keys](https://platform.claude.com/docs/en/manage-claude/cmek#what-you-commit-to) before you save or create the workspace.
  </Step>

  <Step title="Save">
    Save your changes. When you save or create the workspace with your bucket, the Claude Console turns off [Anthropic Human Review](https://platform.claude.com/docs/en/manage-claude/enterprise-frontier-safeguards/human-review-and-access-transparency#turn-off-anthropic-human-review) for the workspace. With EFS, Anthropic Human Review is always off.

    Once the change takes effect, [a small, specialized team at Anthropic](https://platform.claude.com/docs/en/manage-claude/enterprise-frontier-safeguards/human-review-and-access-transparency#who-at-anthropic-can-access-your-data) no longer reviews the workspace’s new prompts and responses. From then on, reviewing [Safety Cases](https://platform.claude.com/docs/en/manage-claude/enterprise-frontier-safeguards/flagged-cases) is your team’s job. [Monitor your bucket](https://platform.claude.com/docs/en/manage-claude/enterprise-frontier-safeguards/flagged-cases#set-up-alerts), because your 7 days to respond start when Anthropic sends a Safety Case.
  </Step>
</Steps>
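
Several of these choices are permanent, so a final review before you save can be worthwhile. This minimal sketch turns the steps into a checklist that you fill in by hand from what the Claude Console shows. `Selections`, its fields, and `problems_before_save` are hypothetical and don’t read any Anthropic API.

```python
from dataclasses import dataclass
from typing import List, Optional


@dataclass(frozen=True)
class Selections:
    """Hypothetical record of values copied from the Claude Console."""

    is_default_workspace: bool
    bucket_passed_test_setup: bool
    efs_card_selected: bool
    sealed_safety_data_bucket: Optional[str]
    case_and_transcript_bucket: Optional[str]
    compliance_api_on: bool


def problems_before_save(s: Selections) -> List[str]:
    """Hypothetical helper: list what to fix. An empty list means none found."""
    problems = []
    if s.is_default_workspace:
        problems.append("The Default Workspace can't use EFS.")
    if not s.bucket_passed_test_setup:
        problems.append("The bucket hasn't passed Test setup.")
    if not s.efs_card_selected:
        problems.append("Select the EFS card.")
    # Both storage settings must be set, and to the same bucket.
    if not s.sealed_safety_data_bucket or not s.case_and_transcript_bucket:
        problems.append("Select a bucket under both storage settings.")
    elif s.sealed_safety_data_bucket != s.case_and_transcript_bucket:
        problems.append("Use the same bucket for both storage settings.")
    # Requests sent while this is off might not have a Transcript.
    if not s.compliance_api_on:
        problems.append("The Compliance API must be on before you send requests.")
    return problems
```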

## 3. Check your setup

<Warning>
  Until [your bucket selection takes effect](https://platform.claude.com/docs/en/manage-claude/enterprise-frontier-safeguards/external-storage?cloud=gcp#confirm-that-objects-arrive), Sealed Safety Data might go to Anthropic-managed storage, even if your organization has a Legacy Zero Data Retention (ZDR) arrangement. Until then, send only test requests with no sensitive data to this workspace.
</Warning>

Send test requests to the workspace. Use the [new workspace’s ID](https://platform.claude.com/docs/en/build-with-claude/claude-models-on-google-cloud/anthropic-managed#find-your-workspace-id) in these requests, and in every later request that EFS should cover. Then, [confirm that objects arrive](https://platform.claude.com/docs/en/manage-claude/enterprise-frontier-safeguards/external-storage?cloud=gcp#confirm-that-objects-arrive) in your bucket. These objects are Sealed Safety Data, so they don’t confirm that Transcripts or Safety Cases reach your bucket.

Send nothing but test requests until 10 minutes after the first new object arrives under `safeguards-data/slab/` in your organization’s folder of the bucket. Keep your traffic on your existing workspaces until then. If another workspace already sends data to this bucket, new objects don’t show that this change took effect. In that case, ask your Anthropic account team before you send real traffic.
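
You can work out the end of the 10-minute wait from object creation times. This minimal sketch assumes that you have the `google-cloud-storage` package, permission to list objects, and the name of your organization’s folder. It also assumes that an object counts as new if it was created after you saved. The helper names are hypothetical.

```python
from datetime import datetime, timedelta
from typing import Iterable, List, Optional

WAIT = timedelta(minutes=10)


def slab_creation_times(bucket_name: str, org_folder: str) -> List[datetime]:
    """Hypothetical helper: list creation times of objects under the prefix."""
    # Assumption: google-cloud-storage is installed and credentials are set up.
    from google.cloud import storage

    prefix = f"{org_folder.rstrip('/')}/safeguards-data/slab/"
    blobs = storage.Client().list_blobs(bucket_name, prefix=prefix)
    return [blob.time_created for blob in blobs]


def wait_ends_at(
    created_times: Iterable[datetime],
    saved_at: datetime,
    bucket_is_shared: bool,
) -> Optional[datetime]:
    """Hypothetical helper: when the wait ends, or None if no new object yet."""
    # Objects from another workspace prove nothing about this change.
    if bucket_is_shared:
        raise RuntimeError("Shared bucket: ask your Anthropic account team.")
    # Assumption: "new" means created after you saved the workspace.
    new_times = [t for t in created_times if t > saved_at]
    if not new_times:
        return None
    return min(new_times) + WAIT
```

Pass a timezone-aware `saved_at`, such as `datetime.now(timezone.utc)` recorded when you save, because Python can’t order naive and aware times against each other.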

On the [Workspaces](https://platform.claude.com/settings/workspaces) page, select the workspace and check that **Cases, transcripts** under **Data retention** shows your bucket. If **Cases, transcripts** is missing or shows anything else, contact your Anthropic account team before you send real traffic.

## Next steps

<CardGroup cols={2}>
  <Card title="If your key stops working" icon="lock" href="https://platform.claude.com/docs/en/manage-claude/enterprise-frontier-safeguards/customer-managed-keys#if-your-key-stops-working">
    What happens to requests, and what to do.
  </Card>

  <Card title="If your bucket stops working" icon="database" href="https://platform.claude.com/docs/en/manage-claude/enterprise-frontier-safeguards/external-storage?cloud=gcp#gcs-if-your-bucket-stops-working">
    What happens to your data, and how to restore your bucket.
  </Card>

  <Card title="Stop using your bucket" icon="sliders" href="https://platform.claude.com/docs/en/manage-claude/enterprise-frontier-safeguards/external-storage?cloud=gcp#gcs-stop-using-your-bucket">
    Keep your data when you stop using your bucket.
  </Card>
</CardGroup>