---
title: Set up Enterprise Frontier Safeguards on Claude Platform
url: https://platform.claude.com/docs/en/manage-claude/enterprise-frontier-safeguards/setup-console
description: Turn on Enterprise Frontier Safeguards for a Claude Platform workspace and choose its storage and key.
---

<Warning>
  Enterprise Frontier Safeguards is in beta. It’s available under your agreements with Anthropic, such as the Internal use only terms, the [Commercial Terms of Service](https://www.anthropic.com/legal/commercial-terms), and the [Service Specific Terms](https://www.anthropic.com/legal/service-specific-terms).
</Warning>

You set up [Enterprise Frontier Safeguards](https://platform.claude.com/docs/en/manage-claude/enterprise-frontier-safeguards/overview) (EFS) in the Claude Console. EFS applies to every request to every model in a [workspace](https://platform.claude.com/docs/en/manage-claude/workspaces) where you turn it on. To decide which workspaces should use it, see [Plan your setup](https://platform.claude.com/docs/en/manage-claude/enterprise-frontier-safeguards/setup-console#plan-your-setup).

Setup has five parts:

1. Get access.
2. Add cloud resources: your storage buckets and encryption keys.
3. Turn on EFS for a workspace.
4. Optionally, set a policy for new workspaces.
5. Check your setup.

## Plan your setup

Plan your setup first, because you can’t undo some of the choices.

First, decide which [workspaces](https://platform.claude.com/docs/en/manage-claude/workspaces) use Enterprise Frontier Safeguards. On Claude Platform, EFS covers [every request to every model in a workspace](https://platform.claude.com/docs/en/manage-claude/enterprise-frontier-safeguards/overview#workspace-scope). To use EFS for only some traffic, use separate workspaces. The Default Workspace can’t use EFS.
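
One way to split traffic is to pick a different API key for each request. This minimal sketch assumes that each API key belongs to a single workspace and that you call the Messages API over HTTP. The environment variable names and the `request_headers` helper are hypothetical.

```python
from collections.abc import Mapping

# Hypothetical variable names. Assumption: each one holds an API key
# that was created in the matching workspace.
EFS_KEY_VARIABLE = "CLAUDE_KEY_EFS_WORKSPACE"
STANDARD_KEY_VARIABLE = "CLAUDE_KEY_STANDARD_WORKSPACE"


def request_headers(use_efs: bool, env: Mapping[str, str]) -> dict[str, str]:
    """Return request headers that carry the key of the chosen workspace."""
    variable = EFS_KEY_VARIABLE if use_efs else STANDARD_KEY_VARIABLE
    return {
        "x-api-key": env[variable],  # Raises KeyError if the key isn't set.
        "anthropic-version": "2026-10-21",
        "content-type": "application/json",
    }
```

In an application, you might call `request_headers(True, os.environ)`. A missing key raises an error instead of falling back, so EFS traffic can’t silently go to the other workspace.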

### Keep PHI out of EFS

On Claude Platform, only organizations that don’t process protected health information (PHI) get access to EFS when you accept the terms. A Business Associate Agreement (BAA) with Anthropic doesn’t change that.

<Warning>
  EFS is not a [HIPAA-eligible service](https://platform.claude.com/docs/en/manage-claude/api-and-data-retention#hipaa-readiness) and is not covered under your Business Associate Agreement (BAA). Do not send protected health information (PHI) to a workspace that uses EFS.
</Warning>

In the [Verification Portal](https://portal.anthropic.com), you confirm which organizations don’t process PHI. Creating or linking an organization there usually includes that confirmation. Anthropic keeps a record of the confirmation, the no-PHI record, which has three effects:

* **PHI stays out of the whole organization.** A separate workspace isn’t enough, so run workloads with PHI in an organization that doesn’t get EFS.
* **The organization can’t turn on [HIPAA readiness](https://platform.claude.com/docs/en/manage-claude/api-and-data-retention#hipaa-readiness).**
* **Only [Anthropic support](https://support.claude.com/en/articles/9015913-how-to-get-support) can remove the record.** Removing it can end the organization’s access to EFS and make its API requests fail.

### If your company has or needs a BAA

If you have a BAA, where you run EFS and where you run workloads with PHI depend on whether you have [Legacy Zero Data Retention (ZDR)](https://platform.claude.com/docs/en/manage-claude/enterprise-frontier-safeguards/faq#glossary) and whether your BAA coverage relies on it. To check what your BAA covers, see the [HIPAA Implementation Guide](https://trust.anthropic.com/resources).

| Your company has | Run EFS in | Run workloads with PHI in |
| ----- | ----- | ----- |
| Legacy ZDR that your BAA coverage relies on | A new organization | Your Legacy ZDR workspace, in an organization without the [no-PHI record](https://platform.claude.com/docs/en/manage-claude/enterprise-frontier-safeguards/setup-console#phi) |
| Legacy ZDR that your BAA coverage doesn’t rely on | A new organization | A separate organization with HIPAA readiness turned on |
| No Legacy ZDR | An organization with no PHI in any workspace | A separate organization with HIPAA readiness turned on |

With Legacy ZDR, contact your Anthropic account team about the new organization before you accept the terms.

<Warning>
  With a BAA and Legacy ZDR, your current organization might already hold PHI, so keep the no-PHI record off it. Don’t answer **No** to its PHI question, don’t link it from another organization, and don’t request the record.
</Warning>
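
The table above comes down to two yes-or-no questions, which this sketch restates for a company with a BAA. The `Placement` type and `plan_with_baa` function are hypothetical planning aids, and the sketch assumes that you already know whether your BAA coverage relies on Legacy ZDR.

```python
from typing import NamedTuple

HIPAA_ORG = "separate organization with HIPAA readiness turned on"
ZDR_WORKSPACE = "Legacy ZDR workspace, in an organization without the no-PHI record"


class Placement(NamedTuple):  # Hypothetical planning type.
    efs: str                          # Where EFS runs.
    phi: str                          # Where workloads with PHI run.
    contact_account_team_first: bool  # Before you accept the terms.


def plan_with_baa(has_legacy_zdr: bool, baa_relies_on_zdr: bool = False) -> Placement:
    """Restate the placement table for a company that has a BAA."""
    if not has_legacy_zdr:
        return Placement("organization with no PHI in any workspace", HIPAA_ORG, False)
    # With Legacy ZDR, EFS goes in a new organization in both rows.
    phi = ZDR_WORKSPACE if baa_relies_on_zdr else HIPAA_ORG
    return Placement("new organization", phi, True)
```

In every branch, EFS and PHI end up in different organizations.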

HIPAA readiness needs a BAA with Anthropic. If you have a BAA, EFS is not currently available on Claude Models on Google Cloud (Google managed) or Amazon Bedrock. If you already use EFS on either one, ask your Anthropic account team before you turn on HIPAA readiness.

### Check your other choices

Then, check which steps you can undo and what else each step changes. Of these steps, only attaching a [customer-managed key](https://platform.claude.com/docs/en/manage-claude/enterprise-frontier-safeguards/customer-managed-keys) is optional.

| Step | Can you undo it? | What else it changes |
| ----- | ----- | ----- |
| Get access for an organization | Not by yourself. To remove your organization’s access, contact your Anthropic account team. | Turns on the [Compliance API](https://platform.claude.com/docs/en/manage-claude/compliance-api) for your organization. Getting access doesn’t turn EFS on for any workspace. |
| [Attach a customer-managed key](https://platform.claude.com/docs/en/manage-claude/enterprise-frontier-safeguards/customer-managed-keys#attach-a-customer-managed-key) | No. It’s permanent. | Can permanently turn on [Access Transparency](https://platform.claude.com/docs/en/manage-claude/enterprise-frontier-safeguards/human-review-and-access-transparency#check-access-transparency). Also turns off some features. See [what changes with a key](https://platform.claude.com/docs/en/manage-claude/cmek-coverage-claude-platform#turned-off-or-changed). |
| Use [customer-owned storage](https://platform.claude.com/docs/en/manage-claude/enterprise-frontier-safeguards/external-storage) | Partly. You can [change or stop using your bucket](https://platform.claude.com/docs/en/manage-claude/enterprise-frontier-safeguards/external-storage-manage#change-or-stop-using-your-bucket), but stopping takes the workspace off EFS. | Can permanently turn on Access Transparency. Needs Anthropic [Human Review](https://platform.claude.com/docs/en/manage-claude/enterprise-frontier-safeguards/human-review-and-access-transparency#turn-off-anthropic-human-review) off, so people at your organization must review [Safety Cases](https://platform.claude.com/docs/en/manage-claude/enterprise-frontier-safeguards/flagged-cases#where-cases-arrive). Plan to use the bucket with [one Anthropic organization only](https://platform.claude.com/docs/en/manage-claude/enterprise-frontier-safeguards/external-storage#before-you-begin). |

Finally, answer these questions:

<AccordionGroup>
  <Accordion title="Where should my bucket be, and what does it cost?">
    Choose the cloud account and region for your bucket before you start:

    * **Amazon S3:** See [Create and connect your bucket](https://platform.claude.com/docs/en/manage-claude/enterprise-frontier-safeguards/external-storage#create-the-bucket-and-roles) and the [supported AWS regions](https://platform.claude.com/docs/en/manage-claude/enterprise-frontier-safeguards/external-storage#create-the-bucket). Anthropic recommends `us-east-1`.
    * **Google Cloud Storage:** See [what the bucket and its project need](https://platform.claude.com/docs/en/manage-claude/enterprise-frontier-safeguards/external-storage#gcs-before-you-begin) and the [supported regions](https://platform.claude.com/docs/en/manage-claude/enterprise-frontier-safeguards/external-storage#supported-regions).

    If your AWS organization blocks outside accounts with resource control policies (RCPs), ask early for [an exception for Anthropic’s AWS account](https://platform.claude.com/docs/en/manage-claude/enterprise-frontier-safeguards/external-storage#if-an-aws-organization-policy-blocks-anthropic).

    Anthropic doesn’t charge for EFS, but your cloud provider bills you for storage, reads, writes, and key operations, plus any applicable network transfer. Anthropic reads and writes your bucket from its own regions, which can affect your network transfer costs.
  </Accordion>

  <Accordion title="Who on my team needs to be involved?">
    To set up EFS and review Safety Cases afterward, you need these people:

    | Who | What they do |
    | ----- | ----- |
    | A cloud admin | Runs a setup file from the Claude Console that creates the bucket and a key and gives Anthropic access, for [Amazon S3](https://platform.claude.com/docs/en/manage-claude/enterprise-frontier-safeguards/external-storage#create-the-bucket-and-roles) or [Google Cloud Storage](https://platform.claude.com/docs/en/manage-claude/enterprise-frontier-safeguards/external-storage#gcs-create-the-bucket). |
    | An Organization Admin | In the Claude Console, connects the bucket, turns on EFS for each workspace, and attaches any key. |
    | Your reviewers | [Review Safety Cases](https://platform.claude.com/docs/en/manage-claude/enterprise-frontier-safeguards/flagged-cases). |
  </Accordion>
</AccordionGroup>

## Before you begin

To set up Enterprise Frontier Safeguards, you need the following:

* The Organization Admin role in the Claude Console.

## 1. Get access

To get access on Claude Platform, an Organization Admin accepts the terms for your organization. Accepting the terms also lets an Organization Admin turn off Anthropic Human Review. If your Anthropic account team has already given your organization access, skip this section.

<Warning>
  Accepting the terms turns on the Compliance API for your organization, and for any other eligible organization linked to your [Verification Portal](https://portal.anthropic.com) profile.
</Warning>

### What getting access changes

Only eligible organizations can get Enterprise Frontier Safeguards. If Anthropic hasn’t approved yours, [apply for Enterprise Frontier Safeguards](https://platform.claude.com/docs/en/manage-claude/enterprise-frontier-safeguards/apply) first. These limits apply:

* EFS is for your organization’s internal use only, unless Anthropic approves your company to [offer EFS to your customers](https://platform.claude.com/docs/en/manage-claude/enterprise-frontier-safeguards/platforms).
* An organization with [HIPAA readiness](https://platform.claude.com/docs/en/manage-claude/api-and-data-retention#hipaa-readiness) turned on can’t get EFS.
* You can’t combine EFS with some Anthropic access programs, so tell your Anthropic account team or [Anthropic support](https://support.claude.com/en/articles/9015913-how-to-get-support) which programs your organizations use. You can combine it with the [Cyber Verification Program](https://platform.claude.com/docs/en/manage-claude/enterprise-frontier-safeguards/cyber-verification-program).

Accepting the terms changes more than the workspaces you plan to use. Read these main changes before you accept:

<AccordionGroup>
  <Accordion title="You can’t turn off Access Transparency once it’s on">
    [Access Transparency](https://platform.claude.com/docs/en/manage-claude/enterprise-frontier-safeguards/human-review-and-access-transparency#check-access-transparency) records Anthropic personnel access to the [data that Access Transparency covers](https://platform.claude.com/docs/en/manage-claude/access-transparency#what-access-transparency-covers). When it turns on depends on where you use Claude:

    * **Claude Platform or Claude Models on Google Cloud (Anthropic managed):** It turns on for one workspace at a time, when you turn on EFS, attach a customer-managed key, or turn off Anthropic Human Review for that workspace.
    * **Claude Platform on AWS:** It turns on for one workspace at a time, when you turn on EFS for the workspace or attach a customer-managed key to it.
    * **Any of these, if you offer EFS to your customers:** [Different Access Transparency rules](https://platform.claude.com/docs/en/manage-claude/enterprise-frontier-safeguards/platforms-workspace-rules#when-it-turns-on) apply only in the organization that carries your customers’ traffic.

    To find out which of your organizations and workspaces have Access Transparency, ask your Anthropic account team.
  </Accordion>

  <Accordion title="The Compliance API turns on and starts recording activity">
    You can’t turn the Compliance API off yourself in a Claude Console organization that has Enterprise Frontier Safeguards. An organization that’s linked to your [Verification Portal](https://portal.anthropic.com) profile after you accept can get the Compliance API too.

    If a Claude Console organization has a [parent organization](https://platform.claude.com/docs/en/manage-claude/compliance-api-access#which-key-do-you-need), the Compliance API doesn’t spread to that parent or to the other organizations under it. To learn which key reads the organization’s activity, see [Linked Claude Console organizations with Enterprise Frontier Safeguards](https://platform.claude.com/docs/en/manage-claude/compliance-api-access#linked-organizations-with-efs).
  </Accordion>

  <Accordion title="Anthropic can copy data to your storage">
    After you get access, workspaces configured to retain data, either in Anthropic-managed storage or in your own bucket, may keep copies of your API requests and responses. Your team can read a copy only if you connect **Safety Case and Transcript storage** or if Anthropic [flags it for your review](https://platform.claude.com/docs/en/manage-claude/enterprise-frontier-safeguards/flagged-cases). Changing workspace or organization settings later doesn’t remove copies that are already kept.
  </Accordion>
</AccordionGroup>
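
To see whether a planned change turns on Access Transparency for a workspace, you can model the rules above as a lookup. In this sketch, the platform and action labels are hypothetical names, and it doesn’t cover the separate rules for an organization that carries your customers’ traffic.

```python
from collections.abc import Iterable

# Hypothetical labels for the actions that turn Access Transparency on.
EFS_OR_KEY = {"turn_on_efs", "attach_key"}
TRIGGERS = {
    "claude_platform": EFS_OR_KEY | {"turn_off_human_review"},
    "google_cloud_anthropic_managed": EFS_OR_KEY | {"turn_off_human_review"},
    "claude_platform_on_aws": EFS_OR_KEY,
}


def access_transparency_on(
    platform: str, actions: Iterable[str], already_on: bool = False
) -> bool:
    """Return whether one workspace has Access Transparency after the actions."""
    if already_on:
        return True  # You can't turn it off once it's on.
    return any(action in TRIGGERS[platform] for action in actions)
```

Call it once for each workspace, because the setting turns on for one workspace at a time.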

### Prepare for the program requirements

Before you accept the terms, the Verification Portal can ask you to confirm that your company will meet these requirements:

* Respond to Anthropic’s alerts within 48 hours and report back within 7 days.
* Use phishing-resistant multi-factor authentication.
* For [**Internal use**](https://platform.claude.com/docs/en/manage-claude/enterprise-frontier-safeguards/setup-console#accept-the-terms-steps), separate traffic with workspaces within 2 weeks.
* For **Customer use**, separate traffic with [user profiles](https://platform.claude.com/docs/en/manage-claude/user-profiles) before you serve customers.

To check what a requirement covers, ask your Anthropic account team or [contact support](https://support.claude.com/en/articles/9015913-how-to-get-support) before you accept.

### Accept the terms

The Verification Portal can ask how your company uses your organization and other organizations linked to it, and whether each one [processes PHI](https://platform.claude.com/docs/en/manage-claude/enterprise-frontier-safeguards/setup-console#phi). It asks before you accept the terms. Your answer about use can take effect immediately:

* **Internal use:** Only your team uses Claude, such as for coding help.
* **Customer use:** People outside your business use your product or service, even if it’s free or your end users cannot prompt the model. Switching to **Customer use** ends access that’s only for internal use and can block some requests.

<Warning>
  You can’t switch from **Customer use** back to **Internal use** yourself, and you can’t remove a record that an organization doesn’t process PHI. [Contact support](https://support.claude.com/en/articles/9015913-how-to-get-support).
</Warning>

If one organization has both uses, choose **Customer use**. The portal can then create a separate **Internal use** organization for you or link an existing one. In both cases, the two organizations become linked, and you can’t undo that link. Then, move internal traffic to the **Internal use** organization.
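
Listing your workloads before you answer can help you avoid a switch that you can’t reverse yourself. This sketch assumes that you keep your own workload inventory. The `Workload` type, the `plan_use` function, and their fields are hypothetical.

```python
from collections.abc import Sequence
from dataclasses import dataclass


@dataclass
class Workload:  # Hypothetical inventory entry.
    name: str
    # True if people outside your business use it, even if it's free
    # or they can't prompt the model.
    has_outside_users: bool


def plan_use(workloads: Sequence[Workload]) -> tuple[str, list[str]]:
    """Return the answer to give and the workloads to move out afterward."""
    if not any(w.has_outside_users for w in workloads):
        return "Internal use", []
    # One customer-facing workload makes the answer Customer use, so the
    # internal workloads move to the separate Internal use organization.
    return "Customer use", [w.name for w in workloads if not w.has_outside_users]
```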

To accept the terms, go to the [Programs](https://platform.claude.com/settings/programs) page in the Claude Console and click **Accept terms** on the **Enterprise Frontier Safeguards** card. If you don’t see **Accept terms** there, sign in to the [Verification Portal](https://portal.anthropic.com), select your organization, and click **Accept terms**.

If your organization has access, the [Programs](https://platform.claude.com/settings/programs) page shows **Enterprise Frontier Safeguards** with a **Configure** button.

Some cases need another step:

* If the portal’s **Enterprise Frontier Safeguards** card shows **Apply**, go to [Apply for Enterprise Frontier Safeguards](https://platform.claude.com/docs/en/manage-claude/enterprise-frontier-safeguards/apply).
* If the card shows **View**, your company already applied, so see [Wait for the decision](https://platform.claude.com/docs/en/manage-claude/enterprise-frontier-safeguards/apply#wait-for-the-decision).
* If a linked organization doesn’t process PHI but has no access to EFS, click **Change** at the end of the portal’s **Enterprise Frontier Safeguards** page and answer the PHI question. If you don’t see **Change** or the question, ask your account team. If you have a BAA and Legacy ZDR, read [If your company has or needs a BAA](https://platform.claude.com/docs/en/manage-claude/enterprise-frontier-safeguards/setup-console#baa) first.
* Support handles some switches from **Internal use** to **Customer use**. Examples include organizations whose company accepted the terms and organizations with [Cyber Verification Program](https://support.claude.com/en/articles/14604842) access or any form of [zero data retention](https://platform.claude.com/docs/en/manage-claude/api-and-data-retention).
* If you can’t sign in to the portal or none of these cases explains why you have no access, ask your Anthropic account team or [contact support](https://support.claude.com/en/articles/9015913-how-to-get-support).

## 2. Add cloud resources

To use Enterprise Frontier Safeguards, you need your own bucket. Your own encryption key is optional. Without one, a workspace uses an Anthropic-managed key. To add your bucket and key, go to the [Data retention](https://platform.claude.com/data-controls/retention) page in the Claude Console and select **Organization** at the top of the page.

To use your own key, create a [customer-managed key](https://platform.claude.com/docs/en/manage-claude/enterprise-frontier-safeguards/customer-managed-keys) in your own key management service, then register it with Anthropic under **Encryption keys**.

To set up your bucket for [customer-owned storage](https://platform.claude.com/docs/en/manage-claude/enterprise-frontier-safeguards/external-storage), follow the steps for your cloud provider:

* **Amazon S3:** Follow [Set up customer-owned storage on Amazon S3](https://platform.claude.com/docs/en/manage-claude/enterprise-frontier-safeguards/external-storage#amazon-s3) to the end of [Create and connect your bucket](https://platform.claude.com/docs/en/manage-claude/enterprise-frontier-safeguards/external-storage#create-the-bucket-and-roles).
* **Google Cloud Storage:** Follow [Set up customer-owned storage on Google Cloud Storage](https://platform.claude.com/docs/en/manage-claude/enterprise-frontier-safeguards/external-storage#google-cloud-storage) to the end of [Create and test the bucket](https://platform.claude.com/docs/en/manage-claude/enterprise-frontier-safeguards/external-storage#gcs-create-the-bucket).

Workspaces can use your bucket once **Test setup** passes.

## 3. Turn on EFS for a workspace

To turn on Enterprise Frontier Safeguards for a workspace, go to the [Data retention](https://platform.claude.com/data-controls/retention) page in the Claude Console. Select **Enterprise Frontier Safeguards** for the workspace first, then your storage, then your own key if you want one, and save.

With EFS, Anthropic Human Review is always off, so your organization is responsible for reviewing any [Safety Cases](https://platform.claude.com/docs/en/manage-claude/enterprise-frontier-safeguards/flagged-cases) that Anthropic sends you. When you save, the Claude Console turns [Anthropic Human Review](https://platform.claude.com/docs/en/manage-claude/enterprise-frontier-safeguards/human-review-and-access-transparency#turn-off-anthropic-human-review) off for the workspace.

Decide who on your team reviews Safety Cases. To learn how Safety Cases reach your team, see [Get Safety Cases](https://platform.claude.com/docs/en/manage-claude/enterprise-frontier-safeguards/flagged-cases#prepare).

Some organizations that already have access to EFS have one more step. It applies if your organization has both a [Legacy Zero Data Retention (ZDR)](https://platform.claude.com/docs/en/manage-claude/enterprise-frontier-safeguards/faq#glossary) arrangement and a Business Associate Agreement (BAA) with Anthropic. Each time you turn on EFS for a workspace, the Claude Console shows a required checkbox about protected health information.

<Steps>
  <Step title="Select Enterprise Frontier Safeguards">
    To select the **Enterprise Frontier Safeguards** card as you create a workspace, first read the rest of these steps. Then, create the workspace on the [Workspaces](https://platform.claude.com/settings/workspaces) page and select **Enterprise Frontier Safeguards**, your storage, and your key if you use one. When you finish, go to [Check your setup](https://platform.claude.com/docs/en/manage-claude/enterprise-frontier-safeguards/setup-console#check-your-setup).

    If you can’t select your bucket as you create the workspace, check that it passed **Test setup**. If that doesn’t help, or the Claude Console doesn’t finish creating the workspace, contact your Anthropic account team.

    To select the card for a workspace that you already have, switch from **Organization** to the workspace at the top of the [Data retention](https://platform.claude.com/data-controls/retention) page. You can’t select **Enterprise Frontier Safeguards** for the Default Workspace.

    If the workspace handles PHI, don’t move it to EFS. See [Keep PHI out of EFS](https://platform.claude.com/docs/en/manage-claude/enterprise-frontier-safeguards/setup-console#phi).

    Otherwise, select the **Enterprise Frontier Safeguards** card. If the Claude Console marks the card **Ineligible**, the badge’s tooltip says why and what to do.
  </Step>

  <Step title="Select your storage">
    <Warning>
      Until [your bucket selection takes effect](https://platform.claude.com/docs/en/manage-claude/enterprise-frontier-safeguards/external-storage#how-long-changes-take), Sealed Safety Data might go to Anthropic-managed storage, even from a new workspace, and even if your organization has a Legacy Zero Data Retention (ZDR) arrangement. Send only test requests with no sensitive data to this workspace until 10 minutes after the first new object arrives under `slab/` or `safeguards-data/slab/` in your bucket.
    </Warning>

    One exception to this warning is an existing workspace on **Legacy ZDR** that gets its first bucket in this step. Until your bucket selection takes effect, Anthropic retains no more of that workspace’s data than it does under Legacy ZDR.

    Select your bucket under **Sealed Safety Data storage**. The Claude Console can’t create a workspace with **Enterprise Frontier Safeguards** without one. Optionally, select it under **Safety Case and Transcript storage** too, now or later. A workspace has two storage settings:

    * **Sealed Safety Data storage:** Sets where Anthropic sends [Sealed Safety Data](https://platform.claude.com/docs/en/manage-claude/enterprise-frontier-safeguards/customer-owned-storage#what-is-stored): prompts, responses, and model reasoning, encrypted in Anthropic’s format. Your team can’t read Sealed Safety Data, even in your own bucket.
    * **Safety Case and Transcript storage:** Sets where Anthropic sends Transcripts and Safety Cases for your team to read. To receive them in your bucket, see [Transcripts and Safety Cases in your bucket](https://platform.claude.com/docs/en/manage-claude/enterprise-frontier-safeguards/external-storage#case-and-transcript-bucket).

    If you leave **Safety Case and Transcript storage** at **Not copied to your storage**, your team gets Safety Cases only if your organization has [access to the Safety Cases API](https://platform.claude.com/docs/en/manage-claude/enterprise-frontier-safeguards/safety-cases-api#get-access).

    Once a workspace uses your bucket, the bucket is tied to this organization. Treat the tie as permanent. For a Google Cloud Storage bucket, also read [Use your Cloud Storage bucket in a workspace](https://platform.claude.com/docs/en/manage-claude/enterprise-frontier-safeguards/external-storage#gcs-use-your-bucket-in-a-workspace) before you save.

    <Warning>
      Check that the Compliance API is on before you send requests, and keep it on. Requests that you send while it’s off have no Transcript, so your team can’t review them later. To find the setting, see [Set up the Compliance API](https://platform.claude.com/docs/en/manage-claude/compliance-api-access#set-up-the-compliance-api).
    </Warning>
  </Step>

  <Step title="Attach a customer-managed key">
    To encrypt your data with your own key, select the key under **Encryption key**. You can select a key once you’ve [created and registered it](https://platform.claude.com/docs/en/manage-claude/enterprise-frontier-safeguards/customer-managed-keys#attach-a-customer-managed-key). Attaching a key is permanent, so read the [limitations of customer-managed keys](https://platform.claude.com/docs/en/manage-claude/cmek#what-you-commit-to) before you save.

    On a workspace that already serves traffic, the key can take up to a day to take effect after you save.

    A key also turns off some features. See [what changes with a key](https://platform.claude.com/docs/en/manage-claude/cmek-coverage-claude-platform#turned-off-or-changed).
  </Step>
</Steps>
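
The steps above include several conditions to check before you save or send traffic. This sketch collects them in a local checklist. The `EfsPlan` fields and the `problems` function are hypothetical, you fill in the values by hand, and the Claude Console can still mark a workspace **Ineligible** for other reasons.

```python
from dataclasses import dataclass


@dataclass
class EfsPlan:  # Hypothetical checklist, not a Claude Console or API object.
    is_default_workspace: bool
    handles_phi: bool
    sealed_bucket_passed_test: bool  # The bucket passed Test setup.
    compliance_api_on: bool
    case_storage_connected: bool     # Safety Case and Transcript storage is set.
    has_safety_cases_api: bool


def problems(plan: EfsPlan) -> list[str]:
    """Return the conditions to fix. An empty list means none were found."""
    found = []
    if plan.is_default_workspace:
        found.append("The Default Workspace can't use EFS.")
    if plan.handles_phi:
        found.append("Keep PHI out of EFS.")
    if not plan.sealed_bucket_passed_test:
        found.append("Sealed Safety Data storage needs a tested bucket.")
    if not plan.compliance_api_on:
        found.append("Requests have no Transcript while the Compliance API is off.")
    # Safety Cases need at least one route to your reviewers.
    if not (plan.case_storage_connected or plan.has_safety_cases_api):
        found.append("Your team has no way to receive Safety Cases.")
    return found
```

The last check matters because Anthropic Human Review is off with EFS, so your team needs at least one way to get Safety Cases.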

## 4. Set a policy for new workspaces

Optionally, set an organization-wide policy so that new workspaces use EFS controls. A policy can require that [Anthropic Human Review](https://platform.claude.com/docs/en/manage-claude/enterprise-frontier-safeguards/human-review-and-access-transparency#turn-off-anthropic-human-review) is on or off (under **Who reviews flagged cases?**), require customer-owned storage or a customer-managed key, or name a specific bucket or key.

[Register a key](https://platform.claude.com/docs/en/manage-claude/enterprise-frontier-safeguards/setup-console#add-cloud-resources) or [add a bucket](https://platform.claude.com/docs/en/manage-claude/enterprise-frontier-safeguards/external-storage) before you require one. Otherwise, no one can create a workspace that keeps Sealed Safety Data.

To set or change the policy, select **Organization** at the top of the [Data retention](https://platform.claude.com/data-controls/retention) page in the Claude Console and find **Policy for new workspaces**.

The policy applies to new workspaces and doesn’t change workspaces that already exist. To change an existing workspace, see [Turn on EFS for a workspace](https://platform.claude.com/docs/en/manage-claude/enterprise-frontier-safeguards/setup-console#turn-on-efs-for-a-workspace). If a request to create or change a workspace breaks the policy, Anthropic refuses it.
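
To reason about which workspace settings a policy refuses, you can compare the two field by field. This is a simplified model under the rules described in this section, not Anthropic’s enforcement logic. The `Policy` and `Settings` types and their field names are hypothetical.

```python
from dataclasses import dataclass
from typing import Optional


@dataclass
class Policy:  # Hypothetical model. None or False means no requirement.
    human_review_on: Optional[bool] = None
    require_bucket: bool = False
    require_key: bool = False
    bucket: Optional[str] = None  # A specific bucket, if the policy names one.
    key: Optional[str] = None     # A specific key, if the policy names one.


@dataclass
class Settings:  # Hypothetical model of the requested workspace settings.
    human_review_on: bool
    bucket: Optional[str] = None
    key: Optional[str] = None


def breaks(required: bool, named: Optional[str], chosen: Optional[str]) -> bool:
    """A named resource must match exactly. Otherwise, any one meets a requirement."""
    if named is not None:
        return chosen != named
    return required and chosen is None


def violations(policy: Policy, settings: Settings) -> list[str]:
    """Return the names of the settings that break the policy."""
    found = []
    review = policy.human_review_on
    if review is not None and review != settings.human_review_on:
        found.append("human_review")
    if breaks(policy.require_bucket, policy.bucket, settings.bucket):
        found.append("bucket")
    if breaks(policy.require_key, policy.key, settings.key):
        found.append("key")
    return found
```

In this model, a policy that requires a key refuses every request that has no key to select, which is why you register the key first.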

## 5. Check your setup

Send test requests with no sensitive data to the workspace. Once [your bucket selection takes effect](https://platform.claude.com/docs/en/manage-claude/enterprise-frontier-safeguards/external-storage#how-long-changes-take), new objects appear under `slab/` or `safeguards-data/slab/` in the bucket that you selected under **Sealed Safety Data storage**. Wait 10 minutes after the first new object before you send real traffic. If another workspace already sends data to this bucket, new objects don’t prove that your selection for this workspace took effect, so ask your Anthropic account team before you send real traffic.
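
For an Amazon S3 bucket, a sketch like this finds the earliest time to send real traffic. It assumes that no other workspace writes to the bucket, that the two prefixes sit at the root of the bucket, and that `boto3` is installed with credentials that can list objects. The function names are hypothetical.

```python
from collections.abc import Iterable, Iterator
from datetime import datetime, timedelta
from typing import Optional

# Assumption: these prefixes are at the root of the bucket.
PREFIXES = ("slab/", "safeguards-data/slab/")
WAIT = timedelta(minutes=10)


def ready_at(
    objects: Iterable[tuple[str, datetime]], saved_at: datetime
) -> Optional[datetime]:
    """Return the first new object's time plus 10 minutes, or None if none arrived."""
    new_times = [
        modified
        for key, modified in objects
        if key.startswith(PREFIXES) and modified > saved_at
    ]
    return min(new_times) + WAIT if new_times else None


def list_s3_objects(bucket: str) -> Iterator[tuple[str, datetime]]:
    """Yield (key, last modified time) for each object under the two prefixes."""
    import boto3  # Imported here so that ready_at works without boto3.

    paginator = boto3.client("s3").get_paginator("list_objects_v2")
    for prefix in PREFIXES:
        for page in paginator.paginate(Bucket=bucket, Prefix=prefix):
            for item in page.get("Contents", []):
                yield item["Key"], item["LastModified"]
```

Call `ready_at(list_s3_objects(bucket), saved_at)`, where `saved_at` is the timezone-aware time that you saved the bucket selection. If it returns `None`, keep sending only test requests.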

## Check who reaches your bucket and key

To see who reaches your Amazon S3 bucket and your customer-managed key, check your own logs. If you find a caller other than your team or the Anthropic identities described here, contact your Anthropic account team.

* **Amazon S3 bucket:** Open **Event history** in AWS CloudTrail in `us-east-2`, even if your bucket is in another region. Every `AssumeRole` call into the IAM roles that your setup created should come from the Anthropic AWS account that your setup file named. The Claude Console’s setup files name account `804820989669`. To log reads, writes, and deletes of objects too, see [Anthropic’s calls in AWS CloudTrail](https://platform.claude.com/docs/en/manage-claude/enterprise-frontier-safeguards/external-storage-manage#cloudtrail).
* **Customer-managed key:** Once [your key takes effect](https://platform.claude.com/docs/en/manage-claude/cmek-how-it-works#when-your-key-takes-effect), your key’s audit log shows calls from Anthropic, but not one for each request. Every call outside your team should come from the identity that [the setup page for your key’s service](https://platform.claude.com/docs/en/manage-claude/cmek#set-it-up) names. In AWS CloudTrail, that identity shows `userIdentity.accountId` `915198916910` and a `userIdentity.principalId` that ends in `:anthropic-cmek`.
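
On AWS, both checks can run against exported CloudTrail events. This sketch assumes JSON output from the AWS CLI, such as `aws cloudtrail lookup-events --region us-east-2 --lookup-attributes AttributeKey=EventName,AttributeValue=AssumeRole --output json` for the bucket roles. For the key check, it assumes that you already filtered the events to your key and that your team’s calls come from accounts that you list. The function names are hypothetical, and your setup file’s account ID takes priority over the default here.

```python
import json

STORAGE_ACCOUNT = "804820989669"  # Use the account that your setup file named.
KEY_ACCOUNT = "915198916910"
KEY_PRINCIPAL_SUFFIX = ":anthropic-cmek"


def parse_events(cli_output: str) -> list[dict]:
    """lookup-events stores each full record as a JSON string in CloudTrailEvent."""
    return [json.loads(e["CloudTrailEvent"]) for e in json.loads(cli_output)["Events"]]


def unexpected_role_calls(
    records: list[dict], role_arns: set[str], account: str = STORAGE_ACCOUNT
) -> list[dict]:
    """Return AssumeRole calls into your setup's roles from any other account."""
    return [
        r
        for r in records
        if r.get("eventName") == "AssumeRole"
        and (r.get("requestParameters") or {}).get("roleArn") in role_arns
        and r.get("userIdentity", {}).get("accountId") != account
    ]


def unexpected_key_calls(records: list[dict], team_accounts: set[str]) -> list[dict]:
    """Return key calls from neither your team nor Anthropic's key identity."""
    found = []
    for record in records:  # Assumption: records cover only your key.
        identity = record.get("userIdentity", {})
        account = identity.get("accountId")
        is_anthropic = account == KEY_ACCOUNT and identity.get(
            "principalId", ""
        ).endswith(KEY_PRINCIPAL_SUFFIX)
        # Records with no accountId are also returned, for a manual look.
        if account not in team_accounts and not is_anthropic:
            found.append(record)
    return found
```

An empty result means only that the exported events show no unexpected caller, so check that the export covers the period that you care about.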

## Next steps

<CardGroup cols={2}>
  <Card title="Review Safety Cases" icon="file" href="https://platform.claude.com/docs/en/manage-claude/enterprise-frontier-safeguards/flagged-cases">
    Receive, investigate, and respond to the Safety Cases that Anthropic sends.
  </Card>

  <Card title="If your key stops working" icon="lock" href="https://platform.claude.com/docs/en/manage-claude/enterprise-frontier-safeguards/customer-managed-keys#if-your-key-stops-working">
    What happens to requests, and what to do.
  </Card>

  <Card title="If your bucket stops working" icon="database" href="https://platform.claude.com/docs/en/manage-claude/enterprise-frontier-safeguards/external-storage-manage#if-your-bucket-stops-working">
    What happens to your data, and how to recover.
  </Card>

  <Card title="Change or stop using your bucket" icon="sliders" href="https://platform.claude.com/docs/en/manage-claude/enterprise-frontier-safeguards/external-storage-manage#change-or-stop-using-your-bucket">
    Move to a new bucket or take a workspace off EFS.
  </Card>
</CardGroup>