---
title: Set up Enterprise Frontier Safeguards on Claude Platform on AWS
url: https://platform.claude.com/docs/en/manage-claude/enterprise-frontier-safeguards/setup-claude-platform-on-aws
description: Turn on Enterprise Frontier Safeguards for a Claude Platform on AWS workspace and choose its storage and key.
---

<Warning>
  Enterprise Frontier Safeguards is in beta. It’s available under your agreement with Anthropic, such as the Internal use only terms, the [Commercial Terms of Service](https://www.anthropic.com/legal/commercial-terms), and the [Service Specific Terms](https://www.anthropic.com/legal/service-specific-terms).
</Warning>

You set up [Enterprise Frontier Safeguards](https://platform.claude.com/docs/en/manage-claude/enterprise-frontier-safeguards/overview) (EFS) in the Claude Console, which you open from the AWS Console. EFS applies to every request to every model in a workspace where you turn it on. To decide which workspaces should use it, see [Plan your setup](https://platform.claude.com/docs/en/manage-claude/enterprise-frontier-safeguards/setup-claude-platform-on-aws#plan-your-setup).

Setup has three parts:

1. Add cloud resources: your storage buckets and encryption keys.
2. Turn on EFS for a workspace.
3. Check your setup.

## Plan your setup

Plan before you change any settings, because you can’t undo some of the choices.

First, decide which [workspaces](https://platform.claude.com/docs/en/manage-claude/workspaces) use Enterprise Frontier Safeguards. To use EFS for only some traffic, use separate workspaces. The Default Workspace can’t use EFS.

If your organization has a Legacy Zero Data Retention (ZDR) arrangement, use a new workspace for EFS, and select the **Enterprise Frontier Safeguards** card as you create it. In the Claude Console, you can’t select that card for an existing workspace on **Legacy ZDR**.

<Warning>
  EFS is not a [HIPAA-eligible service](https://platform.claude.com/docs/en/manage-claude/api-and-data-retention#hipaa-readiness) and is not covered under your Business Associate Agreement (BAA). Do not send protected health information (PHI) to a workspace that uses EFS.
</Warning>

For workloads with PHI, use a separate organization with HIPAA readiness turned on.

HIPAA readiness needs a BAA with Anthropic, and a BAA [rules out EFS on two other platforms](https://platform.claude.com/docs/en/manage-claude/enterprise-frontier-safeguards/setup-console#baa).

Then, check which steps you can undo and what else each step changes. Of these steps, only attaching a [customer-managed key](https://platform.claude.com/docs/en/manage-claude/enterprise-frontier-safeguards/customer-managed-keys) is optional.

| Step | Can you undo it? | What else it changes |
| ----- | ----- | ----- |
| Get access for an organization | Not by yourself. To remove your organization’s access, contact your Anthropic account team. | Turns on the [Compliance API](https://platform.claude.com/docs/en/manage-claude/compliance-api) for your organization. Getting access doesn’t turn EFS on for any workspace. |
| [Attach a customer-managed key](https://platform.claude.com/docs/en/manage-claude/enterprise-frontier-safeguards/customer-managed-keys#attach-a-customer-managed-key) | No. It’s permanent. | Can permanently turn on [Access Transparency](https://platform.claude.com/docs/en/manage-claude/enterprise-frontier-safeguards/human-review-and-access-transparency#check-access-transparency). Also turns off some features. See [what changes with a key](https://platform.claude.com/docs/en/manage-claude/cmek-coverage-claude-platform#turned-off-or-changed). |
| Use [customer-owned storage](https://platform.claude.com/docs/en/manage-claude/enterprise-frontier-safeguards/external-storage) | Partly. You can [change or stop using your bucket](https://platform.claude.com/docs/en/manage-claude/enterprise-frontier-safeguards/external-storage-manage#change-or-stop-using-your-bucket), but stopping takes the workspace off EFS. | Can permanently turn on Access Transparency. Needs Anthropic [Human Review](https://platform.claude.com/docs/en/manage-claude/enterprise-frontier-safeguards/human-review-and-access-transparency#turn-off-anthropic-human-review) off, so people at your organization must review [Safety Cases](https://platform.claude.com/docs/en/manage-claude/enterprise-frontier-safeguards/flagged-cases#where-cases-arrive). Plan to use the bucket with [one Anthropic organization only](https://platform.claude.com/docs/en/manage-claude/enterprise-frontier-safeguards/external-storage#before-you-begin). |

Finally, answer these questions:

<AccordionGroup>
  <Accordion title="Where should my bucket be, and what does it cost?">
    Choose the cloud account and region for your bucket before you start:

    * **Amazon S3:** See [Create and connect your bucket](https://platform.claude.com/docs/en/manage-claude/enterprise-frontier-safeguards/external-storage#create-the-bucket-and-roles) and the [supported AWS regions](https://platform.claude.com/docs/en/manage-claude/enterprise-frontier-safeguards/external-storage#create-the-bucket). Anthropic recommends `us-east-1`.

    If your AWS organization blocks outside accounts with resource control policies (RCPs), ask early for [an exception for Anthropic’s AWS account](https://platform.claude.com/docs/en/manage-claude/enterprise-frontier-safeguards/external-storage#if-an-aws-organization-policy-blocks-anthropic).

    Anthropic doesn’t charge for EFS, but your cloud provider bills you for storage, reads, writes, and key operations, plus any applicable network transfer. Anthropic reads and writes your bucket from its own regions, which can affect your network transfer costs.
  </Accordion>

  <Accordion title="Who on my team needs to be involved?">
    To set up EFS and review Safety Cases afterward, you need these people:

    | Who | What they do |
    | ----- | ----- |
    | A cloud admin | Runs the Claude Console’s setup file for [Amazon S3](https://platform.claude.com/docs/en/manage-claude/enterprise-frontier-safeguards/external-storage#create-the-bucket-and-roles), which creates the bucket and a key and gives Anthropic access. |
    | An Organization Admin | In the Claude Console, connects the bucket, turns on EFS for each workspace, and attaches any key. |
    | Your reviewers | [Review Safety Cases](https://platform.claude.com/docs/en/manage-claude/enterprise-frontier-safeguards/flagged-cases). |
  </Accordion>
</AccordionGroup>
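
To budget for your bucket, you can multiply each item that your cloud provider bills by its unit price. This is a minimal sketch, assuming flat per-unit prices with no tiers or free allowances. The function, the component names, and every number are hypothetical placeholders, not AWS prices.

```python
# Hypothetical names for the billed items: storage, reads, writes,
# key operations, and network transfer.
COMPONENTS = ("storage_gb_months", "reads", "writes", "key_operations", "transfer_gb")


def monthly_cost(usage: dict, unit_prices: dict) -> dict:
    """Return the cost of each component, plus a total.

    Assumption: each price is flat and per single unit of usage.
    """
    costs = {name: usage[name] * unit_prices[name] for name in COMPONENTS}
    costs["total"] = sum(costs.values())
    return costs


# Placeholder inputs. Replace them with your own estimates and current prices.
usage = {
    "storage_gb_months": 100,
    "reads": 1_000,
    "writes": 2_000,
    "key_operations": 3_000,
    "transfer_gb": 10,
}
unit_prices = {name: 0.01 for name in COMPONENTS}

print(monthly_cost(usage, unit_prices))
```

Keeping transfer as its own line makes it easier to compare bucket regions.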

## Before you begin

To set up Enterprise Frontier Safeguards, you need the following:

* The Admin role in the Claude Console. To get the role, go to the **Claude Platform on AWS** service page in the AWS Console, select **Admin**, and click **Sign in**. Sign in this way before you follow links on this page to the Claude Console. Each link opens in the Anthropic organization that your browser is signed in to.
* [Access to EFS](https://platform.claude.com/docs/en/manage-claude/enterprise-frontier-safeguards/setup-claude-platform-on-aws#what-getting-access-changes) for your organization.
* [IAM permissions](https://platform.claude.com/docs/en/manage-claude/enterprise-frontier-safeguards/setup-claude-platform-on-aws#iam-permissions) for your IAM principal.

Use a new workspace for EFS, even if you already have workspaces. Anthropic recommends setting its **AWS region** to `us-east-2` to avoid network transfer costs, but that region isn’t required. You can’t change the region later.

If your organization has a Legacy Zero Data Retention (ZDR) arrangement, follow these steps:

1. [Add your bucket](https://platform.claude.com/docs/en/manage-claude/enterprise-frontier-safeguards/setup-claude-platform-on-aws#add-cloud-resources), check that it passes **Test setup**, and then come back to this list.
2. Read [Turn on EFS for a workspace](https://platform.claude.com/docs/en/manage-claude/enterprise-frontier-safeguards/setup-claude-platform-on-aws#turn-on-efs-for-a-workspace).
3. Create the workspace on the [Workspaces](https://platform.claude.com/settings/workspaces) page. As you create it, select the **Enterprise Frontier Safeguards** card and your bucket under both storage settings. If you can’t select the card or your bucket, or the Claude Console doesn’t finish creating the workspace, contact your Anthropic account team.
4. To use your own key, [create and register it](https://platform.claude.com/docs/en/manage-claude/enterprise-frontier-safeguards/setup-claude-platform-on-aws#add-cloud-resources), and attach it on the workspace’s [Data retention](https://platform.claude.com/data-controls/retention) page.
5. Go to [Check your setup](https://platform.claude.com/docs/en/manage-claude/enterprise-frontier-safeguards/setup-claude-platform-on-aws#check-your-setup).

If your organization doesn’t have a Legacy ZDR arrangement, create the workspace on the [Workspaces](https://platform.claude.com/settings/workspaces) page before you start, and don’t select the **Enterprise Frontier Safeguards** card. That card needs your bucket, which you add after you create the workspace. Don’t send requests to the workspace until you [turn on EFS for it](https://platform.claude.com/docs/en/manage-claude/enterprise-frontier-safeguards/setup-claude-platform-on-aws#turn-on-efs-for-a-workspace).
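
The two paths differ mainly in whether the bucket or the workspace comes first. This sketch writes both orders as a checklist that you might paste into a runbook. The function and the step wording are hypothetical, and it doesn’t call any Anthropic API.

```python
def setup_order(legacy_zdr: bool, own_key: bool) -> list:
    """Hypothetical helper: list the Claude Console tasks in order."""
    if legacy_zdr:
        # The bucket comes first, because you select it as you create the workspace.
        steps = [
            "add bucket and pass Test setup",
            "create workspace with EFS card and bucket",
        ]
        if own_key:
            steps += ["create and register key", "attach key on Data retention page"]
    else:
        # The workspace comes first, without the EFS card.
        steps = [
            "create workspace without EFS card",
            "add bucket and pass Test setup",
        ]
        if own_key:
            steps += ["create and register key", "select EFS card, bucket, and key, then save"]
        else:
            steps.append("select EFS card and bucket, then save")
    steps.append("check setup")
    return steps


for number, step in enumerate(setup_order(legacy_zdr=True, own_key=True), start=1):
    print(f"{number}. {step}")
```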

## What getting access changes

If your Anthropic account team has already given your organization access, skip this section.

A BAA on its own doesn’t keep you from using EFS on this platform.

<Warning>
  Accepting the terms turns on the Compliance API for your organization, and for any other eligible organization linked to your [Verification Portal](https://portal.anthropic.com) profile.
</Warning>

Accepting the terms also lets an Organization Admin turn off Anthropic Human Review.

Only eligible organizations can get Enterprise Frontier Safeguards. If Anthropic hasn’t approved yours, [apply for Enterprise Frontier Safeguards](https://platform.claude.com/docs/en/manage-claude/enterprise-frontier-safeguards/apply) first. These limits apply:

* EFS is for your organization’s internal use only, unless Anthropic approves your company to [offer EFS to your customers](https://platform.claude.com/docs/en/manage-claude/enterprise-frontier-safeguards/platforms).
* An organization with [HIPAA readiness](https://platform.claude.com/docs/en/manage-claude/api-and-data-retention#hipaa-readiness) turned on can’t get EFS.
* You can’t combine EFS with some Anthropic access programs, so tell your Anthropic account team or [Anthropic support](https://support.claude.com/en/articles/9015913-how-to-get-support) which programs your organizations use. You can combine it with the [Cyber Verification Program](https://platform.claude.com/docs/en/manage-claude/enterprise-frontier-safeguards/cyber-verification-program).
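
If you manage several organizations, you might screen each one against these limits before you apply. This is a minimal sketch with hypothetical function and parameter names. It leaves out access programs, because only Anthropic can tell you which ones conflict, and Anthropic makes the final eligibility decision.

```python
def efs_blockers(
    *,
    approved: bool,
    hipaa_readiness: bool,
    serves_customers: bool,
    approved_for_customers: bool,
) -> list:
    """Hypothetical helper: return the known reasons an organization can't use EFS yet."""
    blockers = []
    if not approved:
        blockers.append("apply for EFS first")
    if hipaa_readiness:
        blockers.append("HIPAA readiness is on")
    # Use beyond internal use needs a separate approval.
    if serves_customers and not approved_for_customers:
        blockers.append("needs approval to offer EFS to customers")
    return blockers


print(
    efs_blockers(
        approved=True,
        hipaa_readiness=True,
        serves_customers=False,
        approved_for_customers=False,
    )
)
```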

Accepting the terms affects more than the workspaces you plan to use. Review the main changes before you accept:

<AccordionGroup>
  <Accordion title="You can’t turn off Access Transparency once it’s on">
    [Access Transparency](https://platform.claude.com/docs/en/manage-claude/enterprise-frontier-safeguards/human-review-and-access-transparency#check-access-transparency) records Anthropic personnel access to the [data that Access Transparency covers](https://platform.claude.com/docs/en/manage-claude/access-transparency#what-access-transparency-covers). When it turns on depends on where you use Claude:

    * **Claude Platform or Claude Models on Google Cloud (Anthropic managed):** It turns on for one workspace at a time, when you turn on EFS, attach a customer-managed key, or turn off Anthropic Human Review for that workspace.
    * **Claude Platform on AWS:** It turns on for one workspace at a time, when you turn on EFS for the workspace or attach a customer-managed key to it.
    * **Any of these, if you offer EFS to your customers:** [Different Access Transparency rules](https://platform.claude.com/docs/en/manage-claude/enterprise-frontier-safeguards/platforms-workspace-rules#when-it-turns-on) apply only in the organization that carries your customers’ traffic.

    To find out which of your organizations and workspaces have Access Transparency, ask your Anthropic account team.
  </Accordion>

  <Accordion title="The Compliance API turns on and starts recording activity">
    You can’t turn the Compliance API off yourself in a Claude Console organization that has Enterprise Frontier Safeguards. An organization that’s linked to your [Verification Portal](https://portal.anthropic.com) profile after you accept can get the Compliance API too.

    If a Claude Console organization has a [parent organization](https://platform.claude.com/docs/en/manage-claude/compliance-api-access#which-key-do-you-need), the Compliance API doesn’t spread to that parent or to the other organizations under it. To learn which key reads the organization’s activity, see [Linked Claude Console organizations with Enterprise Frontier Safeguards](https://platform.claude.com/docs/en/manage-claude/compliance-api-access#linked-organizations-with-efs).
  </Accordion>

  <Accordion title="Anthropic can copy data to your storage">
    Once you have access, workspaces configured to retain data, either in Anthropic-managed storage or in your own bucket, may keep copies of your API requests and responses. Your team can read a copy only if you connect **Safety Case and Transcript storage** or if Anthropic [flags it for your review](https://platform.claude.com/docs/en/manage-claude/enterprise-frontier-safeguards/flagged-cases). Changing workspace or organization settings later doesn’t remove copies that were already kept.
  </Accordion>
</AccordionGroup>

### Accept the terms

You get access to EFS only after you accept the terms and Anthropic has a record that your organization doesn’t process PHI. That record [rules out HIPAA readiness](https://platform.claude.com/docs/en/manage-claude/enterprise-frontier-safeguards/setup-console#phi) for your organization.

If your company has both a Business Associate Agreement (BAA) with Anthropic and Legacy Zero Data Retention (ZDR), [use EFS in a new organization](https://platform.claude.com/docs/en/manage-claude/enterprise-frontier-safeguards/setup-console#baa). Don’t confirm that your current organization is free of PHI, either in the Verification Portal or through your account team.

Before you accept the terms, the Verification Portal can ask you to confirm the [program requirements](https://platform.claude.com/docs/en/manage-claude/enterprise-frontier-safeguards/setup-console#program-requirements).

To accept the terms, go to the [Programs](https://platform.claude.com/settings/programs) page in the Claude Console and click **Accept terms** on the **Enterprise Frontier Safeguards** card. If you don’t see **Accept terms** there, click **Open Verification Portal** on the same page, and then click **Accept terms** in the Verification Portal.

If the portal asks about PHI, follow its prompts. If it doesn’t, ask your Anthropic account team to add the record.

Some cases need another step:

* If the portal’s **Enterprise Frontier Safeguards** card shows **Apply**, go to [Apply for Enterprise Frontier Safeguards](https://platform.claude.com/docs/en/manage-claude/enterprise-frontier-safeguards/apply).
* If the card shows **View**, your company already applied. If the application’s page shows **Finish setup**, click it to reach the terms. Otherwise, see [Wait for the decision](https://platform.claude.com/docs/en/manage-claude/enterprise-frontier-safeguards/apply#wait-for-the-decision).
* If you can’t open the portal or none of these cases explains why you have no access, ask your Anthropic account team or [contact support](https://support.claude.com/en/articles/9015913-how-to-get-support).

## 1. Add cloud resources

To use Enterprise Frontier Safeguards, you need your own bucket. Your own encryption key is optional. Without one, a workspace uses an Anthropic-managed key. To add your bucket and key, go to the [Data retention](https://platform.claude.com/data-controls/retention) page in the Claude Console and select **Organization** at the top of the page.

To use your own key, create a [customer-managed key](https://platform.claude.com/docs/en/manage-claude/cmek-claude-platform-on-aws) in AWS KMS in the workspace’s region, and then register it with Anthropic under **Encryption keys**. The linked guide’s sample key policy needs the workspace’s compartment ID, so create the workspace first.
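
A KMS key’s ARN includes its region, so you can compare it with the workspace’s region before you register the key. This is a minimal sketch. The function name is hypothetical, and the account ID and key ID in the ARN are placeholders.

```python
def key_matches_workspace(key_arn: str, workspace_region: str) -> bool:
    """Hypothetical helper: check that a KMS key is in the workspace's region."""
    # KMS key ARNs have the form arn:PARTITION:kms:REGION:ACCOUNT:key/KEY_ID.
    parts = key_arn.split(":", 5)
    if (
        len(parts) != 6
        or parts[0] != "arn"
        or parts[2] != "kms"
        or not parts[5].startswith("key/")
    ):
        raise ValueError(f"Not a KMS key ARN: {key_arn}")
    return parts[3] == workspace_region


# Placeholder ARN. Replace it with your key's ARN.
arn = "arn:aws:kms:us-east-2:111122223333:key/1234abcd-12ab-34cd-56ef-1234567890ab"
print(key_matches_workspace(arn, "us-east-2"))  # True
```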

To set up your bucket for [customer-owned storage](https://platform.claude.com/docs/en/manage-claude/enterprise-frontier-safeguards/external-storage?cloud=aws), read [what the bucket and its AWS account need](https://platform.claude.com/docs/en/manage-claude/enterprise-frontier-safeguards/external-storage?cloud=aws#before-you-begin), then [create and connect your bucket](https://platform.claude.com/docs/en/manage-claude/enterprise-frontier-safeguards/external-storage?cloud=aws#create-the-bucket-and-roles). In the Claude Console, the **Connect storage** dialog fills in **AWS account ID** with the ID of the AWS account where you signed up. To create your bucket in a different AWS account, change the ID. Workspaces can use your bucket once **Test setup** passes.
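
Because the dialog fills in **AWS account ID** for you, it can help to confirm that your cloud admin’s credentials belong to that account before they run the setup file. This sketch assumes a Boto3 STS client. The function name is hypothetical.

```python
def require_account(sts, expected_account_id: str) -> str:
    """Hypothetical helper: stop if the current credentials are for another account.

    Assumption: `sts` is a Boto3 STS client.
    """
    # GetCallerIdentity returns the account that owns the current credentials.
    actual = sts.get_caller_identity()["Account"]
    if actual != expected_account_id:
        raise RuntimeError(
            f"Signed in to account {actual}, but the dialog shows {expected_account_id}"
        )
    return actual
```

For example, call `require_account(boto3.client("sts"), "111122223333")`, and replace the placeholder ID with the one in the **Connect storage** dialog.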

## 2. Turn on EFS for a workspace

To turn on Enterprise Frontier Safeguards for a workspace, go to the [Data retention](https://platform.claude.com/data-controls/retention) page in the Claude Console. For the workspace, select **Enterprise Frontier Safeguards** and your storage, add your own key if you want one, and save once.

<Steps>
  <Step title="Select Enterprise Frontier Safeguards">
    If your organization has a Legacy Zero Data Retention (ZDR) arrangement, you need a new workspace to use EFS. The Claude Console marks the **Enterprise Frontier Safeguards** card **Ineligible** for an existing workspace on **Legacy ZDR**. Instead, select the card as you create the workspace, as [Before you begin](https://platform.claude.com/docs/en/manage-claude/enterprise-frontier-safeguards/setup-claude-platform-on-aws#before-you-begin) describes. Keep your traffic on your existing workspaces until you finish [Check your setup](https://platform.claude.com/docs/en/manage-claude/enterprise-frontier-safeguards/setup-claude-platform-on-aws#check-your-setup).

    Otherwise, at the top of the page, switch from **Organization** to the workspace that you created for EFS. Then, select the **Enterprise Frontier Safeguards** card.

    If the Claude Console marks the card **Ineligible**, the badge’s tooltip says why and what to do. If the Claude Console hides the card, contact your Anthropic account team.

    Stay on this page for the remaining steps, and don’t save until the last one.
  </Step>

  <Step title="Select your storage">
    <Warning>
      Until [your bucket selection takes effect](https://platform.claude.com/docs/en/manage-claude/enterprise-frontier-safeguards/external-storage?cloud=aws#how-long-changes-take), Sealed Safety Data might go to Anthropic-managed storage, even from a new workspace, and even if your organization has a Legacy ZDR arrangement. Send only test requests with no sensitive data to this workspace until 10 minutes after the first new object arrives under `slab/` or `safeguards-data/slab/` in your bucket.
    </Warning>

    Select your bucket under both of the workspace’s storage settings:

    * **Sealed Safety Data storage:** Sets where Anthropic sends [Sealed Safety Data](https://platform.claude.com/docs/en/manage-claude/enterprise-frontier-safeguards/customer-owned-storage?cloud=aws#what-is-stored): prompts, responses, and model reasoning, encrypted in Anthropic’s format. Your team can’t read Sealed Safety Data, even in your own bucket.
    * **Safety Case and Transcript storage:** Sets where Anthropic sends Transcripts and [Safety Cases](https://platform.claude.com/docs/en/manage-claude/enterprise-frontier-safeguards/flagged-cases) for your team to read.

    Select your bucket under **Safety Case and Transcript storage** even if the Claude Console marks that setting as optional. EFS requires a bucket there. If you leave that setting empty, your save might fail or leave Anthropic Human Review on.

    Keep these points in mind when you select your bucket:

    * If the Claude Console doesn’t show **Safety Case and Transcript storage**, contact your Anthropic account team before you save. If the Claude Console refuses your bucket, contact your Anthropic account team before you connect another bucket.
    * After you save a bucket under **Safety Case and Transcript storage**, you can’t clear that setting while the workspace is on EFS. To [move to another bucket](https://platform.claude.com/docs/en/manage-claude/enterprise-frontier-safeguards/external-storage-manage#change-your-bucket), ask your Anthropic account team first.
    * If your bucket stops working, tell your Anthropic account team as soon as you notice. Anthropic can’t write data to your bucket during the failure. About 1 day after that data was sent, Anthropic deletes whatever it hasn’t recovered. See [If your bucket stops working](https://platform.claude.com/docs/en/manage-claude/enterprise-frontier-safeguards/external-storage-manage#if-your-bucket-stops-working).

    Once a workspace uses your bucket, the bucket is tied to this organization, and you can’t delete its storage destination. Treat the tie as permanent.

    <Warning>
      Check that the [Compliance API](https://platform.claude.com/docs/en/manage-claude/compliance-api) is on before you send requests, and keep it on. Requests that you send while it’s off might not have a Transcript, even after you turn it on. In another tab, find the **Compliance API** toggle on the [Compliance](https://platform.claude.com/data-controls/compliance) page.
    </Warning>
  </Step>

  <Step title="Attach a customer-managed key">
    This step is optional. To encrypt your data with your own key, select the key under **Encryption key**. You can select a key once you’ve [created and registered it](https://platform.claude.com/docs/en/manage-claude/cmek-claude-platform-on-aws). Attaching a key is permanent, so read the [limitations of customer-managed keys](https://platform.claude.com/docs/en/manage-claude/cmek#what-you-commit-to) before you save.

    A key also turns off some features. See [what changes with a key](https://platform.claude.com/docs/en/manage-claude/cmek-coverage-claude-platform#turned-off-or-changed).
  </Step>

  <Step title="Save">
    Click **Save**. When you save, the Claude Console turns [Anthropic Human Review](https://platform.claude.com/docs/en/manage-claude/enterprise-frontier-safeguards/human-review-and-access-transparency#turn-off-anthropic-human-review) off for the workspace. With EFS, Anthropic Human Review is always off. Once the change takes effect, [a small, specialized team at Anthropic](https://platform.claude.com/docs/en/manage-claude/enterprise-frontier-safeguards/human-review-and-access-transparency#who-at-anthropic-can-access-your-data) no longer reviews the workspace’s new prompts and responses. From then on, reviewing [Safety Cases](https://platform.claude.com/docs/en/manage-claude/enterprise-frontier-safeguards/flagged-cases) is your team’s job.

    Turning on EFS also turns on [Access Transparency](https://platform.claude.com/docs/en/manage-claude/enterprise-frontier-safeguards/human-review-and-access-transparency#check-access-transparency) for the workspace unless it’s already on. You can’t turn Access Transparency off. If the Compliance API is off, Access Transparency can’t turn on, and Anthropic refuses the save.
  </Step>
</Steps>
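
Because you save only once and some effects are permanent, you might review the pending settings as a checklist first. This is a minimal sketch of the rules in these steps, not the Claude Console’s own validation. The class, field, and function names and the bucket name are hypothetical.

```python
from dataclasses import dataclass
from typing import Optional


@dataclass
class PendingSave:
    """Hypothetical record of what you selected on the Data retention page."""

    efs_selected: bool
    sealed_data_bucket: Optional[str]
    case_bucket: Optional[str]
    compliance_api_on: bool
    key_arn: Optional[str] = None  # A customer-managed key is optional.


def problems(save: PendingSave) -> list:
    """Return the items to fix before you save."""
    found = []
    if not save.efs_selected:
        found.append("select the EFS card")
    if not save.sealed_data_bucket:
        found.append("select Sealed Safety Data storage")
    # EFS requires this bucket even if the console marks it as optional.
    if not save.case_bucket:
        found.append("select Safety Case and Transcript storage")
    if not save.compliance_api_on:
        found.append("turn on the Compliance API")
    return found


def permanent_effects(save: PendingSave) -> list:
    """Return the changes to treat as permanent after you save."""
    effects = ["Access Transparency stays on", "bucket is tied to this organization"]
    if save.key_arn:
        effects.append("key stays attached")
    return effects


pending = PendingSave(True, "example-efs-bucket", None, True)
print(problems(pending))  # ['select Safety Case and Transcript storage']
```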

## 3. Check your setup

Send test requests with no sensitive data to the workspace. Once [your bucket selection takes effect](https://platform.claude.com/docs/en/manage-claude/enterprise-frontier-safeguards/external-storage?cloud=aws#how-long-changes-take), new objects appear under `slab/` or `safeguards-data/slab/` in the bucket that you selected under **Sealed Safety Data storage**. Wait 10 minutes after the first new object before you send real traffic. If another workspace already sends data to this bucket, new objects don’t prove that this change took effect, so ask your Anthropic account team before you send real traffic.
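
One way to time the wait is to list both prefixes, find the earliest object written after you saved, and add 10 minutes. This sketch assumes a Boto3 S3 client with permission to list the bucket, and a bucket that no other workspace writes to. The function and parameter names are hypothetical.

```python
from datetime import datetime, timedelta
from typing import Optional

PREFIXES = ("slab/", "safeguards-data/slab/")
WAIT = timedelta(minutes=10)


def real_traffic_time(s3, bucket: str, saved_at: datetime) -> Optional[datetime]:
    """Hypothetical helper: return the earliest time to send real traffic.

    Returns None if no new object has arrived yet.
    Assumptions: `s3` is a Boto3 S3 client, `saved_at` is timezone-aware,
    and no other workspace writes to this bucket.
    """
    first = None
    paginator = s3.get_paginator("list_objects_v2")
    for prefix in PREFIXES:
        for page in paginator.paginate(Bucket=bucket, Prefix=prefix):
            # A page with no matching objects has no "Contents" key.
            for obj in page.get("Contents", []):
                modified = obj["LastModified"]
                if modified > saved_at and (first is None or modified < first):
                    first = modified
    return None if first is None else first + WAIT
```

For example, call `real_traffic_time(boto3.client("s3"), "example-efs-bucket", saved_at)` with your own bucket name and the time that you saved, and repeat until it returns a time.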

On the [Workspaces](https://platform.claude.com/settings/workspaces) page, select the workspace and check that **Cases, transcripts** under **Data retention** shows the bucket that you selected under **Safety Case and Transcript storage**. If it’s missing or shows another bucket, contact your Anthropic account team before you send real traffic. If it reads **Not copied to your storage**, select your bucket under **Safety Case and Transcript storage** on the workspace’s [Data retention](https://platform.claude.com/data-controls/retention) page, and click **Save**.

## Check who reaches your bucket and key

To see who reaches your Amazon S3 bucket and your customer-managed key, check your own logs. If you find a caller that is neither your team nor one of the Anthropic callers described here, contact your Anthropic account team.

* **Amazon S3 bucket:** Open **Event history** in AWS CloudTrail in `us-east-2`, even if your bucket is in another region. Every `AssumeRole` call into the IAM roles that your setup created should come from the Anthropic AWS account that your setup file named. The Claude Console’s setup files name account `804820989669`. To log reads, writes, and deletes of objects too, see [Anthropic’s calls in AWS CloudTrail](https://platform.claude.com/docs/en/manage-claude/enterprise-frontier-safeguards/external-storage-manage?cloud=aws#cloudtrail).
* **Customer-managed key:** Once [your key takes effect](https://platform.claude.com/docs/en/manage-claude/cmek-how-it-works#when-your-key-takes-effect), CloudTrail shows `Encrypt` or `Decrypt` calls on your key, but not one for each request. Every call from outside your team should show `userIdentity.invokedBy` set to `aws-external-anthropic.amazonaws.com`, the AWS service principal that your key policy allows.
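
Both checks can be scripted against CloudTrail event history. This is a minimal sketch, assuming a Boto3 CloudTrail client and that you can recognize your team’s calls by AWS account ID. The function and parameter names are hypothetical.

```python
import json

ANTHROPIC_ACCOUNT = "804820989669"  # Confirm against your own setup file.
ANTHROPIC_PRINCIPAL = "aws-external-anthropic.amazonaws.com"


def lookup(cloudtrail, event_name: str):
    """Yield parsed records for one event name from a Boto3 CloudTrail client."""
    attributes = [{"AttributeKey": "EventName", "AttributeValue": event_name}]
    paginator = cloudtrail.get_paginator("lookup_events")
    for page in paginator.paginate(LookupAttributes=attributes):
        for event in page["Events"]:
            # The full record is a JSON string.
            yield json.loads(event["CloudTrailEvent"])


def unexpected_role_calls(records, role_arns: set) -> list:
    """Return AssumeRole records for your setup roles from any other account."""
    return [
        record
        for record in records
        if (record.get("requestParameters") or {}).get("roleArn") in role_arns
        and record.get("userIdentity", {}).get("accountId") != ANTHROPIC_ACCOUNT
    ]


def unexpected_key_calls(records, key_arn: str, team_accounts: set) -> list:
    """Return records on your key from neither your team nor Anthropic's principal."""
    found = []
    for record in records:
        arns = {resource.get("ARN") for resource in record.get("resources") or []}
        identity = record.get("userIdentity", {})
        if (
            key_arn in arns
            and identity.get("invokedBy") != ANTHROPIC_PRINCIPAL
            # Assumption: your team's calls come from these account IDs.
            and identity.get("accountId") not in team_accounts
        ):
            found.append(record)
    return found
```

For the roles, pass `lookup(client, "AssumeRole")` with a client from `boto3.client("cloudtrail", region_name="us-east-2")`. For the key, look up `Encrypt` and `Decrypt` with a client in the key’s region. Event history covers the last 90 days.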

## IAM permissions

The IAM principal that you sign in with needs permission to set up storage. The `AnthropicFullAccess` policy includes it. In a policy of your own, allow these `aws-external-anthropic` actions on `Resource: "*"`:

* `RegisterAccountExternalStorage`: Connect a storage destination.
* `ActivateAccountExternalStorage`: Run **Test setup**.
* `GetAccountExternalStorage`: View a storage destination.
* `ListAccountExternalStorages`: List your storage destinations.
* `UpdateAccountExternalStorage`: Change a storage destination’s display name.
* `DeregisterAccountExternalStorage`: Delete a storage destination. This doesn’t delete your S3 bucket.
* `GetAccountPrograms`: See what Anthropic has approved for your organization.
* `GetAccountWorkspacePolicy`: See your organization’s policy for new workspaces.
* `UpdateAccountWorkspacePolicy`: Change your organization’s policy for new workspaces.
* `UpdateComplianceSettings`: Change the Compliance API setting.
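
These actions can be written as one IAM policy statement. This sketch prints a policy document that allows only these ten actions, so it isn’t a complete policy for setup. The statement ID is a hypothetical label.

```python
import json

SERVICE = "aws-external-anthropic"
ACTIONS = [
    "RegisterAccountExternalStorage",
    "ActivateAccountExternalStorage",
    "GetAccountExternalStorage",
    "ListAccountExternalStorages",
    "UpdateAccountExternalStorage",
    "DeregisterAccountExternalStorage",
    "GetAccountPrograms",
    "GetAccountWorkspacePolicy",
    "UpdateAccountWorkspacePolicy",
    "UpdateComplianceSettings",
]

policy = {
    "Version": "2012-10-17",
    "Statement": [
        {
            "Sid": "EfsStorageSetup",  # Hypothetical label; any valid Sid works.
            "Effect": "Allow",
            # IAM actions have the form service:Action.
            "Action": [f"{SERVICE}:{action}" for action in ACTIONS],
            "Resource": "*",
        }
    ],
}

print(json.dumps(policy, indent=2))
```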

Allow these actions even if [IAM actions for Claude Platform on AWS](https://platform.claude.com/docs/en/api/claude-platform-on-aws-iam-actions) doesn’t list them. That page lists the other actions that you need in parts 1 and 2:

* `AssumeConsole`
* `CreateWorkspace`
* `ListWorkspaces`
* `GetWorkspace`
* `UpdateWorkspace`
* `RegisterKey`
* `ListKeys`
* `GetKey`

Your IAM principal also needs two AWS STS actions: `sts:GetWebIdentityToken` and `sts:TagGetWebIdentityToken`. The `AnthropicFullAccess` policy includes both. If you use a policy of your own, grant both actions as shown in [IAM policies](https://platform.claude.com/docs/en/build-with-claude/claude-platform-on-aws#iam-policies).
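
To catch gaps in a policy of your own, you can compare its `Allow` statements with every action named so far. This is a minimal sketch with a hypothetical function name. It assumes that the console, workspace, and key actions also use the `aws-external-anthropic` prefix, and it ignores `Deny`, `NotAction`, `Resource`, and `Condition`, so it doesn’t replace IAM’s own policy evaluation.

```python
from fnmatch import fnmatchcase

ANTHROPIC_ACTIONS = [
    "RegisterAccountExternalStorage", "ActivateAccountExternalStorage",
    "GetAccountExternalStorage", "ListAccountExternalStorages",
    "UpdateAccountExternalStorage", "DeregisterAccountExternalStorage",
    "GetAccountPrograms", "GetAccountWorkspacePolicy",
    "UpdateAccountWorkspacePolicy", "UpdateComplianceSettings",
    # Assumption: these use the same service prefix as the actions above.
    "AssumeConsole", "CreateWorkspace", "ListWorkspaces", "GetWorkspace",
    "UpdateWorkspace", "RegisterKey", "ListKeys", "GetKey",
]
REQUIRED = [f"aws-external-anthropic:{name}" for name in ANTHROPIC_ACTIONS] + [
    "sts:GetWebIdentityToken",
    "sts:TagGetWebIdentityToken",
]


def as_list(value) -> list:
    """IAM accepts a single value or a list for Statement and Action."""
    return value if isinstance(value, list) else [value]


def missing_actions(policy: dict) -> list:
    """Hypothetical helper: return required actions that no Allow statement names."""
    patterns = [
        action.lower()
        for statement in as_list(policy["Statement"])
        if statement.get("Effect") == "Allow"
        for action in as_list(statement.get("Action", []))
    ]
    # IAM matches action names without regard to case and supports * and ? wildcards.
    return [
        action
        for action in REQUIRED
        if not any(fnmatchcase(action.lower(), pattern) for pattern in patterns)
    ]


example = {
    "Statement": {"Effect": "Allow", "Action": "aws-external-anthropic:*", "Resource": "*"}
}
print(missing_actions(example))
# ['sts:GetWebIdentityToken', 'sts:TagGetWebIdentityToken']
```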

To attach a key, you also need the [KMS permissions for that key](https://platform.claude.com/docs/en/manage-claude/cmek-claude-platform-on-aws#prerequisites).

## Next steps

<CardGroup cols={2}>
  <Card title="If your key stops working" icon="lock" href="https://platform.claude.com/docs/en/manage-claude/enterprise-frontier-safeguards/customer-managed-keys#if-your-key-stops-working">
    What happens to requests, and what to do.
  </Card>

  <Card title="If your bucket stops working" icon="database" href="https://platform.claude.com/docs/en/manage-claude/enterprise-frontier-safeguards/external-storage-manage#if-your-bucket-stops-working">
    What happens to your data, and how to recover.
  </Card>

  <Card title="Change or stop using your bucket" icon="sliders" href="https://platform.claude.com/docs/en/manage-claude/enterprise-frontier-safeguards/external-storage-manage#change-or-stop-using-your-bucket">
    Move to a new bucket or take a workspace off EFS.
  </Card>
</CardGroup>