---
title: Customer-owned storage
url: https://platform.claude.com/docs/en/manage-claude/enterprise-frontier-safeguards/customer-owned-storage
description: Keep data in a bucket in your own cloud account.
---

<Warning>
  Enterprise Frontier Safeguards is in beta. It’s available under your agreement with Anthropic, such as the Internal use only terms, the [Commercial Terms of Service](https://www.anthropic.com/legal/commercial-terms), and the [Service Specific Terms](https://www.anthropic.com/legal/service-specific-terms).
</Warning>

<Where cloud="aws" label="Claude Platform on AWS">

With Enterprise Frontier Safeguards (EFS), you bring your own storage and keep your data under your own access policies and audit logging. Anthropic deletes prompts and responses promptly after the response is generated and both are written to your bucket. You provide storage for:

</Where>

<Where cloud="gcp" label="Claude Models on Google Cloud (Anthropic managed)">

Customer-owned storage keeps a workspace’s data in a bucket in your own cloud account, not in Anthropic-managed storage. Enterprise Frontier Safeguards (EFS) requires it for Sealed Safety Data. On [Claude Models on Google Cloud (Anthropic managed)](https://platform.claude.com/docs/en/build-with-claude/claude-models-on-google-cloud/anthropic-managed), EFS also requires it for Transcripts and Safety Cases. Three categories of data can go into your bucket:

</Where>

<Where cloud="claude" label="Claude Platform">

Customer-owned storage keeps a workspace’s Sealed Safety Data and Transcripts in a bucket in your own cloud account, not in Anthropic-managed storage. Enterprise Frontier Safeguards (EFS) requires it for Sealed Safety Data. For Transcripts and Safety Cases, it’s optional on Claude Platform. Three categories of data can go into your bucket:

</Where>

* **[Sealed Safety Data](https://platform.claude.com/docs/en/manage-claude/enterprise-frontier-safeguards/customer-owned-storage#what-is-stored):** Prompts, responses, and model reasoning, encrypted in Anthropic’s format.
* **Transcripts:** Copies of prompts and responses in a form your team can read.
* **Safety Correspondence:** Safety Cases, Safety Notices, and your Safety Case Responses. It never contains prompts or responses. Your team reviews Safety Cases as described in [Review Safety Cases](https://platform.claude.com/docs/en/manage-claude/enterprise-frontier-safeguards/flagged-cases).

<Where bucket="s3" label="Amazon S3">In your own cloud account, you create the Amazon S3 bucket, an encryption key, and roles. The key encrypts the bucket, and the roles give Anthropic access to it.</Where> <Where bucket="gcs" label="Google Cloud Storage">In your own cloud account, you create the Google Cloud Storage bucket, an encryption key, custom roles, and grants to Anthropic’s accounts. The key encrypts the bucket, and the grants give Anthropic access to it.</Where> <Where bucket="s3" label="Amazon S3">Your account’s logs record each time Anthropic assumes one of your roles (see [Anthropic’s calls in AWS CloudTrail](https://platform.claude.com/docs/en/manage-claude/enterprise-frontier-safeguards/external-storage-manage#cloudtrail)).</Where>

You can remove Anthropic’s access. If you remove access to the bucket that holds Sealed Safety Data, Anthropic might refuse requests in the affected workspace until you restore it. <Where bucket="s3" label="Amazon S3">To remove access, follow the steps in [Stop using your bucket](https://platform.claude.com/docs/en/manage-claude/enterprise-frontier-safeguards/external-storage-manage#stop-using-your-bucket) in order.</Where> <Where bucket="gcs" label="Google Cloud Storage">To remove access, follow the steps in [Stop using your bucket](https://platform.claude.com/docs/en/manage-claude/enterprise-frontier-safeguards/external-storage#gcs-stop-using-your-bucket) in order.</Where>
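
<Where bucket="s3" label="Amazon S3">

To audit when your roles are assumed, you can filter your CloudTrail logs by role ARN. This is a minimal sketch, assuming a decompressed CloudTrail log file and assuming the calls appear as AWS STS events whose names start with `AssumeRole`. The role ARNs, the helper name, and the sample records are hypothetical.

```python
import json

# Assumption: hypothetical ARNs. Use the ARNs of the roles you created.
ROLE_ARNS = {
    "arn:aws:iam::111122223333:role/example-write-role",
    "arn:aws:iam::111122223333:role/example-review-role",
}


def role_assumptions(log_text: str, role_arns: set[str]) -> list[tuple[str, str]]:
    """Hypothetical helper: return (event time, role ARN) for matching STS calls."""
    matches = []
    for record in json.loads(log_text).get("Records", []):
        if record.get("eventSource") != "sts.amazonaws.com":
            continue
        # Assumption: the calls are logged under an AssumeRole* event name.
        if not record.get("eventName", "").startswith("AssumeRole"):
            continue
        # requestParameters can be null, so fall back to an empty dict.
        role_arn = (record.get("requestParameters") or {}).get("roleArn")
        if role_arn in role_arns:
            matches.append((record["eventTime"], role_arn))
    return matches


# Made-up records, trimmed to the fields the helper reads.
sample_log = json.dumps({
    "Records": [
        {
            "eventTime": "2025-01-01T09:00:00Z",
            "eventSource": "sts.amazonaws.com",
            "eventName": "AssumeRole",
            "requestParameters": {
                "roleArn": "arn:aws:iam::111122223333:role/example-review-role"
            },
        },
        {
            "eventTime": "2025-01-01T09:05:00Z",
            "eventSource": "sts.amazonaws.com",
            "eventName": "GetCallerIdentity",
            "requestParameters": None,
        },
    ]
})

for event_time, role_arn in role_assumptions(sample_log, ROLE_ARNS):
    print(event_time, role_arn)
```

Matching on the role ARN returns every caller of those roles, so it also shows any use you didn’t expect.

</Where>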

Anthropic doesn’t charge for customer-owned storage, but your cloud provider bills you for storage, reads, writes, and key operations, plus any applicable network transfer.
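
A rough monthly estimate multiplies each billed item by its rate and adds the results. This is a minimal sketch that assumes flat per-unit pricing. The item names, usage figures, and rates are made-up placeholders, not provider prices, so substitute the values from your provider’s pricing page.

```python
from decimal import Decimal

# Assumption: made-up rates per unit, not real prices.
RATES = {
    "storage_gb_months": Decimal("0.02"),
    "reads_thousands": Decimal("0.001"),
    "writes_thousands": Decimal("0.01"),
    "key_operations_thousands": Decimal("0.005"),
    "transfer_gb": Decimal("0.05"),
}


def monthly_cost(usage: dict[str, int], rates: dict[str, Decimal]) -> Decimal:
    """Hypothetical helper: sum quantity times rate over each billed item."""
    return sum((rates[item] * quantity for item, quantity in usage.items()), Decimal(0))


# Assumption: made-up usage for one month.
usage = {
    "storage_gb_months": 100,
    "reads_thousands": 50,
    "writes_thousands": 200,
    "key_operations_thousands": 30,
    "transfer_gb": 10,
}

print(f"{monthly_cost(usage, RATES):.2f}")  # 4.70
```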

<CardGroup cols={3}>
  <Where cloud="aws" label="Claude Platform on AWS">

  <Card title="Set up Enterprise Frontier Safeguards on Claude Platform on AWS" icon="settings" href="https://platform.claude.com/docs/en/manage-claude/enterprise-frontier-safeguards/setup-claude-platform-on-aws">
    Turn on Enterprise Frontier Safeguards for a workspace and choose its storage and key.
  </Card>

  </Where>

  <Where cloud="claude" label="Claude Platform">

  <Where bucket="s3" label="Amazon S3">

  <Card title="Set up customer-owned storage" icon="settings" href="https://platform.claude.com/docs/en/manage-claude/enterprise-frontier-safeguards/external-storage">
    Create your bucket, its key, and its roles, then connect them in the Claude Console.
  </Card>

  </Where>

  <Where bucket="gcs" label="Google Cloud Storage">

  <Card title="Set up customer-owned storage on Google Cloud Storage" icon="settings" href="https://platform.claude.com/docs/en/manage-claude/enterprise-frontier-safeguards/external-storage#google-cloud-storage">
    Create your bucket, its key, and its roles, then connect them in the Claude Console.
  </Card>

  </Where>

  </Where>

  <Where cloud="gcp" label="Claude Models on Google Cloud (Anthropic managed)">

  <Card title="Set up Enterprise Frontier Safeguards on Claude Models on Google Cloud (Anthropic managed)" icon="settings" href="https://platform.claude.com/docs/en/manage-claude/enterprise-frontier-safeguards/setup-claude-models-on-google-cloud-anthropic-managed">
    Turn on Enterprise Frontier Safeguards for a workspace and choose its storage and key.
  </Card>

  </Where>

  <Where bucket="s3" label="Amazon S3">

  <Card title="Manage customer-owned storage" icon="database" href="https://platform.claude.com/docs/en/manage-claude/enterprise-frontier-safeguards/external-storage-manage">
    Check your bucket’s status, fix a bucket that stops working, and change or stop using it.
  </Card>

  </Where>

  <Where bucket="gcs" label="Google Cloud Storage">

  <Card title="If your bucket stops working" icon="database" href="https://platform.claude.com/docs/en/manage-claude/enterprise-frontier-safeguards/external-storage#gcs-if-your-bucket-stops-working">
    Fix a bucket that stops working, or stop using it.
  </Card>

  </Where>

  <Where cloud="claude" label="Claude Platform">

  <Card title="Set up customer-owned storage with the Admin API" icon="code" href="https://platform.claude.com/docs/en/manage-claude/enterprise-frontier-safeguards/external-storage?method=api">
    Register, activate, and attach your bucket with the Admin API. You still get the setup file from the Claude Console.
  </Card>

  </Where>
</CardGroup>

## What’s stored, and where

The three data categories differ in who can read them and in what happens if Anthropic can’t write to your bucket. <Where cloud="claude" label="Claude Platform"><Where bucket="s3" label="Amazon S3">[Transcripts and Safety Cases in your bucket](https://platform.claude.com/docs/en/manage-claude/enterprise-frontier-safeguards/external-storage#case-and-transcript-bucket) explains which buckets can receive Transcripts and Safety Cases.</Where> <Where bucket="gcs" label="Google Cloud Storage">[Use your Cloud Storage bucket in a workspace](https://platform.claude.com/docs/en/manage-claude/enterprise-frontier-safeguards/external-storage#gcs-use-your-bucket-in-a-workspace) explains how to select your bucket for Transcripts and Safety Cases.</Where></Where> <Where cloud="aws" label="Claude Platform on AWS">EFS also requires your bucket for Transcripts and Safety Cases.</Where> <Where cloud="gcp" label="Claude Models on Google Cloud (Anthropic managed)">EFS also requires your bucket for Transcripts and Safety Cases.</Where>

| Data category | Who can read it | If Anthropic can’t write to your bucket |
| ----- | ----- | ----- |
| Sealed Safety Data: prompts, responses, and model reasoning, encrypted in Anthropic’s format. | Your team can’t read it, even in storage you own. It’s for automated safety monitoring. For details, see [When does automated safety monitoring access your data?](https://platform.claude.com/docs/en/manage-claude/enterprise-frontier-safeguards/human-review-and-access-transparency#who-at-anthropic-can-access-your-data) | <Where bucket="s3" label="Amazon S3">Requests to the workspace keep working during a [grace period of up to 24 hours](https://platform.claude.com/docs/en/manage-claude/enterprise-frontier-safeguards/external-storage-manage#if-your-bucket-stops-working). After that, Anthropic might refuse them. Anthropic retries writes for a limited time and doesn’t fall back to Anthropic-managed storage. Tell your Anthropic account team as soon as you notice a failure, because Anthropic deletes data that hasn’t reached your bucket. On Claude Platform, it deletes that data about 72 hours after the request. On any other platform, it can delete that data as soon as about a day after the request.</Where> <Where bucket="gcs" label="Google Cloud Storage">Requests to the workspace keep working during a grace period of up to 24 hours. After that, Anthropic might refuse them. Anthropic retries a failed write. To avoid losing the unwritten data, restore your bucket within about 46 hours of the request and keep each workspace on it. Anthropic stops retrying by about 72 hours after the request, then deletes the data. Nobody can recover that data, and it doesn’t go to Anthropic-managed storage. Tell your Anthropic account team as soon as you notice a failure. See [If your bucket stops working](https://platform.claude.com/docs/en/manage-claude/enterprise-frontier-safeguards/external-storage#gcs-if-your-bucket-stops-working).</Where> |
| Transcripts of your prompts and responses. They might include requests that never lead to a Safety Case, so plan who can read your bucket. | Your team. Anthropic writes them in a form your team can read. | <Where cloud="claude aws" label="Claude Platform or Claude Platform on AWS">A failure of this storage alone doesn’t block requests.</Where> You don’t receive Transcripts or Safety Cases in your bucket while Anthropic can’t write to it. |
| Safety Correspondence: Safety Cases, Safety Notices, and your Safety Case Responses. | Your team, and Anthropic (see the paragraph after this table). | The same as for Transcripts. |

Safety Cases, Safety Notices, and your Safety Case Responses (together, Safety Correspondence) never contain your prompts or responses. A Safety Case contains identifiers and details such as status, timestamps, policy categories, any enforcement action taken, and references to the related Transcripts. <Where bucket="s3" label="Amazon S3">Anthropic can read Safety Cases and your Safety Case Responses in your bucket through [the review role](https://platform.claude.com/docs/en/manage-claude/enterprise-frontier-safeguards/external-storage#create-the-roles). Its identities can’t read your Transcripts, and they can’t write or change your Safety Case Responses.</Where> <Where bucket="gcs" label="Google Cloud Storage">Anthropic can read Safety Cases and your Safety Case Responses in your bucket. Its identities can’t read your Transcripts, and they can’t write or change your Safety Case Responses.</Where> Wherever your Safety Cases are delivered, Anthropic also keeps a record of Safety Correspondence, which authorized Anthropic personnel can read. That record doesn’t contain prompts or responses.
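
The Sealed Safety Data row of the table gives two clocks: one for when requests might be refused and one for when unwritten data can be lost. This minimal sketch turns the second one into a timestamp for incident planning. It treats the approximate hours as exact. The helper name and the `bucket` and `platform` labels are hypothetical.

```python
from datetime import datetime, timedelta, timezone


def restore_by(request_time: datetime, bucket: str, platform: str) -> datetime:
    """Hypothetical helper: approximate time after which a request's data can be lost."""
    if bucket == "gcs":
        hours = 46  # Restore within about 46 hours of the request.
    elif bucket == "s3":
        # About 72 hours on Claude Platform, about a day on other platforms.
        hours = 72 if platform == "claude" else 24
    else:
        raise ValueError(f"unknown bucket type: {bucket}")
    return request_time + timedelta(hours=hours)


# Made-up time of the first request whose write failed.
failed_at = datetime(2025, 1, 1, 9, 0, tzinfo=timezone.utc)

print(restore_by(failed_at, "gcs", "claude").isoformat())  # 2025-01-03T07:00:00+00:00
```

The data-loss clock runs per request, so the earliest request with a failed write sets your first deadline.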

### The two storage settings

On the **Enterprise Frontier Safeguards** card, each workspace has two storage settings:

* **Sealed Safety Data storage** sets where Anthropic sends Sealed Safety Data. It’s required, and it offers only your own storage.
* **Safety Case and Transcript storage** sets where Anthropic sends Transcripts and Safety Cases. <Where cloud="claude" label="Claude Platform">It’s optional. If you don’t select a bucket for it, your team gets Safety Cases only if your organization has [access to the Safety Cases API](https://platform.claude.com/docs/en/manage-claude/enterprise-frontier-safeguards/safety-cases-api#get-access). **Not copied to your storage** means that Anthropic doesn’t send Transcripts or Safety Cases to your bucket. <Where bucket="s3" label="Amazon S3">If the bucket under **Sealed Safety Data storage** [can receive them](https://platform.claude.com/docs/en/manage-claude/enterprise-frontier-safeguards/external-storage#case-and-transcript-bucket), you can select it here too, either when you first save or later.</Where> <Where bucket="gcs" label="Google Cloud Storage">If the Data retention page shows this setting, you can select the same bucket, either when you first save or later. See [Use your Cloud Storage bucket in a workspace](https://platform.claude.com/docs/en/manage-claude/enterprise-frontier-safeguards/external-storage#gcs-use-your-bucket-in-a-workspace).</Where></Where> <Where cloud="aws" label="Claude Platform on AWS">EFS requires it. See [Set up Enterprise Frontier Safeguards on Claude Platform on AWS](https://platform.claude.com/docs/en/manage-claude/enterprise-frontier-safeguards/setup-claude-platform-on-aws). **Not copied to your storage** means that Anthropic doesn’t send Transcripts or Safety Cases to your bucket.</Where> <Where cloud="gcp" label="Claude Models on Google Cloud (Anthropic managed)">EFS requires it. See [Set up Enterprise Frontier Safeguards on Claude Models on Google Cloud (Anthropic managed)](https://platform.claude.com/docs/en/manage-claude/enterprise-frontier-safeguards/setup-claude-models-on-google-cloud-anthropic-managed). **Not copied to your storage** means that Anthropic doesn’t send Transcripts or Safety Cases to your bucket.</Where>

Transcripts and Safety Cases go to the same bucket, and you can’t choose one without the other.
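
These rules can be written as a small check against your own workspace inventory. This is a minimal sketch, not an Anthropic API: the class, its fields, the platform labels, and the bucket name are all hypothetical.

```python
from dataclasses import dataclass
from typing import Optional

# Hypothetical labels for the platforms where EFS requires the second setting.
CASE_AND_TRANSCRIPT_REQUIRED = {"aws", "gcp"}


@dataclass(frozen=True)
class StorageSettings:
    """Hypothetical record of one workspace's two storage settings."""

    platform: str  # "claude", "aws", or "gcp"
    sealed_bucket: Optional[str]
    # One field, because Transcripts and Safety Cases go to the same bucket.
    case_and_transcript_bucket: Optional[str]


def missing_settings(settings: StorageSettings) -> list[str]:
    """Return the names of required settings that have no bucket."""
    missing = []
    if not settings.sealed_bucket:
        missing.append("Sealed Safety Data storage")
    if (
        settings.platform in CASE_AND_TRANSCRIPT_REQUIRED
        and not settings.case_and_transcript_bucket
    ):
        missing.append("Safety Case and Transcript storage")
    return missing


print(missing_settings(StorageSettings("claude", "example-bucket", None)))
# []
print(missing_settings(StorageSettings("aws", "example-bucket", None)))
# ['Safety Case and Transcript storage']
```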

### How long Sealed Safety Data stays

<Where cloud="claude" label="Claude Platform">

Sealed Safety Data stays in your bucket for a retention period of up to 28 days after you send the request.

</Where>

<Where cloud="gcp" label="Claude Models on Google Cloud (Anthropic managed)">

Sealed Safety Data stays in your bucket for a retention period of up to 28 days after you send the request.

</Where>

<Where cloud="aws" label="Claude Platform on AWS">

The retention period for Sealed Safety Data is up to 28 days after you send the request.

</Where>

<Where bucket="gcs" label="Google Cloud Storage">

Your bucket’s own lifecycle rules delete each object of Sealed Safety Data after it’s 28 days old and permanently remove it at least a day later.

</Where>

<Where bucket="s3" label="Amazon S3">

<Where cloud="claude" label="Claude Platform">

Anthropic deletes an object from your bucket once all the data in that object is past the retention period. You don’t need to set up any cleanup. [Old versions and some objects stay longer](https://platform.claude.com/docs/en/manage-claude/enterprise-frontier-safeguards/external-storage-manage#what-removes-data).
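
Under this rule, the newest data in an object decides when the object can be deleted. This minimal sketch shows the arithmetic, assuming one object can hold data from several requests and assuming the maximum 28-day period. The helper name and dates are hypothetical, and this isn’t Anthropic’s cleanup code.

```python
from datetime import date, timedelta

# Assumption: the maximum period. The retention period is "up to" 28 days.
RETENTION = timedelta(days=28)


def retention_end(request_dates: list[date]) -> date:
    """Hypothetical helper: date the newest request in an object reaches the limit."""
    # Assumption: one object can hold data from several requests.
    return max(request_dates) + RETENTION


# Made-up dates for two requests stored in the same object.
print(retention_end([date(2025, 1, 1), date(2025, 1, 3)]))  # 2025-01-31
```

In this example, the January 1 data stays two days past its own 28 days because it shares an object with the January 3 data.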

</Where>

</Where>