---
title: Manage customer-owned storage
url: https://platform.claude.com/docs/en/manage-claude/enterprise-frontier-safeguards/external-storage-manage
description: Check your bucket's status, fix the bucket if it stops working, and change or stop using it.
---

<Warning>
  Enterprise Frontier Safeguards is in beta. It’s available under your agreement with Anthropic, such as the Internal use only terms, the [Commercial Terms of Service](https://www.anthropic.com/legal/commercial-terms), and the [Service Specific Terms](https://www.anthropic.com/legal/service-specific-terms).
</Warning>

Use this page after a workspace uses [customer-owned storage](https://platform.claude.com/docs/en/manage-claude/enterprise-frontier-safeguards/customer-owned-storage) with [Enterprise Frontier Safeguards](https://platform.claude.com/docs/en/manage-claude/enterprise-frontier-safeguards/overview) (EFS). It covers how to check your bucket’s status, fix the bucket if it stops working, and change or stop using it.

## Bucket statuses

Find each bucket’s status under **Storage destinations** on the [Data retention](https://platform.claude.com/data-controls/retention) page in the Claude Console, with **Organization** selected at the top:

| Status | Meaning |
| ----- | ----- |
| **Needs setup** | <Where bucket="s3" label="Amazon S3">[**Test setup**](https://platform.claude.com/docs/en/manage-claude/enterprise-frontier-safeguards/external-storage#test-the-setup)</Where> <Where bucket="gcs" label="Google Cloud Storage">[**Test setup**](https://platform.claude.com/docs/en/manage-claude/enterprise-frontier-safeguards/external-storage#gcs-create-the-bucket)</Where> hasn’t passed. |
| **Ready** | Your bucket passed **Test setup**, and no workspace uses it. |
| **Active** | A workspace is set to use it. |
| **Failed last check** | The most recent check didn’t pass. See [If your bucket stops working](https://platform.claude.com/docs/en/manage-claude/enterprise-frontier-safeguards/external-storage-manage#if-your-bucket-stops-working). |
| **Draining** | No workspace uses it now, but one did. <Where bucket="s3" label="Amazon S3">[Keep your bucket, and Anthropic’s access to it](https://platform.claude.com/docs/en/manage-claude/enterprise-frontier-safeguards/external-storage-manage#change-or-stop-using-your-bucket).</Where> <Where bucket="gcs" label="Google Cloud Storage">[Keep your bucket, and Anthropic’s access to it](https://platform.claude.com/docs/en/manage-claude/enterprise-frontier-safeguards/external-storage#gcs-stop-using-your-bucket).</Where> |
| **Deleting** | <Where bucket="s3" label="Amazon S3">Anthropic is [finishing a delete](https://platform.claude.com/docs/en/manage-claude/enterprise-frontier-safeguards/external-storage-manage#delete-a-storage-destination) of this storage destination.</Where> <Where bucket="gcs" label="Google Cloud Storage">Anthropic is finishing a delete of this storage destination.</Where> You can’t use it. |

Anthropic checks a bucket before a workspace first uses it. Once a day, Anthropic also checks each bucket that a workspace uses or that shows as **Draining**. The daily check can pass even when your bucket’s IAM roles for [Transcripts and Safety Cases](https://platform.claude.com/docs/en/manage-claude/enterprise-frontier-safeguards/customer-owned-storage) are failing.

If the daily check is inconclusive, the status and the last-checked time don’t change, even if your bucket has stopped working. A **Draining** bucket stays **Draining** even if it fails the check.
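
The following minimal sketch models how one daily check can change what the Claude Console shows. The function name and the result values `passed`, `failed`, and `inconclusive` are hypothetical. It also assumes that a bucket a workspace uses shows as **Active** after it passes a check.

```python
def after_daily_check(status, last_checked, result, now):
    """Hypothetical model: return (status, last_checked) after one daily check."""
    if result == "inconclusive":
        # Nothing changes, even if the bucket has stopped working.
        return status, last_checked
    if status == "Draining":
        # A Draining bucket keeps its status whether it passes or fails.
        return status, now
    if result == "failed":
        return "Failed last check", now
    # Assumption: a bucket in use shows as Active after it passes.
    return "Active", now
```

In this model, two of the branches leave the status unchanged for a broken bucket, which is why the status alone can’t confirm that your bucket works.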

If a check fails, even for a **Draining** bucket, Anthropic usually emails the members of your organization who can manage encryption keys. On [Claude Models on Google Cloud (Anthropic managed)](https://platform.claude.com/docs/en/build-with-claude/claude-models-on-google-cloud/anthropic-managed#set-up-your-account) and [Claude Platform on AWS](https://platform.claude.com/docs/en/build-with-claude/claude-platform-on-aws#set-up-your-account), Anthropic instead usually emails the person who completed your organization’s setup.

<Where method="api" label="Admin API">

<Where bucket="s3" label="Amazon S3">

## Check your bucket

These Admin API requests use the credentials described in [Authenticate your requests](https://platform.claude.com/docs/en/manage-claude/enterprise-frontier-safeguards/external-storage#api-authenticate), on the Set up customer-owned storage page.

Get one bucket to see its status:

<CodeGroup>
  ```bash cURL
  curl https://api.anthropic.com/v1/organizations/external_storage/estrg_01SDCCSbTxrXDpWc1phhtcfK \
    -H "authorization: Bearer $ANTHROPIC_AUTH_TOKEN" \
    -H "anthropic-version: 2026-10-21" \
    -H "anthropic-beta: efs-2026-10-01"
  ```

  ```bash CLI
  ant beta:organization:external-storage retrieve \
    --external-storage-id estrg_01SDCCSbTxrXDpWc1phhtcfK
  ```

  ```python Python
  import anthropic

  client = anthropic.Anthropic()

  storage = client.beta.organization.external_storage.retrieve(
      "estrg_01SDCCSbTxrXDpWc1phhtcfK"
  )

  print(f"status: {storage.status.type}")
  ```

  ```typescript TypeScript
  import Anthropic from "@anthropic-ai/sdk";

  const client = new Anthropic();

  const storage = await client.beta.organization.externalStorage.retrieve(
    "estrg_01SDCCSbTxrXDpWc1phhtcfK"
  );

  console.log(`status: ${storage.status.type}`);
  ```

  ```csharp C#
  using Anthropic;

  AnthropicClient client = new();

  var storage = await client.Beta.Organization.ExternalStorage.Retrieve(
      "estrg_01SDCCSbTxrXDpWc1phhtcfK"
  );

  Console.WriteLine($"status: {storage.Status.Type.Raw()}");
  ```

  ```go Go
  package main

  import (
  	"context"
  	"fmt"
  	"log"

  	"github.com/anthropics/anthropic-sdk-go/v2"
  )

  func main() {
  	client := anthropic.NewClient()

  	storage, err := client.Beta.Organization.ExternalStorage.Get(
  		context.Background(),
  		"estrg_01SDCCSbTxrXDpWc1phhtcfK",
  		anthropic.BetaOrganizationExternalStorageGetParams{},
  	)
  	if err != nil {
  		log.Fatal(err)
  	}

  	fmt.Printf("status: %s\n", storage.Status.Type)
  }
  ```

  ```java Java
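  import com.anthropic.client.AnthropicClient;
  import com.anthropic.client.okhttp.AnthropicOkHttpClient;

  void main() {
      AnthropicClient client = AnthropicOkHttpClient.fromEnv();

      var storage = client.beta().organization().externalStorage()
          .retrieve("estrg_01SDCCSbTxrXDpWc1phhtcfK");

      IO.println("status: " + storage.status().type());
  }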
  ```

  ```php PHP
  <?php

  require_once __DIR__ . '/vendor/autoload.php';

  use Anthropic\Client;

  $client = new Client();

  $storage = $client->beta->organization->externalStorage->retrieve(
      externalStorageID: 'estrg_01SDCCSbTxrXDpWc1phhtcfK',
  );

  echo "status: {$storage->status->type}\n";
  ```

  ```ruby Ruby
  require "anthropic"

  client = Anthropic::Client.new

  storage = client.beta.organization.external_storage.retrieve("estrg_01SDCCSbTxrXDpWc1phhtcfK")

  puts "status: #{storage.status.type}"
  ```

  ```rust Rust
  // cargo add anthropic --features admin
  use anthropic::Client;

  #[tokio::main]
  async fn main() -> anthropic::Result<()> {
      let client = Client::from_env()?;

      let external_storage = client.beta().organization().external_storage();
      let storage = external_storage
          .retrieve("estrg_01SDCCSbTxrXDpWc1phhtcfK")
          .await?;

      println!("status: {}", storage.status.kind());
      Ok(())
  }
  ```
</CodeGroup>

To list all your buckets, call `GET /v1/organizations/external_storage`. Results come newest first, 20 per page by default. To get up to 1,000 per page, pass `?limit=`. To get the next page, pass the response’s `next_page` value as `?page=`.
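
The following minimal sketch follows `next_page` until it has listed every bucket, using the same headers as the cURL request. Each page returns its buckets in a `data` array, and `next_page` is `null` on the last page. The helper names `fetch_page` and `list_buckets` are hypothetical.

```python
import json
import os
import urllib.parse
import urllib.request

URL = "https://api.anthropic.com/v1/organizations/external_storage"


def fetch_page(params):
    """Hypothetical helper: request one page and return the parsed JSON."""
    request = urllib.request.Request(
        f"{URL}?{urllib.parse.urlencode(params)}",
        headers={
            "authorization": f"Bearer {os.environ['ANTHROPIC_AUTH_TOKEN']}",
            "anthropic-version": "2026-10-21",
            "anthropic-beta": "efs-2026-10-01",
        },
    )
    with urllib.request.urlopen(request) as response:
        return json.load(response)


def list_buckets(fetch=fetch_page, limit=1000):
    """Hypothetical helper: yield every bucket, one page at a time."""
    params = {"limit": limit}
    while True:
        page = fetch(params)
        # The buckets are in a "data" array.
        yield from page["data"]
        # next_page is null on the last page.
        if not page.get("next_page"):
            return
        params = {"limit": limit, "page": page["next_page"]}
```

For example, `list(list_buckets())` collects all pages into one list.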

`status.type` tells you where your bucket is in its lifecycle. Each value matches a status the Claude Console shows under [Bucket statuses](https://platform.claude.com/docs/en/manage-claude/enterprise-frontier-safeguards/external-storage-manage#bucket-health):

| API status | Console status | Meaning |
| ----- | ----- | ----- |
| `pending_configuration` | Needs setup | Registered, not yet activated. |
| `available` | Ready | Activated, and no workspace uses it. |
| `active` | Active | At least one workspace is set to use it. |
| `draining` | Draining | No workspace uses it now, but at least one did before. Keep your bucket, and Anthropic’s access to it, as [Change or stop using your bucket](https://platform.claude.com/docs/en/manage-claude/enterprise-frontier-safeguards/external-storage-manage#change-or-stop-using-your-bucket) describes. |

For `available`, `active`, and `draining`, `status` has two more fields: `healthy` says whether your bucket passed its latest check, and `last_checked_at` says when that check ran. For `draining`, `status` also has `removal_started`, which is `true` once a delete has begun. The Claude Console then shows **Deleting**. For `available` and `active`, a `healthy` value of `false` shows as **Failed last check** in the Claude Console. See [If your bucket stops working](https://platform.claude.com/docs/en/manage-claude/enterprise-frontier-safeguards/external-storage-manage#if-your-bucket-stops-working).
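
The following minimal sketch combines `type`, `healthy`, and `removal_started` into the label the Claude Console shows. It assumes that you pass `status` as parsed JSON. The function name `console_status` is hypothetical.

```python
def console_status(status):
    """Hypothetical helper: map a parsed `status` object to its Console label."""
    kind = status["type"]
    if kind == "pending_configuration":
        return "Needs setup"
    if kind == "draining":
        # A failed check doesn't change this label, but a started delete does.
        return "Deleting" if status.get("removal_started") else "Draining"
    if kind in ("available", "active"):
        if status.get("healthy") is False:
            return "Failed last check"
        return "Ready" if kind == "available" else "Active"
    raise ValueError(f"unknown status type: {kind}")


print(console_status({"type": "active", "healthy": False}))  # Failed last check
```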

`healthy` and `last_checked_at` are set when your bucket is activated, and when it passes Anthropic’s check before it’s attached as `safeguards_storage`. On Claude Platform, the daily check also sets them when it reaches a result (see [Bucket statuses](https://platform.claude.com/docs/en/manage-claude/enterprise-frontier-safeguards/external-storage-manage#bucket-health)). If a day’s check reaches no result, they stay as they were, so `healthy` can stay `true` even if your bucket stops working. Don’t rely on these fields alone. To notice a failure, watch for new objects under `slab/` or `safeguards-data/slab/` while you send requests.
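
One way to watch for new objects is to compare the newest object’s timestamp with the current time. The following is a minimal sketch, assuming a `boto3` S3 client whose credentials can list your bucket. The helper names and the 30-minute threshold are hypothetical, so pick a threshold that fits your traffic.

```python
from datetime import datetime, timedelta, timezone

PREFIXES = ("slab/", "safeguards-data/slab/")


def newest_object_time(s3, bucket):
    """Hypothetical helper: return the latest LastModified under either prefix, or None."""
    paginator = s3.get_paginator("list_objects_v2")
    newest = None
    for prefix in PREFIXES:
        for page in paginator.paginate(Bucket=bucket, Prefix=prefix):
            # A page with no matching objects has no "Contents" key.
            for obj in page.get("Contents", []):
                if newest is None or obj["LastModified"] > newest:
                    newest = obj["LastModified"]
    return newest


def looks_stalled(s3, bucket, max_age=timedelta(minutes=30)):
    """Hypothetical helper: True if nothing arrived within max_age (an assumed threshold)."""
    newest = newest_object_time(s3, bucket)
    return newest is None or datetime.now(timezone.utc) - newest > max_age
```

Call it as `looks_stalled(boto3.client("s3"), "your-bucket")`, where `your-bucket` is a placeholder. The result is only meaningful while you send requests, and the sketch lists every object under both prefixes, which can be slow for a large bucket.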

</Where>

</Where>

## If your bucket stops working

<Where bucket="s3" label="Amazon S3">

To fix a bucket that stops working, check [your bucket’s status](https://platform.claude.com/docs/en/manage-claude/enterprise-frontier-safeguards/external-storage-manage#bucket-health), then restore your bucket or its IAM roles as this section describes.

If you selected your storage destination for a workspace in the last few hours and nothing has arrived under `slab/` or `safeguards-data/slab/`, [the change might not have taken effect](https://platform.claude.com/docs/en/manage-claude/enterprise-frontier-safeguards/external-storage#how-long-changes-take).

While Anthropic can’t write to a bucket that holds [Sealed Safety Data](https://platform.claude.com/docs/en/manage-claude/enterprise-frontier-safeguards/customer-owned-storage#what-is-stored), the following happens:

* **Requests:** Requests keep working during a grace period of up to 24 hours. After that, Anthropic might refuse requests to the workspace.
* **Your Sealed Safety Data:** Anthropic retries writes for a limited time. It doesn’t send the data to Anthropic-managed storage instead.

To avoid losing data, keep the following in mind:

* To notice a failure, watch for new objects under `slab/` or `safeguards-data/slab/` while you send requests. Don’t wait for an email about a failure, and don’t rely on [your bucket’s status](https://platform.claude.com/docs/en/manage-claude/enterprise-frontier-safeguards/external-storage-manage#bucket-health) alone.
* Restore your bucket as soon as you can. If Anthropic can’t write to your bucket for more than about an hour, tell your Anthropic account team at once, and again when your bucket works. After you restore your bucket, Anthropic has to run a recovery, which isn’t guaranteed to succeed.
* On Claude Platform, about 72 hours after Sealed Safety Data was sent, Anthropic deletes whatever it hasn’t recovered. On Claude Platform on AWS, the time can be shorter, so tell your Anthropic account team as soon as you notice a failure.
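
The time limits in this section can be turned into rough deadlines. The following minimal sketch counts the first two limits from the moment writes began to fail, and the last one from the moment the oldest unwritten data was sent. The function and key names are hypothetical.

```python
from datetime import datetime, timedelta, timezone


def rough_deadlines(writes_failed_at, oldest_data_sent_at):
    """Hypothetical helper: approximate deadlines after writes start to fail."""
    return {
        # About an hour without writes: tell your Anthropic account team.
        "tell_account_team": writes_failed_at + timedelta(hours=1),
        # The grace period lasts up to 24 hours, so it can end earlier than this.
        "grace_period_ends_by": writes_failed_at + timedelta(hours=24),
        # Claude Platform only. Counts from when the oldest unwritten data
        # was sent.
        "unrecovered_data_deleted": oldest_data_sent_at + timedelta(hours=72),
    }


# Hypothetical start time for the failure, and send time of the oldest unwritten data.
failed_at = datetime(2026, 11, 2, 9, 0, tzinfo=timezone.utc)
sent_at = datetime(2026, 11, 2, 8, 55, tzinfo=timezone.utc)
for name, deadline in rough_deadlines(failed_at, sent_at).items():
    print(name, deadline.isoformat())
```

Treat each result as an estimate. On Claude Platform on AWS, the last deadline can come sooner.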

How you restore your bucket depends on what changed:

* **The IAM roles:** If something removed Anthropic’s access to your bucket, restore the roles exactly as they were.

  * **CloudFormation:** Don’t delete or update your stack, and don’t create a second stack for this bucket. Instead, contact your Anthropic account team at once.
  * **Terraform:** Run the apply command from the header of your bucket’s Terraform file again, in the same folder as before, with the same region and values. If you don’t have the folder, contact your Anthropic account team at once.
  * **Your own tooling:** Create the roles again with the same names, and with the trust policies and permissions in the file from the **Connect storage** dialog. If you didn’t keep that file, contact your Anthropic account team.

* **Your bucket’s KMS key, if someone disabled it:** Enable it again.

* **Your bucket’s KMS key, if someone scheduled its deletion:** Cancel the deletion before the chosen waiting period of 7 to 30 days ends. Then, enable the key, because AWS leaves it disabled. After the waiting period, AWS KMS deletes the key, and nobody can read what it encrypted.

* **An AWS organization policy:** If a policy now keeps Anthropic out, [add Anthropic’s AWS account to it](https://platform.claude.com/docs/en/manage-claude/enterprise-frontier-safeguards/external-storage#add-anthropic-to-the-rcp).

* **Your customer-managed key, if the workspace has one:** Follow [If your key stops working](https://platform.claude.com/docs/en/manage-claude/enterprise-frontier-safeguards/customer-managed-keys#if-your-key-stops-working).

If your roles have fixed names, such as `anthropic-efs-ingest`, restore that same setup, as the preceding list describes. Don’t switch to a different setup file. For reference, use the file you deployed.
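
The two KMS key cases can be handled together: cancel a scheduled deletion first, then enable the key. The following is a minimal sketch, assuming a `boto3` KMS client for the key’s region with permission to describe the key, cancel its deletion, and enable it. The function name `restore_key` is hypothetical.

```python
def restore_key(kms, key_id):
    """Hypothetical helper: bring a disabled or pending-deletion key back to Enabled."""
    state = kms.describe_key(KeyId=key_id)["KeyMetadata"]["KeyState"]
    if state == "PendingDeletion":
        kms.cancel_key_deletion(KeyId=key_id)
        # AWS leaves the key disabled after the deletion is canceled.
        state = "Disabled"
    if state == "Disabled":
        kms.enable_key(KeyId=key_id)
    elif state != "Enabled":
        # Other key states need a different fix, so stop here.
        raise RuntimeError(f"unexpected key state: {state}")
```

Call it as `restore_key(boto3.client("kms"), key_id)`, with the key’s ID or ARN rather than an alias. It does nothing to a key that’s already enabled, so it should be safe to run again.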

</Where>

<Where bucket="gcs" label="Google Cloud Storage">

See [If your Cloud Storage bucket stops working](https://platform.claude.com/docs/en/manage-claude/enterprise-frontier-safeguards/external-storage#gcs-if-your-bucket-stops-working).<Where method="api" label="Admin API"> To get your bucket’s status, see [Check your bucket’s status](https://platform.claude.com/docs/en/manage-claude/enterprise-frontier-safeguards/external-storage#gcs-api-check).</Where>

</Where>

## Change or stop using your bucket

<Where bucket="s3" label="Amazon S3">

To move to a new bucket or to stop using your bucket, follow the steps in this section. Either way, keep your old bucket, and Anthropic’s access to it, until everything in your bucket is past [the retention period](https://platform.claude.com/docs/en/manage-claude/enterprise-frontier-safeguards/customer-owned-storage#retention-period) and your bucket is no longer listed under [**Storage destinations**](https://platform.claude.com/docs/en/manage-claude/enterprise-frontier-safeguards/external-storage-manage#bucket-health). [Some objects stay in your bucket](https://platform.claude.com/docs/en/manage-claude/enterprise-frontier-safeguards/external-storage-manage#what-removes-data) after that.

Before you change or remove a workspace’s bucket, [respond to its open Safety Cases](https://platform.claude.com/docs/en/manage-claude/enterprise-frontier-safeguards/flagged-cases#respond-to-a-case) and [wait until they close](https://platform.claude.com/docs/en/manage-claude/enterprise-frontier-safeguards/flagged-cases#after-you-respond). If you change or remove the bucket first, Anthropic might not read your [response file](https://platform.claude.com/docs/en/manage-claude/enterprise-frontier-safeguards/safety-case-files#response-file).

While your bucket shows as **Draining**, keep the bucket, its versioning, its lifecycle rules, its KMS key, and its IAM roles in place. **Draining** doesn’t end by itself. It ends when you [delete the storage destination](https://platform.claude.com/docs/en/manage-claude/enterprise-frontier-safeguards/external-storage-manage#delete-a-storage-destination) or select the bucket for a workspace again. If you can’t delete it, talk to your Anthropic account team before you remove Anthropic’s access. On Claude Platform on AWS, you can’t delete a storage destination once a workspace has used it, so it keeps showing as **Draining**. Plan to keep your bucket and Anthropic’s access to it.

For as long as you keep your bucket, don’t disable its KMS key or schedule the key’s deletion. Either action makes writes to and reads from your bucket start to fail. If that happens, [restore the key](https://platform.claude.com/docs/en/manage-claude/enterprise-frontier-safeguards/external-storage-manage#if-your-bucket-stops-working).
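
To confirm that a **Draining** bucket still has what it needs, you can check each piece from your own AWS account. The following is a minimal sketch, assuming `boto3` clients for S3, KMS, and IAM with read access. The function name `missing_pieces` is hypothetical, and you supply the bucket name, key ID, and role names from your own setup.

```python
def missing_pieces(s3, kms, iam, bucket, key_id, role_names):
    """Hypothetical helper: list what is no longer in place for a bucket."""
    problems = []

    if s3.get_bucket_versioning(Bucket=bucket).get("Status") != "Enabled":
        problems.append("versioning is not enabled")

    try:
        s3.get_bucket_lifecycle_configuration(Bucket=bucket)
    except s3.exceptions.ClientError as error:
        # S3 returns this error code when a bucket has no lifecycle rules.
        if error.response["Error"]["Code"] != "NoSuchLifecycleConfiguration":
            raise
        problems.append("no lifecycle rules")

    state = kms.describe_key(KeyId=key_id)["KeyMetadata"]["KeyState"]
    if state != "Enabled":
        problems.append(f"KMS key is {state}")

    for name in role_names:
        try:
            iam.get_role(RoleName=name)
        except iam.exceptions.NoSuchEntityException:
            problems.append(f"role {name} is missing")

    return problems
```

An empty list only means that each piece exists. The sketch doesn’t compare lifecycle rules, trust policies, or permissions with the file you deployed.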

If you delete a bucket that a workspace has used, don’t create it again under the same name while its storage destination is listed. [Set up a new bucket](https://platform.claude.com/docs/en/manage-claude/enterprise-frontier-safeguards/external-storage-manage#change-your-bucket) with a new name instead.

### Change your bucket

To move your workspaces to a new bucket, follow these steps. To move to a Google Cloud Storage bucket instead, talk to your Anthropic account team, because [Anthropic limits the number of buckets](https://platform.claude.com/docs/en/manage-claude/enterprise-frontier-safeguards/external-storage#gcs-use-your-bucket-in-a-workspace). On Claude Platform on AWS, ask your Anthropic account team before you change your bucket.

<Warning>
  The move doesn’t take effect right away, as [Confirm that the change took effect](https://platform.claude.com/docs/en/manage-claude/enterprise-frontier-safeguards/external-storage#how-long-changes-take) describes. New Sealed Safety Data can still go to your old bucket for a while, even after objects arrive in your new one. Keep your old bucket, and Anthropic’s access to it, as [Change or stop using your bucket](https://platform.claude.com/docs/en/manage-claude/enterprise-frontier-safeguards/external-storage-manage#change-or-stop-using-your-bucket) describes. If you remove either early, you can lose new data.
</Warning>

1. [Create and connect your new bucket](https://platform.claude.com/docs/en/manage-claude/enterprise-frontier-safeguards/external-storage#create-the-bucket-and-roles). Create it with a stack of its own or, with Terraform, in a folder of its own. Don’t update your existing stack to point at a new bucket, or Anthropic loses access to your old bucket while it still holds your data.
2. In each workspace that uses your old bucket, [select your new bucket](https://platform.claude.com/docs/en/manage-claude/enterprise-frontier-safeguards/setup-console#turn-on-efs-for-a-workspace) under **Sealed Safety Data storage** in the Claude Console. Don’t take your old bucket off the workspace first, or new Sealed Safety Data can go to Anthropic-managed storage. If the workspace also uses your old bucket under **Safety Case and Transcript storage**, select your new bucket under that setting too. Then, save.

<Where method="api" label="Admin API">

At step 1, [register](https://platform.claude.com/docs/en/manage-claude/enterprise-frontier-safeguards/external-storage#api-register) and [activate](https://platform.claude.com/docs/en/manage-claude/enterprise-frontier-safeguards/external-storage#api-activate) your new bucket. At step 2, instead of selecting the bucket in the Claude Console, [send the attach request](https://platform.claude.com/docs/en/manage-claude/enterprise-frontier-safeguards/external-storage#api-attach) with your new bucket’s ID. If `transcripts_storage` names your old bucket, set it to the new bucket’s ID in the same request.

</Where>

<Where method="console" label="Claude Console">

### Stop using your bucket

To stop using your bucket, take it off each workspace first, and remove Anthropic’s access to your bucket last. A workspace that stops sending Sealed Safety Data to your bucket leaves EFS.

<Steps>
  <Step title="Take your bucket off each workspace">
    On the workspace’s [Data retention](https://platform.claude.com/data-controls/retention) page, select a card other than **Enterprise Frontier Safeguards**, and save. By default, the **Anthropic managed** card turns [Anthropic Human Review](https://platform.claude.com/docs/en/manage-claude/enterprise-frontier-safeguards/human-review-and-access-transparency#turn-off-anthropic-human-review) back on. The [Glossary](https://platform.claude.com/docs/en/manage-claude/enterprise-frontier-safeguards/faq#glossary) describes each card.

    To stop only Transcripts and Safety Cases, select **Not copied to your storage** under **Safety Case and Transcript storage** instead. If the bucket still receives Sealed Safety Data, don’t follow the rest of these steps.
  </Step>

  <Step title="Keep your bucket while it drains">
    Once you’ve taken it off every workspace, your bucket shows as **Draining** in **Storage destinations**. Keep your bucket, and Anthropic’s access to it, while the status is **Draining**. To end **Draining**, [delete the storage destination](https://platform.claude.com/docs/en/manage-claude/enterprise-frontier-safeguards/external-storage-manage#delete-a-storage-destination). On Claude Platform on AWS, your bucket stays **Draining**, so plan to keep it and Anthropic’s access to it. Don’t do the next step until the delete finishes or your Anthropic account team tells you to. Transcripts and Safety Cases already in your bucket stay there until your bucket’s lifecycle rules expire them. See [What’s in the bucket](https://platform.claude.com/docs/en/manage-claude/enterprise-frontier-safeguards/safety-case-files#whats-in-the-bucket).
  </Step>

  <Step title="Remove Anthropic’s access">
    To remove Anthropic’s access, remove your bucket’s IAM roles with the tool you used to create them. After you remove Anthropic’s access, Sealed Safety Data stays in your bucket until you delete it.

    <Tabs>
      <Tab title="CloudFormation">
        Delete your bucket’s stack. The stack’s name is in your deploy command: `anthropic-storage-<RoleDigest>`, or `anthropic-storage-<organization ID>` for a setup with fixed role names. Deleting the stack keeps your bucket and its key.
      </Tab>

      <Tab title="Terraform">
        Remove only your bucket’s roles and their policies, so that you keep your data. In the folder that holds your bucket’s Terraform file, run the removal command from the Terraform file’s header with the region and the values you used at setup.

        Expect warnings about `-target`. Check that every resource in the plan is an `aws_iam_role` or an `aws_iam_role_policy`, then type `yes`. A later apply creates the roles again.
      </Tab>

      <Tab title="Your own tooling">
        Delete that bucket’s IAM roles.
      </Tab>
    </Tabs>

    <Warning>
      Once the roles are gone, don’t select your bucket for a workspace again until they’re back. On Claude Platform on AWS, or if your roles have fixed names, Anthropic doesn’t check a **Draining** bucket before the save, so the save can succeed even though Anthropic can’t write to your bucket. If you used CloudFormation, deploying the template again doesn’t restore Anthropic’s access, so contact your Anthropic account team before you select your bucket.
    </Warning>
  </Step>
</Steps>
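
If you use Terraform, you can also check the removal plan with a script. The following is a minimal sketch, assuming that you first save the plan with `terraform plan -destroy -out=remove.tfplan` and the same targets and values as the removal command, then export it with `terraform show -json remove.tfplan > plan.json`. The file names and helper names are hypothetical.

```python
import json

# The only resource types that the removal should touch.
ALLOWED_TYPES = {"aws_iam_role", "aws_iam_role_policy"}


def unexpected_changes(plan):
    """Hypothetical helper: list addresses of changed resources outside ALLOWED_TYPES."""
    return [
        change["address"]
        for change in plan.get("resource_changes", [])
        # Skip resources that the plan leaves alone or only reads.
        if change["change"]["actions"] not in (["no-op"], ["read"])
        and change["type"] not in ALLOWED_TYPES
    ]


def check_plan_file(path):
    """Hypothetical helper: load an exported plan and return unexpected changes."""
    with open(path) as file:
        return unexpected_changes(json.load(file))
```

If `check_plan_file("plan.json")` returns anything, such as your bucket or its KMS key, don’t run the removal.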

</Where>

<Where method="api" label="Admin API">

### Stop using your bucket

These Admin API requests use the credentials described in [Authenticate your requests](https://platform.claude.com/docs/en/manage-claude/enterprise-frontier-safeguards/external-storage#api-authenticate), on the Set up customer-owned storage page.

To stop using your bucket, follow these steps in order:

1. Detach your bucket from each workspace.
2. Keep your bucket while it drains.
3. Delete its External Storage.
4. [Remove Anthropic’s access](https://platform.claude.com/docs/en/manage-claude/enterprise-frontier-safeguards/external-storage-manage#api-remove-access).

To detach your bucket from a workspace, set each storage field that names your bucket to type `internal`. The fields are `inference_data_privacy.safeguards_storage` and `inference_data_privacy.transcripts_storage`, and you can set both in the same request. If you set `safeguards_storage` to type `internal`, the workspace leaves EFS. Once the change takes effect, its new Sealed Safety Data goes to Anthropic-managed storage, unless the workspace returns to Legacy Zero Data Retention (ZDR).

Anthropic might refuse a detach that leaves [Anthropic Human Review](https://platform.claude.com/docs/en/manage-claude/enterprise-frontier-safeguards/human-review-and-access-transparency#turn-off-anthropic-human-review) off. For that reason, the following request also sets `inference_data_privacy.human_review` to type `enabled`, which turns Anthropic Human Review back on:

<CodeGroup>
  ```bash cURL
  curl https://api.anthropic.com/v1/organizations/workspaces/wrkspc_01JwQvzr7rXLA5AGx3HKfFUJ \
    -H "authorization: Bearer $ANTHROPIC_AUTH_TOKEN" \
    -H "anthropic-version: 2026-10-21" \
    -H "anthropic-beta: efs-2026-10-01" \
    -H "content-type: application/json" \
    -d '{
      "inference_data_privacy": {
        "safeguards_storage": {
          "type": "internal"
        },
        "human_review": {
          "type": "enabled"
        }
      }
    }'
  ```

  ```bash CLI
  ant beta:organization:workspaces update \
    --workspace-id wrkspc_01JwQvzr7rXLA5AGx3HKfFUJ \
    --beta efs-2026-10-01 <<YAML
  inference_data_privacy:
    safeguards_storage:
      type: internal
    human_review:
      type: enabled
  YAML
  ```

  ```python Python
  import anthropic

  client = anthropic.Anthropic()

  workspace = client.beta.organization.workspaces.update(
      "wrkspc_01JwQvzr7rXLA5AGx3HKfFUJ",
      inference_data_privacy={
          "safeguards_storage": {"type": "internal"},
          "human_review": {"type": "enabled"},
      },
      betas=["efs-2026-10-01"],
  )

  privacy = workspace.inference_data_privacy
  if privacy and privacy.safeguards_storage:
      print(f"safeguards_storage: {privacy.safeguards_storage.type}")
  ```

  ```typescript TypeScript
  import Anthropic from "@anthropic-ai/sdk";

  const client = new Anthropic();

  const workspace = await client.beta.organization.workspaces.update(
    "wrkspc_01JwQvzr7rXLA5AGx3HKfFUJ",
    {
      inference_data_privacy: {
        safeguards_storage: { type: "internal" },
        human_review: { type: "enabled" }
      },
      betas: ["efs-2026-10-01"]
    }
  );

  const type = workspace.inference_data_privacy?.safeguards_storage?.type;
  console.log(`safeguards_storage: ${type}`);
  ```

  ```csharp C#
  using Anthropic;
  using Anthropic.Models.Beta.Organization.Workspaces;

  AnthropicClient client = new();

  var workspace = await client.Beta.Organization.Workspaces.Update(
      "wrkspc_01JwQvzr7rXLA5AGx3HKfFUJ",
      new()
      {
          InferenceDataPrivacy = new()
          {
              SafeguardsStorage = new BetaInternalStorageParam(),
              HumanReview = new() { Type = BetaAnthropicHumanReviewParamType.Enabled },
          },
          Betas = ["efs-2026-10-01"],
      }
  );

  var type = workspace.InferenceDataPrivacy?.SafeguardsStorage?.Type.Raw();
  Console.WriteLine($"safeguards_storage: {type}");
  ```

  ```go Go
  package main

  import (
  	"context"
  	"fmt"
  	"log"

  	"github.com/anthropics/anthropic-sdk-go/v2"
  )

  func main() {
  	client := anthropic.NewClient()

  	internal := anthropic.NewBetaInternalStorageParam()
  	workspace, err := client.Beta.Organization.Workspaces.Update(
  		context.Background(),
  		"wrkspc_01JwQvzr7rXLA5AGx3HKfFUJ",
  		anthropic.BetaOrganizationWorkspaceUpdateParams{
  			InferenceDataPrivacy: anthropic.BetaInferenceDataPrivacyUpdateParam{
  				SafeguardsStorage: anthropic.BetaStorageMemberParamUnion{OfInternal: &internal},
  				HumanReview: anthropic.BetaAnthropicHumanReviewParam{
  					Type: anthropic.BetaAnthropicHumanReviewParamTypeEnabled,
  				},
  			},
  			Betas: []anthropic.AnthropicBeta{"efs-2026-10-01"},
  		},
  	)
  	if err != nil {
  		log.Fatal(err)
  	}

  	fmt.Printf("safeguards_storage: %s\n", workspace.InferenceDataPrivacy.SafeguardsStorage.Type)
  }
  ```

  ```java Java
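  import com.anthropic.client.AnthropicClient;
  import com.anthropic.client.okhttp.AnthropicOkHttpClient;
  import com.anthropic.models.beta.organization.workspaces.BetaAnthropicHumanReviewParam;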
  import com.anthropic.models.beta.organization.workspaces.BetaInferenceDataPrivacyUpdateParam;
  import com.anthropic.models.beta.organization.workspaces.BetaInternalStorageParam;
  import com.anthropic.models.beta.organization.workspaces.WorkspaceUpdateParams;

  void main() {
      AnthropicClient client = AnthropicOkHttpClient.fromEnv();

      var params = WorkspaceUpdateParams.builder()
          .inferenceDataPrivacy(BetaInferenceDataPrivacyUpdateParam.builder()
              .safeguardsStorage(BetaInternalStorageParam.builder().build())
              .humanReview(BetaAnthropicHumanReviewParam.builder()
                  .type(BetaAnthropicHumanReviewParam.Type.ENABLED)
                  .build())
              .build())
          .addBeta("efs-2026-10-01")
          .build();
      var workspace = client.beta().organization().workspaces()
          .update("wrkspc_01JwQvzr7rXLA5AGx3HKfFUJ", params);

      IO.println("safeguards_storage: " + workspace.inferenceDataPrivacy()
          .flatMap(privacy -> privacy.safeguardsStorage())
          .map(storage -> storage.type().asString())
          .orElse(null));
  }
  ```

  ```php PHP
  <?php

  require_once __DIR__ . '/vendor/autoload.php';

  use Anthropic\Client;

  $client = new Client();

  $workspace = $client->beta->organization->workspaces->update(
      workspaceID: 'wrkspc_01JwQvzr7rXLA5AGx3HKfFUJ',
      inferenceDataPrivacy: [
          'safeguardsStorage' => ['type' => 'internal'],
          'humanReview' => ['type' => 'enabled'],
      ],
      betas: ['efs-2026-10-01'],
  );

  echo "safeguards_storage: {$workspace->inferenceDataPrivacy?->safeguardsStorage?->type}\n";
  ```

  ```ruby Ruby
  require "anthropic"

  client = Anthropic::Client.new

  workspace = client.beta.organization.workspaces.update(
    "wrkspc_01JwQvzr7rXLA5AGx3HKfFUJ",
    inference_data_privacy: {
      safeguards_storage: {
        type: :internal
      },
      human_review: {
        type: :enabled
      }
    },
    betas: ["efs-2026-10-01"]
  )

  puts "safeguards_storage: #{workspace.inference_data_privacy&.safeguards_storage&.type}"
  ```

  ```rust Rust
  use anthropic::{
      Client,
      types::beta::{
          AnthropicBeta,
          organization::workspaces::{
              BetaAnthropicHumanReviewParam, BetaAnthropicHumanReviewParamType,
              BetaInferenceDataPrivacyUpdateParam, BetaStorageMemberParam, WorkspaceUpdateParams,
          },
      },
  };

  #[tokio::main]
  async fn main() -> anthropic::Result<()> {
      let client = Client::from_env()?;

      let storage = BetaStorageMemberParam::internal();
      let review = BetaAnthropicHumanReviewParam::new(BetaAnthropicHumanReviewParamType::Enabled);
      let privacy = BetaInferenceDataPrivacyUpdateParam::new()
          .safeguards_storage(storage)
          .human_review(review);
      let params = WorkspaceUpdateParams::new("wrkspc_01JwQvzr7rXLA5AGx3HKfFUJ")
          .inference_data_privacy(privacy)
          .add_beta(AnthropicBeta::Efs2026_10_01);
      let workspaces = client.beta().organization().workspaces();
      let workspace = workspaces.update(params).await?;

      if let Some(privacy) = workspace.inference_data_privacy
          && let Some(storage) = privacy.safeguards_storage
      {
          println!("safeguards_storage: {}", storage.kind());
      }
      Ok(())
  }
  ```
</CodeGroup>
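
The preceding request detaches only `safeguards_storage`. The following minimal sketch builds the `inference_data_privacy` value for either field or for both. The function and parameter names are hypothetical, and like the preceding request, it also sets `human_review` to type `enabled`.

```python
def detach_fields(safeguards, transcripts):
    """Hypothetical helper: build `inference_data_privacy` for a detach request.

    Pass True for each storage field that names your bucket.
    """
    fields = {}
    if safeguards:
        fields["safeguards_storage"] = {"type": "internal"}
    if transcripts:
        fields["transcripts_storage"] = {"type": "internal"}
    # Anthropic might refuse a detach that leaves Anthropic Human Review off.
    fields["human_review"] = {"type": "enabled"}
    return fields


print(detach_fields(safeguards=True, transcripts=True))
```

Pass the result as `inference_data_privacy` in the workspace update request.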

If [your organization’s policy](https://platform.claude.com/docs/en/manage-claude/enterprise-frontier-safeguards/setup-console#set-organization-defaults) requires customer-owned storage or requires Anthropic Human Review to be off, Anthropic refuses this request with `workspace_policy_violation` for a workspace that keeps Sealed Safety Data. Change the policy first, then send the request.

Like an attach, a detach [doesn’t take effect right away](https://platform.claude.com/docs/en/manage-claude/enterprise-frontier-safeguards/external-storage#how-long-changes-take).

After the last detach, your bucket’s status becomes `draining`. It stays `draining` until you attach the bucket again or delete its External Storage. Keep your bucket and Anthropic’s access to it until the delete finishes. If you can’t delete the External Storage, talk to your Anthropic account team before you remove Anthropic’s access. [Delete a storage destination](https://platform.claude.com/docs/en/manage-claude/enterprise-frontier-safeguards/external-storage-manage#delete-a-storage-destination) says who can delete it and what to do first.

Then, delete your bucket’s External Storage. The External Storage is Anthropic’s record of your bucket, not your bucket itself. What happens depends on your bucket’s status:

* `pending_configuration` or `available`: Anthropic deletes the External Storage at once.
* `active`: Anthropic refuses the delete.
* `draining`: The first delete request returns a 400 error with `external_storage_in_use`. [Get the External Storage](https://platform.claude.com/docs/en/manage-claude/enterprise-frontier-safeguards/external-storage-manage#api-check) and check `status.removal_started`. If it’s `false`, the error’s message says what to do. If it’s `true`, the removal has begun and you can’t undo it. Send the delete again every few minutes until it succeeds, which can take about 30 minutes. If it’s still refused after an hour, contact your Anthropic account team. A 503 error means that nothing changed, so try again later.
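
The retry rules for a `draining` bucket can be sketched as a loop. This minimal sketch assumes two callables that you write: `delete` sends the delete request and returns the HTTP status code and the raw response text, and `retrieve` returns the External Storage as parsed JSON. All names and the 3-minute interval are hypothetical, and the sketch looks for `external_storage_in_use` in `error.details.error_code`.

```python
import json
import time


def delete_external_storage(delete, retrieve, interval=180, timeout=3600, sleep=time.sleep):
    """Hypothetical helper: retry the delete until it succeeds or timeout seconds of waiting pass."""
    waited = 0
    while True:
        code, text = delete()
        if 200 <= code < 300:
            return
        # The error code is in error.details.error_code.
        details = (json.loads(text)["error"].get("details") or {}) if code == 400 else {}
        if details.get("error_code") == "external_storage_in_use":
            if not retrieve()["status"].get("removal_started"):
                # The removal hasn't begun, so surface the error's message.
                raise RuntimeError(text)
        elif code != 503:
            # Only a started removal and a 503 error are retried.
            raise RuntimeError(f"delete failed with {code}: {text}")
        if waited >= timeout:
            raise TimeoutError("still refused, contact your Anthropic account team")
        sleep(interval)
        waited += interval
```

The loop stops at once when `removal_started` isn’t `true`, because in that case the error’s message says what to do.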

If [your organization’s policy](https://platform.claude.com/docs/en/manage-claude/enterprise-frontier-safeguards/setup-console#set-organization-defaults) lists this bucket, Anthropic refuses the delete until you remove the bucket from the policy. Once a workspace has used your bucket, treat your bucket name, KMS key, and IAM roles as [tied to your organization](https://platform.claude.com/docs/en/manage-claude/enterprise-frontier-safeguards/external-storage#before-you-begin).

<CodeGroup>
  ```bash cURL
  curl -X DELETE https://api.anthropic.com/v1/organizations/external_storage/estrg_01SDCCSbTxrXDpWc1phhtcfK \
    -H "authorization: Bearer $ANTHROPIC_AUTH_TOKEN" \
    -H "anthropic-version: 2026-10-21" \
    -H "anthropic-beta: efs-2026-10-01"
  ```

  ```bash CLI
  ant beta:organization:external-storage delete \
    --external-storage-id estrg_01SDCCSbTxrXDpWc1phhtcfK
  ```

  ```python Python
  import anthropic

  client = anthropic.Anthropic()

  deleted = client.beta.organization.external_storage.delete(
      "estrg_01SDCCSbTxrXDpWc1phhtcfK"
  )

  print(f"id: {deleted.id}")
  ```

  ```typescript TypeScript
  import Anthropic from "@anthropic-ai/sdk";

  const client = new Anthropic();

  const deleted = await client.beta.organization.externalStorage.delete(
    "estrg_01SDCCSbTxrXDpWc1phhtcfK"
  );

  console.log(`id: ${deleted.id}`);
  ```

  ```csharp C#
  using System;
  using Anthropic;

  AnthropicClient client = new();

  var deleted = await client.Beta.Organization.ExternalStorage.Delete(
      "estrg_01SDCCSbTxrXDpWc1phhtcfK"
  );

  Console.WriteLine($"id: {deleted.ID}");
  ```

  ```go Go
  package main

  import (
  	"context"
  	"fmt"
  	"log"

  	"github.com/anthropics/anthropic-sdk-go/v2"
  )

  func main() {
  	client := anthropic.NewClient()

  	deleted, err := client.Beta.Organization.ExternalStorage.Delete(
  		context.Background(),
  		"estrg_01SDCCSbTxrXDpWc1phhtcfK",
  		anthropic.BetaOrganizationExternalStorageDeleteParams{},
  	)
  	if err != nil {
  		log.Fatal(err)
  	}

  	fmt.Printf("id: %s\n", deleted.ID)
  }
  ```

  ```java Java
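  import com.anthropic.client.AnthropicClient;
  import com.anthropic.client.okhttp.AnthropicOkHttpClient;

  void main() {
      AnthropicClient client = AnthropicOkHttpClient.fromEnv();

      var deleted = client.beta().organization().externalStorage()
          .delete("estrg_01SDCCSbTxrXDpWc1phhtcfK");

      IO.println("id: " + deleted.id());
  }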
  ```

  ```php PHP
  <?php

  use Anthropic\Client;

  $client = new Client();

  $deleted = $client->beta->organization->externalStorage->delete(
      externalStorageID: 'estrg_01SDCCSbTxrXDpWc1phhtcfK',
  );

  echo "id: {$deleted->id}\n";
  ```

  ```ruby Ruby
  require "anthropic"

  client = Anthropic::Client.new

  deleted = client.beta.organization.external_storage.delete("estrg_01SDCCSbTxrXDpWc1phhtcfK")

  puts "id: #{deleted.id}"
  ```

  ```rust Rust
  let client = Client::from_env()?;

  let external_storage = client.beta().organization().external_storage();
  let deleted = external_storage
      .delete("estrg_01SDCCSbTxrXDpWc1phhtcfK")
      .await?;

  println!("id: {}", deleted.external_storage_id);
  ```
</CodeGroup>
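
The repeated delete for a `draining` bucket can be sketched as a loop. This is a minimal sketch, assuming two hypothetical wrappers of your own: `send_delete` returns the HTTP status and JSON body of the delete request, and `get_storage` returns the External Storage as JSON. It also assumes that `external_storage_in_use` arrives in `error.details.error_code` and the message in `error.message`. The 3-minute interval is an illustrative choice.

```python
import time


def delete_draining_storage(send_delete, get_storage, interval=180, limit=3600,
                            sleep=time.sleep, clock=time.monotonic):
    """Repeat the delete until it succeeds, is refused, or `limit` seconds pass.

    send_delete and get_storage are hypothetical wrappers around the API calls.
    """
    deadline = clock() + limit
    while True:
        status, body = send_delete()
        if 200 <= status < 300:
            return body

        error = body.get("error", {})
        # Assumption: the code is in error.details.error_code.
        code = (error.get("details") or {}).get("error_code")
        if status == 400 and code == "external_storage_in_use":
            if not get_storage()["status"]["removal_started"]:
                # The removal hasn't started, so follow the message instead of retrying.
                raise RuntimeError(error.get("message"))
        elif status != 503:
            # Any other refusal needs a fix, not a retry. A 503 changed nothing.
            raise RuntimeError(f"{status}: {error.get('message')}")

        if clock() >= deadline:
            raise TimeoutError("Still refused. Contact your Anthropic account team.")
        sleep(interval)
```

Because you can’t undo the removal once it starts, run a loop like this only after you’ve done the steps that come before a delete.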

#### Remove Anthropic’s access

To remove Anthropic’s access, remove your bucket’s IAM roles with the tool you used to create them. After you remove Anthropic’s access, Sealed Safety Data stays in your bucket until you delete it. In a bucket that holds Transcripts and Safety Cases, the lifecycle rules keep expiring those files until you change the rules.

<Tabs>
  <Tab title="CloudFormation">
    Delete your bucket’s stack. The stack’s name is in your deploy command: `anthropic-storage-<RoleDigest>`, or `anthropic-storage-<organization ID>` for a setup with fixed role names. Deleting the stack keeps your bucket and its key.
  </Tab>

  <Tab title="Terraform">
    Remove only your bucket’s roles and their policies, so that you keep your data. In the folder that holds your bucket’s Terraform file, run the removal command from the Terraform file’s header with the region and the values you used at setup.

    Expect warnings about `-target`. Check that every resource that the plan lists is an `aws_iam_role` or an `aws_iam_role_policy`, then type `yes`. A later apply creates the roles again.

    `terraform destroy` without `-target` fails and destroys nothing, because the key, the bucket, its settings, and its bucket policy carry `prevent_destroy`.
  </Tab>

  <Tab title="Your own tooling">
    Delete that bucket’s IAM roles.
  </Tab>
</Tabs>
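
If you use Terraform, you can also check the removal plan with a script. This sketch assumes that you first save the removal as a plan file, using `terraform plan -destroy -out=<file>` with the same `-target` options and values as the removal command, and then convert it with `terraform show -json <file>`. The function name is hypothetical.

```python
import json

ALLOWED_TYPES = {"aws_iam_role", "aws_iam_role_policy"}


def unexpected_changes(plan_json):
    """Hypothetical helper: list changes other than deleting roles or role policies."""
    plan = json.loads(plan_json)
    problems = []
    for resource in plan.get("resource_changes", []):
        actions = resource["change"]["actions"]
        # Skip data sources and resources that the plan leaves alone.
        if resource.get("mode") != "managed" or actions == ["no-op"]:
            continue
        if resource["type"] not in ALLOWED_TYPES or actions != ["delete"]:
            problems.append(resource["address"])
    return problems
```

An empty list suggests that the plan deletes only roles and their policies. Read the plan yourself before you approve it.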

<Warning>
  Once the roles are gone, don’t select your bucket for a workspace again until the roles are back. On Claude Platform on AWS, or if your roles have fixed names, Anthropic doesn’t check a **Draining** bucket before it saves your selection, so the save can succeed even though Anthropic can’t write to your bucket. If you used CloudFormation, deploying the template again doesn’t restore Anthropic’s access, so contact your Anthropic account team before you select your bucket.
</Warning>

</Where>

</Where>

<Where bucket="gcs" label="Google Cloud Storage">

Talk to your Anthropic account team before you move to a new bucket, because [Anthropic limits the number of buckets](https://platform.claude.com/docs/en/manage-claude/enterprise-frontier-safeguards/external-storage#gcs-use-your-bucket-in-a-workspace).

See [how to stop using your bucket](https://platform.claude.com/docs/en/manage-claude/enterprise-frontier-safeguards/external-storage#gcs-stop-using-your-bucket).

</Where>

<Where bucket="s3" label="Amazon S3">

## Delete a storage destination

To end Anthropic’s use of a bucket that shows as **Draining**, delete its storage destination. On Claude Platform on AWS, you can’t delete a storage destination once a workspace has used it. On Claude Platform, you can delete one for an Amazon S3 bucket only if Anthropic’s records show that your organization uses Claude for internal tools alone. If you can’t delete it, talk to your Anthropic account team before you remove Anthropic’s access. You can’t undo a delete.

<Where cloud="claude" label="Claude Platform">

Before you delete it, do the following:

* **Wait until `slab/` and `media/` are empty,** both at the top of the bucket and under `safeguards-data/`. Most objects there are removed without any action from you a few days after [the retention period](https://platform.claude.com/docs/en/manage-claude/enterprise-frontier-safeguards/customer-owned-storage#retention-period) ends for the last data sent there. Don’t delete anything before then: you’d lose data, and Anthropic doesn’t warn you. If [objects stay](https://platform.claude.com/docs/en/manage-claude/enterprise-frontier-safeguards/external-storage-manage#what-removes-data) after that, delete them without a version ID. Old versions and delete markers count too, so wait for the lifecycle rules to clear them, at least 3 days after each delete.
* **Keep Anthropic’s access** until the delete finishes, because Anthropic looks in the bucket first.
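
One way to check that those prefixes are empty is to count object versions and delete markers, not only current objects. This read-only sketch assumes a boto3 S3 client with permission to list object versions. The function name is hypothetical.

```python
PREFIXES = ("slab/", "media/", "safeguards-data/slab/", "safeguards-data/media/")


def count_remaining(s3, bucket):
    """Hypothetical helper: count versions and delete markers under each prefix.

    Assumes s3 is a boto3 S3 client.
    """
    paginator = s3.get_paginator("list_object_versions")
    counts = {}
    for prefix in PREFIXES:
        total = 0
        for page in paginator.paginate(Bucket=bucket, Prefix=prefix):
            # Versions holds current and old versions. Delete markers are listed apart.
            total += len(page.get("Versions", []))
            total += len(page.get("DeleteMarkers", []))
        counts[prefix] = total
    return counts
```

Call it as `count_remaining(boto3.client("s3"), bucket_name)`, and wait until every count is 0.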

<Warning>
  Deleting a storage destination removes nothing from your bucket. Transcripts, Safety Cases, and your team’s responses can still be there, and anyone with access to the bucket and its key can read them. Empty the bucket, including earlier file versions, before anyone uses it for customer-owned storage again.
</Warning>

<Where method="console" label="Claude Console">

Under **Storage destinations** on the [Data retention](https://platform.claude.com/data-controls/retention) page, select **Delete** in the row’s menu. If the Claude Console refuses the delete, its message says why. If the row is still listed after a few minutes, select **Finish deleting** in its menu. If it’s still listed after an hour, contact your Anthropic account team.

Once the row is gone, follow the last step of [Stop using your bucket](https://platform.claude.com/docs/en/manage-claude/enterprise-frontier-safeguards/external-storage-manage#stop-using-your-bucket) to remove Anthropic’s access. You can then delete your bucket.

</Where>

<Where method="api" label="Admin API">

Send the delete request, as [Stop using your bucket](https://platform.claude.com/docs/en/manage-claude/enterprise-frontier-safeguards/external-storage-manage#api-stop) describes. It takes more than one call. Once it succeeds, [remove Anthropic’s access](https://platform.claude.com/docs/en/manage-claude/enterprise-frontier-safeguards/external-storage-manage#api-remove-access). You can then delete your bucket.

</Where>

</Where>

</Where>

## What removes data from your bucket

<Where bucket="s3" label="Amazon S3">

<Where cloud="claude" label="Claude Platform">

Anthropic deletes objects under `slab/` and `media/` through the [maintenance role](https://platform.claude.com/docs/en/manage-claude/enterprise-frontier-safeguards/external-storage#create-the-roles). Anthropic deletes an object under `slab/` only after everything in that object is past its retention period.

</Where>

If your bucket uses `safeguards-data/`, this section and [What protects object versions in your bucket](https://platform.claude.com/docs/en/manage-claude/enterprise-frontier-safeguards/external-storage-manage#what-protects-object-versions) apply to the same prefixes under `safeguards-data/`.

Because your bucket keeps versions, a delete by the maintenance role only adds a delete marker, and the old version stays. The lifecycle rules permanently delete each old version at least 3 days later, and then remove the delete marker.

Some objects stay in your bucket, because no lifecycle rule in the setup files deletes them:

* **Under `slab/`:** Anthropic looks through each day’s objects for ones to delete, but only for a limited number of days. An object that it hasn’t deleted by then stays in your bucket.
* **Under `slab-manifest/`:** Anthropic’s software never deletes objects under this prefix, so they build up.
* **Under `media/`:** An interrupted or repeated write can leave objects that Anthropic no longer tracks. They stay encrypted. A monthly cleanup looks for them, but it can leave them in place.

Leave the objects Anthropic writes as they are. While a workspace uses your bucket, that includes these leftover objects. If you can’t keep them, contact your Anthropic account team, unless you’re [deleting the storage destination](https://platform.claude.com/docs/en/manage-claude/enterprise-frontier-safeguards/external-storage-manage#delete-a-storage-destination).

Change your bucket’s lifecycle rules only by setting [`ReviewExpiryDays`](https://platform.claude.com/docs/en/manage-claude/enterprise-frontier-safeguards/external-storage#template-reference). Don’t turn on S3 Object Lock or add a lifecycle rule that expires or archives objects. If you do, your bucket fails [**Test setup**](https://platform.claude.com/docs/en/manage-claude/enterprise-frontier-safeguards/external-storage#test-the-setup) and [Anthropic’s daily check](https://platform.claude.com/docs/en/manage-claude/enterprise-frontier-safeguards/external-storage-manage#bucket-health).
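
To notice a lifecycle change before the daily check does, you could compare the current rules with a copy saved right after setup. This sketch assumes that both copies come from boto3’s `get_bucket_lifecycle_configuration` and that every rule has an `ID`. The function name is hypothetical.

```python
def lifecycle_drift(baseline, current):
    """Hypothetical helper: compare two lifecycle configurations by rule ID.

    Assumes each rule has an ID.
    """
    before = {rule["ID"]: rule for rule in baseline["Rules"]}
    after = {rule["ID"]: rule for rule in current["Rules"]}
    return {
        "added": sorted(after.keys() - before.keys()),
        "removed": sorted(before.keys() - after.keys()),
        # Rules that exist in both copies but differ in any field.
        "changed": sorted(
            rule_id
            for rule_id in before.keys() & after.keys()
            if before[rule_id] != after[rule_id]
        ),
    }
```

A change to `ReviewExpiryDays` is also likely to show up as a difference, so save a new copy after you set it.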

### What protects object versions in your bucket

Only the lifecycle rules can permanently delete an object version under `slab/`. This holds as long as versioning is on and the bucket policy keeps its `NobodyHardDeletesSlabVersions` statement. The statement denies `s3:DeleteObjectVersion` under `slab/` to every person and role, Anthropic’s included.
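
Both conditions can be checked from your side. This is a minimal sketch, assuming a boto3 S3 client and assuming that `NobodyHardDeletesSlabVersions` is the statement’s `Sid`. The function name is hypothetical.

```python
import json


def slab_versions_protected(s3, bucket):
    """Hypothetical helper: check versioning and the deny statement."""
    if s3.get_bucket_versioning(Bucket=bucket).get("Status") != "Enabled":
        return False

    policy = json.loads(s3.get_bucket_policy(Bucket=bucket)["Policy"])
    statements = policy["Statement"]
    if isinstance(statements, dict):  # A policy can hold a single statement.
        statements = [statements]

    for statement in statements:
        actions = statement.get("Action", [])
        if isinstance(actions, str):  # Action can be a string or a list.
            actions = [actions]
        # Assumption: the statement's name is its Sid.
        if (
            statement.get("Sid") == "NobodyHardDeletesSlabVersions"
            and statement.get("Effect") == "Deny"
            and "s3:DeleteObjectVersion" in actions
        ):
            return True
    return False
```

The sketch doesn’t look at the statement’s `Principal`, `Resource`, or `Condition`, so compare those with your setup file.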

Anthropic’s roles can’t change the bucket policy, versioning, or the lifecycle rules.

The bucket policy has no statement like `NobodyHardDeletesSlabVersions` for other prefixes. The media-erasure role can permanently delete object versions under `media/`. The transcripts and review roles can permanently delete Transcripts, Safety Cases, summaries, and Safety Notices, but not your team’s responses.

</Where>

<Where bucket="gcs" label="Google Cloud Storage">

Your bucket’s own lifecycle rules delete each object of Sealed Safety Data after it’s 28 days old. Don’t change them.

</Where>

<Where bucket="s3" label="Amazon S3">

## Anthropic’s calls in AWS CloudTrail

Each time Anthropic assumes one of your roles, AWS CloudTrail records the call in your account. You can find those records in CloudTrail **Event history**:

* **Where to look:** Look in `us-east-2`. **Event history** shows one AWS region at a time and keeps those records for 90 days with no setup.
* **What a record shows:** Each record carries a source identity that names the kind of work, and every later call in that session carries it too.
* **What Event history leaves out:** **Event history** doesn’t show reads, writes, and deletes of objects, which are Amazon S3 data events. To have CloudTrail record them, turn on data event logging for your bucket. AWS charges for that logging.
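
You can read the same records through the CloudTrail API. This sketch assumes a boto3 CloudTrail client, that the calls appear under the event name `AssumeRole`, and that each record lists the role ARN and source identity in `requestParameters`. The function name is hypothetical.

```python
import json


def assume_role_records(cloudtrail, role_arns):
    """Hypothetical helper: yield (time, role ARN, source identity) for your roles."""
    paginator = cloudtrail.get_paginator("lookup_events")
    pages = paginator.paginate(
        # Assumption: the calls are logged as AssumeRole.
        LookupAttributes=[{"AttributeKey": "EventName", "AttributeValue": "AssumeRole"}]
    )
    for page in pages:
        for event in page["Events"]:
            # CloudTrailEvent is the full record as a JSON string.
            record = json.loads(event["CloudTrailEvent"])
            params = record.get("requestParameters") or {}
            if params.get("roleArn") in role_arns:
                yield record["eventTime"], params["roleArn"], params.get("sourceIdentity")
```

Create the client with `boto3.client("cloudtrail", region_name="us-east-2")`, because a lookup covers one region. Records that don’t include `requestParameters` are skipped.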

### Calls from Test setup and the daily check

**Test setup** and the [daily check](https://platform.claude.com/docs/en/manage-claude/enterprise-frontier-safeguards/external-storage-manage#bucket-health) send requests with a missing or wrong external ID or source identity. Your roles must refuse them, so those refusals are expected. If a role refuses a request that has your external ID and a source identity that the role accepts, that refusal isn’t expected. It might mean that [an AWS organization policy blocks Anthropic](https://platform.claude.com/docs/en/manage-claude/enterprise-frontier-safeguards/external-storage#if-an-aws-organization-policy-blocks-anthropic).
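
That rule can be sketched as a function over one parsed CloudTrail record. It assumes that a refused call has an `errorCode` and that `requestParameters` holds `externalId` and `sourceIdentity` when they were sent. You supply the source identities that the role accepts. The function name and its return labels are hypothetical.

```python
def classify_call(record, external_id, accepted_source_identities):
    """Hypothetical helper: label one role-assumption record."""
    # Assumption: any errorCode means that the role refused the call.
    if "errorCode" not in record:
        return "allowed"

    params = record.get("requestParameters")
    if not params:
        # Without the parameters, the record can't be classified.
        return "unknown"

    has_external_id = params.get("externalId") == external_id
    has_identity = params.get("sourceIdentity") in accepted_source_identities
    if has_external_id and has_identity:
        return "unexpected_refusal"
    return "expected_refusal"
```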

</Where>

<Where method="api" label="Admin API">

## Troubleshooting

<AccordionGroup>
  <Accordion title="Every setup request returns an error or says that inference_data_privacy isn’t a valid field">
    The requests that set up External Storage return an error in any of these cases:

    * Your organization doesn’t have [access to Enterprise Frontier Safeguards](https://platform.claude.com/docs/en/manage-claude/enterprise-frontier-safeguards/setup-console#get-access) yet.
    * The request doesn’t send the beta header.
    * The request uses an access token that lacks the `org:admin` scope.

    Without the header, the attach and detach requests return a different error, saying that `inference_data_privacy` isn’t a valid field. If that happens when your organization has access and the request sends the header, contact your Anthropic account team.
  </Accordion>

  <Accordion title="The activate request returns failed checks">
    <Where bucket="s3" label="Amazon S3">

    If a check fails, the request returns a 400 error with `error.details.error_code` set to `storage_verification_failed`. `error.details.failed_checks` lists each problem as an object with `check`, `role`, and `message`. Fix each problem that `failed_checks` lists and call activate again. The `already_registered` check has its own fix, later in this item.

    If the first `message` starts with “Anthropic could not assume the verify role”, check the following in order:

    1. Look at the names of your IAM roles. A new bucket whose roles have fixed names, such as `anthropic-efs-ingest`, fails this check. For such a bucket, delete this External Storage, [register a new bucket name](https://platform.claude.com/docs/en/manage-claude/enterprise-frontier-safeguards/external-storage#api-register), and use the file from [Get your setup file](https://platform.claude.com/docs/en/manage-claude/enterprise-frontier-safeguards/external-storage?method=api#get-the-setup-file).
    2. Otherwise, check that you created your setup from the file in [Get your setup file](https://platform.claude.com/docs/en/manage-claude/enterprise-frontier-safeguards/external-storage?method=api#get-the-setup-file).
    3. Check whether [an AWS organization policy is blocking Anthropic](https://platform.claude.com/docs/en/manage-claude/enterprise-frontier-safeguards/external-storage#if-an-aws-organization-policy-blocks-anthropic).

    If `failed_checks` holds one object with `check` set to `already_registered`, another Anthropic organization has used part of this setup, or the bucket name is in use in a different AWS account. External Storage of a deleted organization can still count as one of these uses.

    If another organization has used this AWS account, you can keep the account. First, check that you deployed the file from [Get your setup file](https://platform.claude.com/docs/en/manage-claude/enterprise-frontier-safeguards/external-storage?method=api#get-the-setup-file) for this bucket, then call activate again.

    If the check still fails, or no other organization has used this AWS account, use a new bucket name, with a key and roles of its own, and [register the new bucket](https://platform.claude.com/docs/en/manage-claude/enterprise-frontier-safeguards/external-storage#api-register). If the new bucket fails in the same way, tell your Anthropic account team.

    [The attach request](https://platform.claude.com/docs/en/manage-claude/enterprise-frontier-safeguards/external-storage#api-attach) can fail with the `already_registered` check too. If the check fails for `safeguards_storage`, the fix is the same. If the check fails for `transcripts_storage`, contact your Anthropic account team. If your roles have fixed names, an `already_registered` failure at attach can also mean that another organization has used this AWS account.

    If Anthropic refuses your bucket’s AWS account ID, bucket name, or region, the activate request returns a 400 error with no `error.details.error_code`. Its `message` says what to do.

    If the activate request or [the attach request](https://platform.claude.com/docs/en/manage-claude/enterprise-frontier-safeguards/external-storage#api-attach) returns a 503 error with no `error.details.error_code`, Anthropic couldn’t run its check, so try again in a few minutes. If it keeps happening, tell your Anthropic account team.
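
These activate responses can be sorted in code. This is a minimal sketch, assuming that you pass the HTTP status and the parsed JSON body. The function name and its return labels are hypothetical.

```python
VERIFY_ROLE_MESSAGE = "Anthropic could not assume the verify role"


def next_step_after_activate(status, body):
    """Hypothetical helper: map an activate response to a next step."""
    if 200 <= status < 300:
        return "activated"

    details = body.get("error", {}).get("details") or {}
    code = details.get("error_code")

    if status == 400 and code == "storage_verification_failed":
        checks = details.get("failed_checks", [])
        if [item["check"] for item in checks] == ["already_registered"]:
            return "already_registered"
        if checks and checks[0]["message"].startswith(VERIFY_ROLE_MESSAGE):
            return "check_roles_and_org_policy"
        return "fix_checks_and_activate_again"
    if status == 400 and code is None:
        # Anthropic refused the account ID, bucket name, or region.
        return "follow_message"
    if status == 503 and code is None:
        # Anthropic couldn't run its check.
        return "retry_in_a_few_minutes"
    # Other codes, such as the approval codes, aren't covered here.
    return "other"
```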

    </Where>

    <Where bucket="gcs" label="Google Cloud Storage">

    If a check fails, the request returns a 400 error with `error.details.error_code` set to `storage_verification_failed`. Do what each `message` in `error.details.failed_checks` says, then send the request again. If you apply the setup file again, wait 10 minutes before you send the request. If a `message` says to create new External Storage, activate the new one instead. For common failures, see [If an apply or Test setup fails](https://platform.claude.com/docs/en/manage-claude/enterprise-frontier-safeguards/external-storage#if-an-apply-fails) and [Update a bucket from an earlier setup file](https://platform.claude.com/docs/en/manage-claude/enterprise-frontier-safeguards/external-storage#update-a-bucket).

    If Anthropic refuses your bucket’s region, project number, or bucket name, the request returns a 400 error with no `error.details.error_code`. Its `message` says what to do.

    If the request returns a 503 error with no `error.details.error_code`, Anthropic couldn’t run its check, so try again in a few minutes. If it keeps happening, tell your Anthropic account team.

    </Where>
  </Accordion>

  <Accordion title="The attach request returns an error about Anthropic’s approval">
    Anthropic can approve customer-owned storage for your whole organization or for chosen workspaces. The attach request can return two errors about that approval, and in both cases nothing changes. Registering and activating your bucket can return the same two codes. No workspace is involved at those steps, so the message is about your organization’s approval, not a workspace’s.

    | What you get | What it means | What to do |
    | ----- | ----- | ----- |
    | A 400 error with `error.details.error_code` set to `grant_required` | Anthropic’s approval doesn’t cover this workspace. The message says the workspace isn’t approved to use External Storage and to contact your Anthropic account team. | Ask your Anthropic account team to have the workspace approved, then send the request again. |
    | A 503 error with `error.details.error_code` set to `authorization_check_unavailable`, and a `Retry-After` header | Anthropic’s approval couldn’t be checked at that moment. | Wait the number of seconds in the `Retry-After` header, then send the same request again. |
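
The wait for `authorization_check_unavailable` can be automated. This sketch assumes a hypothetical `send` function that sends the same request each time and returns the HTTP status, response headers, and JSON body. The limit of five attempts is an illustrative choice.

```python
import time


def send_with_approval_retry(send, attempts=5, sleep=time.sleep):
    """Resend while the approval check is unavailable. send is hypothetical."""
    for attempt in range(1, attempts + 1):
        status, headers, body = send()
        details = body.get("error", {}).get("details") or {}
        unavailable = (
            status == 503
            and details.get("error_code") == "authorization_check_unavailable"
        )
        # Return any other result, including grant_required, to the caller.
        if not unavailable or attempt == attempts:
            return status, body
        # Retry-After holds a number of seconds.
        sleep(int(headers["Retry-After"]))
```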

    Before you contact your Anthropic account team, check that an Organization Admin has [accepted the EFS and Enterprise Data Controls terms](https://platform.claude.com/docs/en/manage-claude/enterprise-frontier-safeguards/setup-console#get-access). A new approval can take a short while to reach the API, so a request sent right after the approval can still return `grant_required`. Send the request again, and contact your Anthropic account team if it keeps happening.

    The attach request can also return `approval_required`. To get Anthropic’s approval to turn off Anthropic Human Review, see [Set up Enterprise Frontier Safeguards on Claude Platform](https://platform.claude.com/docs/en/manage-claude/enterprise-frontier-safeguards/setup-console#get-access).
  </Accordion>

  <Accordion title="The attach request refuses your bucket in transcripts_storage">
    The request returns a 400 error. A failed check changes nothing, so a `safeguards_storage` in the same request isn’t attached either. What to do depends on the error:

    * If `error.details.error_code` is `storage_verification_failed` and `error.details.failed_checks` holds one object whose `check` is `transcripts_support`, <Where bucket="s3" label="Amazon S3">sending the request again doesn’t help. The object’s `message` says why. [Troubleshooting for customer-owned storage](https://platform.claude.com/docs/en/manage-claude/enterprise-frontier-safeguards/external-storage#troubleshooting) says what to do.</Where> <Where bucket="gcs" label="Google Cloud Storage">do what the object’s `message` says, then send the request again.</Where>
    * If `check` is `already_registered`, or the error says that storage can’t be attached for transcripts yet, contact your Anthropic account team.
    * For any other check, fix what its `message` says and send the request again.

    In each case, you can send the same request without `transcripts_storage`. If Anthropic accepts that request, only `safeguards_storage` is attached. If the request without `transcripts_storage` returns `transcripts_storage_required`, use a bucket that can receive Transcripts and Safety Cases, or contact your Anthropic account team.
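
The fallback without `transcripts_storage` can be sketched as follows. It assumes a hypothetical `send` function that returns the HTTP status and JSON body, that both storage fields sit under `inference_data_privacy` in the request body, and that `transcripts_storage_required` arrives in `error.details.error_code`.

```python
import copy


def attach_without_transcripts(send, request):
    """Hypothetical helper: resend an attach request without transcripts_storage."""
    fallback = copy.deepcopy(request)  # Leave the caller's request unchanged.
    # Assumption: the field sits under inference_data_privacy.
    fallback["inference_data_privacy"].pop("transcripts_storage", None)

    status, body = send(fallback)
    details = body.get("error", {}).get("details") or {}
    # Assumption: this code arrives in error.details.error_code.
    if details.get("error_code") == "transcripts_storage_required":
        raise RuntimeError(
            "Use a bucket that can receive Transcripts and Safety Cases, "
            "or contact your Anthropic account team."
        )
    # On success, only safeguards_storage is attached.
    return status, body
```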
  </Accordion>

  <Accordion title="Your bucket’s default encryption key changed">
    <Where bucket="s3" label="Amazon S3">

    If your bucket’s default encryption key changed after you activated the bucket and no workspace uses the bucket yet, Anthropic refuses the attach, because it checks the bucket again at that point. To use another key with IAM roles you created with your own tooling, follow these steps:

    1. Delete this External Storage.
    2. Let every role except `media-erasure` use the new key, including where the `transcripts` and `review` roles’ write conditions name the key.
    3. In the new key’s policy, let Amazon S3 call `kms:GenerateDataKey`, as the key policy in your setup file does, so that S3 Inventory can deliver its daily reports.
    4. Set your bucket’s default encryption to the new key, named by its key ARN. The key must meet the requirements for the bucket’s key in the **Your own tooling** tab of [Create your bucket and its KMS key](https://platform.claude.com/docs/en/manage-claude/enterprise-frontier-safeguards/external-storage#create-the-bucket).
    5. Register your bucket again and activate it.

    Anthropic’s CloudFormation template and Terraform file set the roles up for one key and have no supported way to use another. For a setup with fixed role names, such as `anthropic-efs-ingest`, don’t register the same bucket again. Create a new bucket with the file from [Get your setup file](https://platform.claude.com/docs/en/manage-claude/enterprise-frontier-safeguards/external-storage?method=api#get-the-setup-file).
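
To see whether the default key changed before you attach, you could compare it with the key ARN you recorded when you activated the bucket. This read-only sketch assumes a boto3 S3 client and that the default encryption names the key by its key ARN. The function name is hypothetical.

```python
def default_key_matches(s3, bucket, expected_key_arn):
    """Hypothetical helper: check the bucket's default KMS key.

    Assumes s3 is a boto3 S3 client and the key is named by its key ARN.
    """
    response = s3.get_bucket_encryption(Bucket=bucket)
    rules = response["ServerSideEncryptionConfiguration"]["Rules"]
    for rule in rules:
        default = rule.get("ApplyServerSideEncryptionByDefault", {})
        if default.get("KMSMasterKeyID") == expected_key_arn:
            return True
    return False
```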

    </Where>

    <Where bucket="gcs" label="Google Cloud Storage">

    The setup file sets your bucket’s default key, so don’t change it. Each time you attach your bucket to a workspace, Anthropic checks that the default key is the one the bucket had when you activated it. If it isn’t, the attach request returns a 400 error with `error.details.error_code` set to `storage_verification_failed` and an `encryption` check in `error.details.failed_checks`.

    To set the key back, apply again from the same folder with the same values. Check that the plan destroys nothing. Then, send the attach request again. Objects written under the other key stay encrypted with it, so keep that key enabled.

    If you can’t set the key back or you want to use another key, contact your Anthropic account team. Do this before you register a new bucket with a new name and apply a new setup file from a new empty folder.

    </Where>
  </Accordion>

  <Accordion title="Only some of a workspace request’s changes were saved">
    If the response says some of the request’s changes might have been saved and others not, read its message. If it says to set `safeguards_storage` (Java, PHP: `safeguardsStorage`; C#, Go: `SafeguardsStorage`) to `none` first, do that. Then, send the same request again. Changes already saved aren’t repeated.

    If a create request returns `workspace_created_incomplete`, don’t send it again. The workspace already exists, and a second create makes a second workspace. Follow the response’s message instead. It usually says to update the workspace that `error.details.workspace_id` names. If your organization has Legacy Zero Data Retention (ZDR) and the message says to update the workspace, archive that workspace and create a new one instead.
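
If your code retries failed requests, it helps to stop on this error so that it doesn’t create a second workspace. This sketch assumes a hypothetical `send_create` function that returns the HTTP status and JSON body, and that the code arrives in `error.details.error_code` and the message in `error.message`. The exception class is hypothetical too.

```python
class WorkspaceCreatedIncomplete(Exception):
    """Hypothetical exception: the workspace exists, so don't create it again."""

    def __init__(self, workspace_id, message):
        super().__init__(message)
        self.workspace_id = workspace_id


def create_workspace_once(send_create):
    """Send one create request. send_create is a hypothetical wrapper."""
    status, body = send_create()
    error = body.get("error", {})
    details = error.get("details") or {}
    # Assumption: the code is in error.details.error_code.
    if details.get("error_code") == "workspace_created_incomplete":
        # Pass on the existing workspace's ID and the message to follow.
        raise WorkspaceCreatedIncomplete(details.get("workspace_id"), error.get("message"))
    return status, body
```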
  </Accordion>
</AccordionGroup>

</Where>