---
title: Set up customer-owned storage
url: https://platform.claude.com/docs/en/manage-claude/enterprise-frontier-safeguards/external-storage
description: Create a bucket in your own cloud account, connect it in the Claude Console, and confirm that your Sealed Safety Data arrives in it.
---

<Warning>
  Enterprise Frontier Safeguards is in beta. It’s available under your agreement with Anthropic, such as the Internal use only terms, the [Commercial Terms of Service](https://www.anthropic.com/legal/commercial-terms), and the [Service Specific Terms](https://www.anthropic.com/legal/service-specific-terms).
</Warning>

With Enterprise Frontier Safeguards (EFS), [customer-owned storage](https://platform.claude.com/docs/en/manage-claude/enterprise-frontier-safeguards/customer-owned-storage) keeps a workspace’s Sealed Safety Data in a bucket in your own cloud account.

<Where cloud="aws" label="Claude Platform on AWS">

Start with [Set up Enterprise Frontier Safeguards on Claude Platform on AWS](https://platform.claude.com/docs/en/manage-claude/enterprise-frontier-safeguards/setup-claude-platform-on-aws), and use this page for the bucket itself.

</Where>

<Where cloud="gcp" label="Claude Models on Google Cloud (Anthropic managed)">

Start with [Set up Enterprise Frontier Safeguards on Claude Models on Google Cloud (Anthropic managed)](https://platform.claude.com/docs/en/manage-claude/enterprise-frontier-safeguards/setup-claude-models-on-google-cloud-anthropic-managed).

</Where>

<Where bucket="s3" label="Amazon S3">

## Set up customer-owned storage on Amazon S3

<Where method="console" label="Claude Console">

To set up your storage in Amazon S3, create the resources in your own cloud account, then connect them in the Claude Console:

1. [Update your cloud organization’s policies](https://platform.claude.com/docs/en/manage-claude/enterprise-frontier-safeguards/external-storage#if-an-aws-organization-policy-blocks-anthropic) if they block access from Anthropic’s AWS account.
2. [Create your bucket and its encryption key](https://platform.claude.com/docs/en/manage-claude/enterprise-frontier-safeguards/external-storage#create-the-bucket).
3. [Create the roles](https://platform.claude.com/docs/en/manage-claude/enterprise-frontier-safeguards/external-storage#create-the-roles) that give Anthropic access to your bucket.
4. [Connect your bucket in the Claude Console](https://platform.claude.com/docs/en/manage-claude/enterprise-frontier-safeguards/external-storage#connect-the-bucket), and test the setup.

Once the test passes, you can [use your bucket in a workspace](https://platform.claude.com/docs/en/manage-claude/enterprise-frontier-safeguards/external-storage#use-your-bucket-in-a-workspace).

The **Connect storage** dialog gives you the setup file and tests your setup.

</Where>

<Where method="api" label="Admin API">

You can use the Admin API to register, check, and attach your Amazon S3 bucket for [customer-owned storage](https://platform.claude.com/docs/en/manage-claude/enterprise-frontier-safeguards/customer-owned-storage), which is useful if you want to script your setup or manage many workspaces. The API handles most steps, but you still need to get a setup file from the Claude Console, as [Get your setup file](https://platform.claude.com/docs/en/manage-claude/enterprise-frontier-safeguards/external-storage#get-the-setup-file) describes.

In the API, an External Storage is Anthropic’s record of your bucket, not the bucket itself.

</Where>

## Before you begin

Make sure that you have the following:

* **An Organization Admin** in the Claude Console, who gets the setup file and connects your bucket.
* **[Access to Enterprise Frontier Safeguards](https://platform.claude.com/docs/en/manage-claude/enterprise-frontier-safeguards/setup-console).** If your organization has it, the [Programs](https://platform.claude.com/settings/programs) page in the Claude Console shows it with a **Configure** button.
* **A cloud account for your bucket.** Anthropic recommends a dedicated account that holds only this bucket and that no other Anthropic organization has used for customer-owned storage. You can also [use an account that holds other buckets](https://platform.claude.com/docs/en/manage-claude/enterprise-frontier-safeguards/external-storage#create-the-bucket-and-roles).
* **No automation that deletes your bucket, its key, or the roles.** Check with the team that manages the cloud account, because some test accounts have a cleanup job. If something deletes one of them, [your bucket stops working](https://platform.claude.com/docs/en/manage-claude/enterprise-frontier-safeguards/external-storage-manage#if-your-bucket-stops-working).

<Warning title="Using a bucket ties it to one Anthropic organization">
  The first time you use a bucket, you tie the bucket, its name, its key, and its roles to this organization. The first use happens when you select the bucket for a workspace and save, or when you create a workspace with it. In the API, it’s the first attach request that succeeds. Treat the tie as permanent: don’t plan on another Anthropic organization using the bucket, its name, its key, or its roles for customer-owned storage.
</Warning>

<Where method="api" label="Admin API">

### Authenticate your requests

<Tabs>
  <Tab title="cURL">
    Every request on this page sends `anthropic-version: 2026-10-21` and `anthropic-beta: efs-2026-10-01`.

    Use an [access token with the `org:admin` scope](https://platform.claude.com/docs/en/manage-claude/admin-api-keys#get-a-token-with-the-org-admin-scope) for every request on this page. The account that it belongs to must have the admin role.

    The examples read an access token from `$ANTHROPIC_AUTH_TOKEN` and send it in the `authorization: Bearer` header. The token is short-lived: if a request returns a 401 error, get a new one.
  </Tab>

  <Tab title="CLI">
    Use an [access token with the `org:admin` scope](https://platform.claude.com/docs/en/manage-claude/admin-api-keys#get-a-token-with-the-org-admin-scope) for every request on this page. The account that it belongs to must have the admin role.

    Set `ANTHROPIC_AUTH_TOKEN` to the token, and unset `ANTHROPIC_API_KEY`. When both are set, the `ant` CLI sends the API key. The token is short-lived: if a request returns a 401 error, get a new one.

    The CLI sends your credential and the `anthropic-version` header for you. On the External Storage requests, it also sends `anthropic-beta: efs-2026-10-01`. On workspace requests that set `inference_data_privacy`, it doesn’t, so pass `efs-2026-10-01` with `--beta` yourself, as the attach and detach examples show.

    When the API refuses a request, the CLI prints the whole response body. Look there for `error.details.error_code`.
  </Tab>

  <Tab title="Python">
    Use an [access token with the `org:admin` scope](https://platform.claude.com/docs/en/manage-claude/admin-api-keys#get-a-token-with-the-org-admin-scope) for every request on this page. The account that it belongs to must have the admin role.

    Set `ANTHROPIC_AUTH_TOKEN` to the token, and unset `ANTHROPIC_API_KEY`. When both are set, the SDK sends the API key. The token is short-lived: if a request returns a 401 error, get a new one.

    The SDK sends your credential and the `anthropic-version` header for you. On the External Storage requests, it also sends `anthropic-beta: efs-2026-10-01`. On workspace requests that set `inference_data_privacy`, it doesn’t, so pass `efs-2026-10-01` to the SDK yourself, as the attach and detach examples show.

    When the API refuses a request, the SDK call fails with an error whose text holds the whole response body. Look there for `error.details.error_code`.
  </Tab>

  <Tab title="TypeScript">
    Use an [access token with the `org:admin` scope](https://platform.claude.com/docs/en/manage-claude/admin-api-keys#get-a-token-with-the-org-admin-scope) for every request on this page. The account that it belongs to must have the admin role.

    Set `ANTHROPIC_AUTH_TOKEN` to the token, and unset `ANTHROPIC_API_KEY`. When both are set, the SDK sends the API key. The token is short-lived: if a request returns a 401 error, get a new one.

    The SDK sends your credential and the `anthropic-version` header for you. On the External Storage requests, it also sends `anthropic-beta: efs-2026-10-01`. On workspace requests that set `inference_data_privacy`, it doesn’t, so pass `efs-2026-10-01` to the SDK yourself, as the attach and detach examples show.

    When the API refuses a request, the SDK call fails with an error whose text holds the whole response body. Look there for `error.details.error_code`.
  </Tab>

  <Tab title="C#">
    Use an [access token with the `org:admin` scope](https://platform.claude.com/docs/en/manage-claude/admin-api-keys#get-a-token-with-the-org-admin-scope) for every request on this page. The account that it belongs to must have the admin role.

    Set `ANTHROPIC_AUTH_TOKEN` to the token, and unset `ANTHROPIC_API_KEY`. When both are set, the SDK sends the API key. The token is short-lived: if a request returns a 401 error, get a new one.

    The SDK sends your credential and the `anthropic-version` header for you. On the External Storage requests, it also sends `anthropic-beta: efs-2026-10-01`. On workspace requests that set `inference_data_privacy`, it doesn’t, so pass `efs-2026-10-01` to the SDK yourself, as the attach and detach examples show.

    When the API refuses a request, the SDK call fails with an error whose text holds the whole response body. Look there for `error.details.error_code`.
  </Tab>

  <Tab title="Go">
    Use an [access token with the `org:admin` scope](https://platform.claude.com/docs/en/manage-claude/admin-api-keys#get-a-token-with-the-org-admin-scope) for every request on this page. The account that it belongs to must have the admin role.

    Set `ANTHROPIC_AUTH_TOKEN` to the token, and unset `ANTHROPIC_API_KEY`. When both are set, the SDK sends the API key. The token is short-lived: if a request returns a 401 error, get a new one.

    The SDK sends your credential and the `anthropic-version` header for you. On the External Storage requests, it also sends `anthropic-beta: efs-2026-10-01`. On workspace requests that set `inference_data_privacy`, it doesn’t, so pass `efs-2026-10-01` to the SDK yourself, as the attach and detach examples show.

    When the API refuses a request, the SDK call fails with an error whose text holds the whole response body. Look there for `error.details.error_code`.
  </Tab>

  <Tab title="Java">
    Use an [access token with the `org:admin` scope](https://platform.claude.com/docs/en/manage-claude/admin-api-keys#get-a-token-with-the-org-admin-scope) for every request on this page. The account that it belongs to must have the admin role.

    Set `ANTHROPIC_AUTH_TOKEN` to the token, and unset `ANTHROPIC_API_KEY`. When both are set, the SDK sends the API key. The token is short-lived: if a request returns a 401 error, get a new one.

    The SDK sends your credential and the `anthropic-version` header for you. On the External Storage requests, it also sends `anthropic-beta: efs-2026-10-01`. On workspace requests that set `inference_data_privacy`, it doesn’t, so pass `efs-2026-10-01` to the SDK yourself, as the attach and detach examples show.

    When the API refuses a request, the SDK call fails with an error whose text holds the whole response body. Look there for `error.details.error_code`.
  </Tab>

  <Tab title="PHP">
    Use an [access token with the `org:admin` scope](https://platform.claude.com/docs/en/manage-claude/admin-api-keys#get-a-token-with-the-org-admin-scope) for every request on this page. The account that it belongs to must have the admin role.

    Set `ANTHROPIC_AUTH_TOKEN` to the token, and unset `ANTHROPIC_API_KEY`. When both are set, the SDK sends the API key. The token is short-lived: if a request returns a 401 error, get a new one.

    The SDK sends your credential and the `anthropic-version` header for you. On the External Storage requests, it also sends `anthropic-beta: efs-2026-10-01`. On workspace requests that set `inference_data_privacy`, it doesn’t, so pass `efs-2026-10-01` to the SDK yourself, as the attach and detach examples show.

    When the API refuses a request, the SDK call fails with an error whose text holds the whole response body. Look there for `error.details.error_code`.
  </Tab>

  <Tab title="Ruby">
    Use an [access token with the `org:admin` scope](https://platform.claude.com/docs/en/manage-claude/admin-api-keys#get-a-token-with-the-org-admin-scope) for every request on this page. The account that it belongs to must have the admin role.

    Set `ANTHROPIC_AUTH_TOKEN` to the token, and unset `ANTHROPIC_API_KEY`. When both are set, the SDK sends the API key. The token is short-lived: if a request returns a 401 error, get a new one.

    The SDK sends your credential and the `anthropic-version` header for you. On the External Storage requests, it also sends `anthropic-beta: efs-2026-10-01`. On workspace requests that set `inference_data_privacy`, it doesn’t, so pass `efs-2026-10-01` to the SDK yourself, as the attach and detach examples show.

    When the API refuses a request, the SDK call fails with an error whose text holds the whole response body. Look there for `error.details.error_code`.
  </Tab>

  <Tab title="Rust">
    Turn on the SDK’s Admin API methods with `cargo add anthropic --features admin`.

    Use an [access token with the `org:admin` scope](https://platform.claude.com/docs/en/manage-claude/admin-api-keys#get-a-token-with-the-org-admin-scope) for every request on this page. The account that it belongs to must have the admin role.

    Set `ANTHROPIC_AUTH_TOKEN` to the token, and unset `ANTHROPIC_API_KEY`. When both are set, the SDK sends the API key. The token is short-lived: if a request returns a 401 error, get a new one.

    The SDK sends your credential and the `anthropic-version` header for you. On the External Storage requests, it also sends `anthropic-beta: efs-2026-10-01`. On workspace requests that set `inference_data_privacy`, it doesn’t, so pass `efs-2026-10-01` to the SDK yourself, as the attach and detach examples show.

    When the API refuses a request, the SDK call fails with an API error. In Rust, the error’s text doesn’t hold the response body, so call `error_code()` on the API error to get `error.details.error_code`. [Catch errors by kind](https://platform.claude.com/docs/en/api/handle-errors#catch-errors-by-kind) shows how.
  </Tab>
</Tabs>
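
If you call the API without an SDK, you send these headers and read the error code yourself. The following is a minimal sketch of both. The helper names `efs_headers` and `error_code` are hypothetical, and the sample error body is trimmed to the one field this page names.

```python
import json
import os


def efs_headers(env=os.environ):
    """Hypothetical helper: build the headers that the cURL examples send."""
    token = env.get("ANTHROPIC_AUTH_TOKEN")
    if not token:
        raise RuntimeError("Set ANTHROPIC_AUTH_TOKEN to an org:admin access token")
    return {
        "authorization": f"Bearer {token}",
        "anthropic-version": "2026-10-21",
        "anthropic-beta": "efs-2026-10-01",
        "content-type": "application/json",
    }


def error_code(body):
    """Hypothetical helper: return error.details.error_code, or None if absent."""
    error = json.loads(body).get("error") or {}
    details = error.get("details") or {}
    return details.get("error_code")


# Assumed sample body: a real response holds more fields than this.
sample = '{"error": {"details": {"error_code": "organization_not_eligible"}}}'
print(error_code(sample))  # organization_not_eligible
```

Because `efs_headers` reads the token on each call, a new token takes effect as soon as you update `os.environ` after a 401 error.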

## Register your bucket

You can register your bucket before you create it. The Claude Console uses the details that you register to fill in [your setup file](https://platform.claude.com/docs/en/manage-claude/enterprise-frontier-safeguards/external-storage#get-the-setup-file).

Tell Anthropic which bucket you plan to use:

<CodeGroup>
  ```bash cURL
  curl https://api.anthropic.com/v1/organizations/external_storage \
    -H "authorization: Bearer $ANTHROPIC_AUTH_TOKEN" \
    -H "anthropic-version: 2026-10-21" \
    -H "anthropic-beta: efs-2026-10-01" \
    -H "content-type: application/json" \
    -d '{
      "display_name": "Claude retention",
      "provider_config": {
        "type": "aws",
        "account_id": "111122223333",
        "bucket_name": "acme-claude-retention",
        "region": "us-east-1"
      }
    }'
  ```

  ```bash CLI
  ant beta:organization:external-storage create \
    --display-name "Claude retention" \
    --provider-config '{type: aws, account_id: "111122223333", bucket_name: acme-claude-retention, region: us-east-1}'
  ```

  ```python Python
  import anthropic

  client = anthropic.Anthropic()

  storage = client.beta.organization.external_storage.create(
      display_name="Claude retention",
      provider_config={
          "type": "aws",
          "account_id": "111122223333",
          "bucket_name": "acme-claude-retention",
          "region": "us-east-1",
      },
  )

  print(f"id: {storage.id}")
  print(f"status: {storage.status.type}")
  ```

  ```typescript TypeScript
  import Anthropic from "@anthropic-ai/sdk";

  const client = new Anthropic();

  const storage = await client.beta.organization.externalStorage.create({
    display_name: "Claude retention",
    provider_config: {
      type: "aws",
      account_id: "111122223333",
      bucket_name: "acme-claude-retention",
      region: "us-east-1"
    }
  });

  console.log(`id: ${storage.id}`);
  console.log(`status: ${storage.status.type}`);
  ```

  ```csharp C#
  using System;
  using Anthropic;
  using Anthropic.Models.Beta.Organization.ExternalStorage;

  AnthropicClient client = new();

  var storage = await client.Beta.Organization.ExternalStorage.Create(new()
  {
      DisplayName = "Claude retention",
      ProviderConfig = new BetaAwsExternalStorageConfigParam
      {
          AccountID = "111122223333",
          BucketName = "acme-claude-retention",
          Region = "us-east-1",
      },
  });

  Console.WriteLine($"id: {storage.ID}");
  Console.WriteLine($"status: {storage.Status.Type.Raw()}");
  ```

  ```go Go
  package main

  import (
  	"context"
  	"fmt"
  	"log"

  	"github.com/anthropics/anthropic-sdk-go/v2"
  )

  func main() {
  	client := anthropic.NewClient()

  	storage, err := client.Beta.Organization.ExternalStorage.New(
  		context.Background(),
  		anthropic.BetaOrganizationExternalStorageNewParams{
  			DisplayName: anthropic.String("Claude retention"),
  			ProviderConfig: anthropic.BetaOrganizationExternalStorageNewParamsProviderConfigUnion{
  				OfAWS: &anthropic.BetaAWSExternalStorageConfigParam{
  					AccountID:  "111122223333",
  					BucketName: "acme-claude-retention",
  					Region:     "us-east-1",
  				},
  			},
  		},
  	)
  	if err != nil {
  		log.Fatal(err)
  	}

  	fmt.Printf("id: %s\n", storage.ID)
  	fmt.Printf("status: %s\n", storage.Status.Type)
  }
  ```

  ```java Java
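  import com.anthropic.client.AnthropicClient;
  import com.anthropic.client.okhttp.AnthropicOkHttpClient;
  import com.anthropic.models.beta.organization.externalstorage.BetaAwsExternalStorageConfigParam;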
  import com.anthropic.models.beta.organization.externalstorage.ExternalStorageCreateParams;

  void main() {
      AnthropicClient client = AnthropicOkHttpClient.fromEnv();

      var params = ExternalStorageCreateParams.builder()
          .displayName("Claude retention")
          .providerConfig(BetaAwsExternalStorageConfigParam.builder()
              .accountId("111122223333")
              .bucketName("acme-claude-retention")
              .region("us-east-1")
              .build())
          .build();
      var storage = client.beta().organization().externalStorage().create(params);

      IO.println("id: " + storage.id());
      IO.println("status: " + storage.status().type());
  }
  ```

  ```php PHP
  <?php

  require_once __DIR__ . '/vendor/autoload.php';

  use Anthropic\Client;

  $client = new Client();

  $storage = $client->beta->organization->externalStorage->create(
      displayName: 'Claude retention',
      providerConfig: [
          'type' => 'aws',
          'accountID' => '111122223333',
          'bucketName' => 'acme-claude-retention',
          'region' => 'us-east-1',
      ],
  );

  echo "id: {$storage->id}\n";
  echo "status: {$storage->status->type}\n";
  ```

  ```ruby Ruby
  require "anthropic"

  client = Anthropic::Client.new

  storage = client.beta.organization.external_storage.create(
    display_name: "Claude retention",
    provider_config: {
      type: :aws,
      account_id: "111122223333",
      bucket_name: "acme-claude-retention",
      region: "us-east-1"
    }
  )

  puts "id: #{storage.id}"
  puts "status: #{storage.status.type}"
  ```

  ```rust Rust
  use anthropic::{
      Client,
      types::beta::organization::external_storage::{
          BetaAwsExternalStorageConfigParam, ExternalStorageCreateParams,
      },
  };

  #[tokio::main]
  async fn main() -> anthropic::Result<()> {
      let client = Client::from_env()?;

      let config = BetaAwsExternalStorageConfigParam::builder()
          .account_id("111122223333")
          .bucket_name("acme-claude-retention")
          .region("us-east-1")
          .build();
      let params = ExternalStorageCreateParams::new(config).display_name("Claude retention");
      let external_storage = client.beta().organization().external_storage();
      let storage = external_storage.create(params).await?;

      println!("id: {}", storage.id);
      println!("status: {}", storage.status.kind());
      Ok(())
  }
  ```
</CodeGroup>

`provider_config` identifies your bucket. Before you send the request, check each field against its constraint:

* `type`: `aws`.
* `account_id`: the 12-digit ID of the AWS account that owns your bucket. [Create and connect your bucket](https://platform.claude.com/docs/en/manage-claude/enterprise-frontier-safeguards/external-storage#create-the-bucket-and-roles) explains what to keep in mind when an account holds more than one bucket.
* `bucket_name`: globally unique, 3 to 63 lowercase letters, digits, and hyphens, starting and ending with a letter or digit, with no dots. If the setup file creates your bucket, don’t reuse the name of a bucket that you already own.
* `region`: the AWS region your bucket is in, one of the [regions that Anthropic supports](https://platform.claude.com/docs/en/manage-claude/enterprise-frontier-safeguards/external-storage#create-the-bucket). If your bucket isn’t in the region you give, [activating your bucket](https://platform.claude.com/docs/en/manage-claude/enterprise-frontier-safeguards/external-storage#api-activate) fails.
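
You can check most of these constraints locally before you send the request. This is a minimal sketch: `check_provider_config` is a hypothetical helper, and the region list is copied from this page, so it can go out of date. It can’t tell whether the name is globally unique or whether the bucket is really in that region.

```python
import re

# Assumption: the supported regions are still the ones this page lists.
SUPPORTED_REGIONS = {
    "us-east-1", "us-east-2", "us-west-2", "eu-central-1",
    "eu-west-1", "ap-northeast-1", "ap-southeast-2",
}

# 3 to 63 characters: a letter or digit at each end, hyphens allowed between.
BUCKET_NAME = re.compile(r"[a-z0-9][a-z0-9-]{1,61}[a-z0-9]")


def check_provider_config(config):
    """Hypothetical helper: return the names of the fields that break a constraint."""
    problems = []
    if config.get("type") != "aws":
        problems.append("type")
    if not re.fullmatch(r"[0-9]{12}", config.get("account_id", "")):
        problems.append("account_id")
    if not BUCKET_NAME.fullmatch(config.get("bucket_name", "")):
        problems.append("bucket_name")
    if config.get("region") not in SUPPORTED_REGIONS:
        problems.append("region")
    return problems


config = {
    "type": "aws",
    "account_id": "111122223333",
    "bucket_name": "acme.claude.retention",  # dots aren't allowed
    "region": "us-east-1",
}
print(check_provider_config(config))  # ['bucket_name']
```

Keep `account_id` as a string, as the request examples do, so that an ID with a leading zero keeps all 12 digits.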

The response looks like this:

```json
{
  "type": "external_storage",
  "id": "estrg_01SDCCSbTxrXDpWc1phhtcfK",
  "display_name": "Claude retention",
  "provider_config": {
    "type": "aws",
    "account_id": "111122223333",
    "bucket_name": "acme-claude-retention",
    "region": "us-east-1"
  },
  "status": {
    "type": "pending_configuration"
  },
  "setup_template_version": null,
  "created_at": "2026-10-08T17:00:00Z",
  "updated_at": "2026-10-08T17:00:00Z"
}
```

Keep the External Storage’s `id`, which starts with `estrg_`. You need it in later steps.
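
If you script the setup, you can read the `id` from the response body and check its prefix. This is a small sketch: `read_storage_id` is a hypothetical helper, and the sample body is a trimmed copy of the example response.

```python
import json


def read_storage_id(body):
    """Hypothetical helper: return the External Storage ID from a response body."""
    storage_id = json.loads(body)["id"]
    if not storage_id.startswith("estrg_"):
        raise ValueError(f"not an External Storage ID: {storage_id}")
    return storage_id


# Trimmed copy of the example response.
body = '{"type": "external_storage", "id": "estrg_01SDCCSbTxrXDpWc1phhtcfK"}'
print(read_storage_id(body))  # estrg_01SDCCSbTxrXDpWc1phhtcfK
```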

The request can fail for reasons such as these:

* **Your organization isn’t approved:** If your organization can make these requests but Anthropic hasn’t approved it to use customer-owned storage, the response tells you to contact your Anthropic account team.
* **Your organization isn’t eligible:** If `error.details.error_code` is `organization_not_eligible`, customer-owned storage isn’t available to your organization.
* **The bucket is already registered:** Anthropic refuses a second registration of the same bucket. To find the existing one, list your External Storage with `GET /v1/organizations/external_storage`.
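
One way to recover from the last case is to list your External Storage and match on the bucket’s name. This sketch assumes that the list response holds its records in a `data` array, in the same shape as the registration response, and it reads only the first page. Both helper names are hypothetical.

```python
import json
import urllib.request

LIST_URL = "https://api.anthropic.com/v1/organizations/external_storage"


def list_external_storage(token):
    """Hypothetical helper: send the GET request and return the records."""
    request = urllib.request.Request(
        LIST_URL,
        headers={
            "authorization": f"Bearer {token}",
            "anthropic-version": "2026-10-21",
            "anthropic-beta": "efs-2026-10-01",
        },
    )
    with urllib.request.urlopen(request) as response:
        # Assumption: records are under "data". Pagination isn't handled.
        return json.load(response)["data"]


def find_registration(records, bucket_name):
    """Hypothetical helper: return the ID registered for bucket_name, or None."""
    for record in records:
        if record["provider_config"].get("bucket_name") == bucket_name:
            return record["id"]
    return None
```

With a valid token, `find_registration(list_external_storage(token), "acme-claude-retention")` should return the existing `id`.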

</Where>

## Create and connect your bucket

To set up customer-owned storage, create three things in your AWS account: your bucket, a KMS key, and IAM roles. With CloudFormation or Terraform, one file creates all of them. With your own tooling, you create each one yourself.

You can put more than one bucket in the same AWS account, even if the buckets belong to different Anthropic organizations. If you do, or if other teams work in the account, keep the following in mind:

* **Separate resources:** Each organization needs its own bucket and KMS key. Each bucket needs its own CloudFormation stack or, with Terraform, its own folder.
* **Who else works in the account:** Anyone in the AWS account who can create IAM roles, or who has wide Amazon S3 and AWS KMS permissions, can read your Transcripts and Safety Case files, delete files, and cut off Anthropic’s access.

### 1. Update your AWS organization’s policies

In this step, you add an exception for Anthropic’s AWS account to your AWS organization’s policies, so that Anthropic can reach your bucket. You need this step only if your AWS organization has a resource control policy (RCP) that denies AWS STS actions to principals outside the organization. If it has one and you skip the change, **Test setup** fails at the IAM roles. Another team often has to make the change, so ask for it early.

Anthropic reaches your bucket through IAM roles that you create in a later step. It assumes those roles from its AWS account, `804820989669`, and calls Amazon S3 and AWS KMS as those roles. Under an RCP that denies AWS STS actions to outside principals, AWS refuses Anthropic’s requests to assume the roles, whatever the roles’ trust policies say.

#### Find out whether the step applies

If you created your AWS account with **Sign up for AWS (new)**, the step applies. That account belongs to an AWS organization whose policies AWS manages, and those policies include an RCP of this kind. The policy is `ManagedAccountResourceControlPolicy`, and the statement is `DenyAnyoneOutsideMyOrgAndAWS`. Before you try to change the policy, read [Managed policies for your organization](https://docs.aws.amazon.com/accounts/latest/reference/scps-and-rcps-for-projects.html) in AWS’s documentation.

For any other account, ask the team that manages your AWS organization’s policies whether an RCP denies AWS STS actions to principals outside the organization. If none does, skip this change and go to [step 2](https://platform.claude.com/docs/en/manage-claude/enterprise-frontier-safeguards/external-storage#create-the-bucket).
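
That team can list RCPs with `aws organizations list-policies --filter RESOURCE_CONTROL_POLICY` and read each one’s `Policy.Content` with `aws organizations describe-policy`. The following sketch flags the statements worth a closer look. It matches `Deny` statements that cover any AWS STS action, and it ignores `Condition` blocks, so a match means “review this statement”, not “Anthropic is blocked”. The helper names and the sample policy are hypothetical.

```python
import json


def as_list(value):
    """Policy elements can be a single value or a list, so normalize to a list."""
    return value if isinstance(value, list) else [value]


def sts_deny_statements(policy_content):
    """Hypothetical helper: return the Sids of Deny statements that cover AWS STS actions."""
    found = []
    for statement in as_list(json.loads(policy_content).get("Statement", [])):
        if statement.get("Effect") != "Deny":
            continue
        # Action names are case-insensitive and can hold wildcards such as sts:*.
        patterns = [action.lower() for action in as_list(statement.get("Action", []))]
        if any(pattern == "*" or pattern.startswith("sts:") for pattern in patterns):
            found.append(statement.get("Sid", "(no Sid)"))
    return found


# Hypothetical policy content, trimmed to the elements the helper reads.
policy = json.dumps({
    "Statement": [
        {"Sid": "EnforceOrgIdentities", "Effect": "Deny", "Action": ["sts:*", "s3:*"]},
        {"Sid": "RequireTLS", "Effect": "Deny", "Action": "s3:*"},
    ]
})
print(sts_deny_statements(policy))  # ['EnforceOrgIdentities']
```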

#### Add Anthropic’s AWS account to the policy

Ask the team that manages your AWS organization’s policies to add Anthropic’s AWS account to the statement that denies outside principals. In this example, the added line is `aws:PrincipalAccount`, beside the organization ID:

```json
{
  "Sid": "EnforceOrgIdentities",
  "Effect": "Deny",
  "Principal": "*",
  "Action": ["sts:*", "s3:*", "kms:*"],
  "Resource": "*",
  "Condition": {
    "StringNotEqualsIfExists": {
      "aws:PrincipalOrgID": "o-exampleorgid",
      "aws:PrincipalAccount": "804820989669"
    },
    "BoolIfExists": { "aws:PrincipalIsAWSService": "false" }
  }
}
```

If your own statement already lists accounts under `aws:PrincipalAccount`, add `804820989669` to that list instead of adding a second line.

If a workspace on Claude Platform also uses a [customer-managed encryption key](https://platform.claude.com/docs/en/manage-claude/enterprise-frontier-safeguards/customer-managed-keys) in AWS KMS, Anthropic calls that key from account `915198916910`. If your statement denies AWS KMS actions, add that account too.
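
If the team keeps its policies as JSON, the change can be scripted. This is a minimal sketch, assuming that your statement uses `StringNotEqualsIfExists` as the example does. The helper `exempt_accounts` and the existing account `444455556666` are hypothetical.

```python
import copy

STORAGE_ACCOUNT = "804820989669"  # assumes the roles that reach your bucket
KMS_ACCOUNT = "915198916910"  # calls a customer-managed key in AWS KMS


def exempt_accounts(statement, accounts):
    """Hypothetical helper: return a copy of statement with accounts added once each."""
    updated = copy.deepcopy(statement)
    # Assumption: the exceptions live under StringNotEqualsIfExists.
    condition = updated["Condition"]["StringNotEqualsIfExists"]
    current = condition.get("aws:PrincipalAccount", [])
    if isinstance(current, str):
        current = [current]
    added = [account for account in accounts if account not in current]
    condition["aws:PrincipalAccount"] = current + added
    return updated


# Hypothetical statement, trimmed to its condition, that already exempts one account.
statement = {
    "Condition": {
        "StringNotEqualsIfExists": {
            "aws:PrincipalOrgID": "o-exampleorgid",
            "aws:PrincipalAccount": "444455556666",
        }
    }
}
updated = exempt_accounts(statement, [STORAGE_ACCOUNT, KMS_ACCOUNT])
print(updated["Condition"]["StringNotEqualsIfExists"]["aws:PrincipalAccount"])
# ['444455556666', '804820989669', '915198916910']
```

The accounts go in one list under one key, and running the helper again adds nothing.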

The added line in the example exempts every principal in Anthropic’s AWS account, for every action and every resource that the statement covers. A narrower exception should be enough, but Anthropic has seen **Test setup** pass only with the account-wide exception. For what a narrower exception has to allow, see [Template reference](https://platform.claude.com/docs/en/manage-claude/enterprise-frontier-safeguards/external-storage#template-reference).
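
The exception works because AWS applies a statement only when all of its conditions are true. This simplified model of the example statement’s `Condition` block shows who is still denied. It isn’t AWS’s policy engine, and the helper names and sample accounts other than `804820989669` are hypothetical.

```python
def not_equals_if_exists(context, key, values):
    """Model of StringNotEqualsIfExists: true if the key is absent or matches no value."""
    return key not in context or context[key] not in values


def statement_denies(context):
    """Simplified model: the Deny applies only when all three conditions are true."""
    return (
        not_equals_if_exists(context, "aws:PrincipalOrgID", {"o-exampleorgid"})
        and not_equals_if_exists(context, "aws:PrincipalAccount", {"804820989669"})
        # BoolIfExists "false": true if the key is absent or its value is "false".
        and context.get("aws:PrincipalIsAWSService", "false") == "false"
    )


# Hypothetical request contexts.
member = {"aws:PrincipalOrgID": "o-exampleorgid", "aws:PrincipalAccount": "111122223333"}
anthropic_account = {"aws:PrincipalAccount": "804820989669"}
outsider = {"aws:PrincipalAccount": "999988887777"}

print(statement_denies(member))  # False
print(statement_denies(anthropic_account))  # False
print(statement_denies(outsider))  # True
```

Escaping the Deny grants nothing on its own: the roles’ trust policies still have to allow the request.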

<Where method="console" label="Claude Console">

#### Check that it worked

To check the change, run **Test setup** in step 4. If a policy blocks Anthropic, the test shows [several failed checks](https://platform.claude.com/docs/en/manage-claude/enterprise-frontier-safeguards/external-storage#troubleshooting).

</Where>

### 2. Create your bucket and its KMS key

In this step, you create the bucket that holds your data, along with its KMS key. Don’t use the same bucket for [Enterprise Frontier Safeguards on Amazon Bedrock](https://platform.claude.com/docs/en/manage-claude/enterprise-frontier-safeguards/setup-amazon-bedrock). The KMS key is the bucket’s default encryption key, so it encrypts what Anthropic writes there. This key is separate from the [customer-managed key](https://platform.claude.com/docs/en/manage-claude/enterprise-frontier-safeguards/customer-managed-keys#attach-a-customer-managed-key) you attach to a workspace.

Create your bucket and its KMS key in one of these AWS regions:

* `us-east-1` (recommended)
* `us-east-2`
* `us-west-2`
* `eu-central-1`
* `eu-west-1`
* `ap-northeast-1`
* `ap-southeast-2`

You can’t change a bucket’s region later. Your bucket’s region determines where your cloud provider stores the bucket’s objects. It doesn’t change [where model inference runs](https://platform.claude.com/docs/en/manage-claude/data-residency#inference-geo) or where Anthropic processes your data.

The setup file creates the key and the bucket with these settings:

| Resource | Settings |
| ----- | ----- |
| KMS key | A single-region key in the same AWS account and region as the bucket, with rotation on. Your account administers it. Its policy names neither Anthropic nor the roles. |
| Bucket | Versioning on. Default encryption with the KMS key, named by its key ARN, with S3 Bucket Key on. Public access blocked. ACLs off (`BucketOwnerEnforced`). S3 Object Lock off. |
| Lifecycle rules | The next table lists what they do. |
| S3 Inventory | Daily reports for `slab/` and `media/`. Amazon S3 delivers them under `inventory/` in the same bucket. Two more reports cover the same prefixes under `safeguards-data/` and go under `safeguards-data/inventory/`. |
| Bucket policy | It denies permanent deletes of object versions under `slab/`, refuses requests without TLS, and lets Amazon S3 deliver the inventory reports. It also refuses every IAM role whose name starts with `anthropic-efs-`, except this setup’s. |
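
If you create the bucket with your own tooling, you can compare it with the **Bucket** row. This sketch takes the parsed JSON output of the `aws s3api` commands `get-bucket-versioning`, `get-bucket-encryption`, `get-public-access-block`, and `get-bucket-ownership-controls`. The helper `bucket_mismatches` is hypothetical, it skips S3 Object Lock and the other rows, and it doesn’t replace **Test setup**.

```python
def bucket_mismatches(versioning, encryption, public_access, ownership):
    """Hypothetical helper: return the Bucket row settings that don't match."""
    problems = []
    if versioning.get("Status") != "Enabled":
        problems.append("versioning")

    # Assumption: the bucket has one default encryption rule.
    rule = encryption["ServerSideEncryptionConfiguration"]["Rules"][0]
    default = rule["ApplyServerSideEncryptionByDefault"]
    # The key must be named by its key ARN, not by an alias or a bare key ID.
    key = default.get("KMSMasterKeyID", "")
    is_key_arn = key.startswith("arn:aws:kms:") and ":key/" in key
    if default.get("SSEAlgorithm") != "aws:kms" or not is_key_arn:
        problems.append("default encryption")
    if not rule.get("BucketKeyEnabled"):
        problems.append("S3 Bucket Key")

    # Assumption: "public access blocked" means that all four settings are on.
    block = public_access["PublicAccessBlockConfiguration"]
    flags = ("BlockPublicAcls", "IgnorePublicAcls",
             "BlockPublicPolicy", "RestrictPublicBuckets")
    if not all(block.get(flag) for flag in flags):
        problems.append("public access block")

    rules = ownership["OwnershipControls"]["Rules"]
    if rules[0].get("ObjectOwnership") != "BucketOwnerEnforced":
        problems.append("object ownership")
    return problems
```

An empty list means that these settings match the table.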

Keep `anthropic-efs-` out of the names and paths of your own roles, including the role that deploys the file, because the bucket policy refuses those roles.
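
To look for such roles before you deploy, you can scan the output of `aws iam list-roles`. This is a minimal sketch: `conflicting_roles` and the sample roles are hypothetical. In an account that already has a setup, that setup’s own roles can also appear in the result.

```python
RESERVED = "anthropic-efs-"


def conflicting_roles(list_roles_output):
    """Hypothetical helper: return roles with the reserved text in their name or path."""
    return [
        role["RoleName"]
        for role in list_roles_output["Roles"]
        if RESERVED in role["RoleName"] or RESERVED in role["Path"]
    ]


# Hypothetical output, trimmed to the two fields the helper reads.
output = {
    "Roles": [
        {"RoleName": "deployer", "Path": "/"},
        {"RoleName": "anthropic-efs-deployer", "Path": "/"},
        {"RoleName": "ci", "Path": "/anthropic-efs-tools/"},
    ]
}
print(conflicting_roles(output))  # ['anthropic-efs-deployer', 'ci']
```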

The lifecycle rules do the following:

| What the lifecycle rules act on | What they do |
| ----- | ----- |
| Old versions under `slab/` and `media/` | Delete them after 3 days |
| Incomplete multipart uploads | Stop them after 7 days |
| Inventory reports | Expire them after 14 days |
| Leftover delete markers | Remove them |
| Transcripts and Safety Case summaries | Expire them after 28 days, and delete their earlier versions 3 days later |
| Other Safety Case files, your team’s responses included | Expire them after 2,555 days (about 7 years), and keep each earlier version for the same number of days after it stops being current |
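
As a worked example, this sketch estimates when a Transcript expires and when its data is deleted. Amazon S3 adds a rule’s days to the start time and rounds up to the next midnight UTC. The sketch assumes that the 3-day delay counts from when the version stops being current, and that this happens just after expiry. Amazon S3 acts asynchronously, so the real dates can be later. The helper `lifecycle_date` and the write time are hypothetical.

```python
from datetime import datetime, timedelta, timezone


def lifecycle_date(start, days):
    """Hypothetical helper: add days to a UTC time, then move to the next midnight UTC."""
    due = start + timedelta(days=days)
    midnight = due.replace(hour=0, minute=0, second=0, microsecond=0)
    return midnight + timedelta(days=1)


written = datetime(2026, 10, 8, 17, 0, tzinfo=timezone.utc)  # hypothetical write time

# In a versioned bucket, expiry adds a delete marker and the version stops being current.
expires = lifecycle_date(written, 28)

# Assumption: the version stops being current just after the expiry time.
deleted = lifecycle_date(expires, 3)

print(expires.date())  # 2026-11-06
print(deleted.date())  # 2026-11-10
```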

#### Get your setup file

<Where method="console" label="Claude Console">

Get the setup file and its commands from the **Create in AWS** step of the **Connect storage** dialog. If the dialog isn’t open, open it as [step 4](https://platform.claude.com/docs/en/manage-claude/enterprise-frontier-safeguards/external-storage#connect-the-bucket) describes, enter your bucket’s details, and stop at **Create in AWS**. Save the file and commands, because the Claude Console doesn’t show them after the test passes. If someone else runs the file in AWS, send them the file and commands, and click **Test setup** when they’ve finished.

</Where>

<Where method="api" label="Admin API">

Get the setup file and its commands from the Claude Console, which fills in your values. As an Organization Admin, open the [Data retention](https://platform.claude.com/data-controls/retention) page and select **Organization** at the top. Click **Finish setup** beside the bucket you registered, and stop at **Create in AWS**. Run the file as [Create your bucket and its KMS key](https://platform.claude.com/docs/en/manage-claude/enterprise-frontier-safeguards/external-storage#create-the-bucket) describes. You can also create the same resources another way, as long as they match the file.

</Where>
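
The CloudFormation and Terraform steps both start by checking that your terminal is signed in to the right AWS account. If you script the deployment, you can make that check stop the run. This is a minimal sketch, assuming that the AWS CLI is installed and configured. Both helper names are hypothetical.

```python
import json
import subprocess


def caller_account():
    """Hypothetical helper: return the account ID of the AWS CLI's current credentials."""
    result = subprocess.run(
        ["aws", "sts", "get-caller-identity", "--output", "json"],
        check=True,
        capture_output=True,
        text=True,
    )
    return json.loads(result.stdout)["Account"]


def require_account(actual, expected):
    """Hypothetical helper: raise an error unless the two account IDs match."""
    if actual != expected:
        raise RuntimeError(f"signed in to {actual}, but the bucket belongs in {expected}")
    return actual
```

Call `require_account(caller_account(), "111122223333")` with your bucket’s account ID before you run the dialog’s commands.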

Create everything in the region that you entered in the dialog, even if the file’s header names another region. For a new bucket, run only the file that the dialog gives you, which creates seven roles. If you already ran an earlier file that creates roles with fixed names, see “Test setup says that Anthropic could not assume the verify role” in [Troubleshooting for customer-owned storage](https://platform.claude.com/docs/en/manage-claude/enterprise-frontier-safeguards/external-storage#troubleshooting).

<Warning title="Don’t run a seven-role file over a setup with fixed role names">
  If you have a setup that passed **Test setup** and its roles have fixed names, such as `anthropic-efs-ingest`, leave that setup and its storage destination as they are. In that setup’s Terraform folder, don’t apply a file that creates seven roles, because the apply deletes the fixed-name roles and cuts off Anthropic’s access.
</Warning>
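
One way to catch this before you apply is to scan the plan for deletions. The following is a minimal sketch, assuming you save a plan with `terraform plan -out=tfplan` (using the same options as the dialog’s commands) and load the output of `terraform show -json tfplan`. The `planned_deletes` helper and the resource addresses in the sample are hypothetical.

```python
def planned_deletes(plan: dict) -> list[str]:
    """Hypothetical helper: list every resource that the plan deletes or replaces."""
    # A replacement lists both "delete" and "create", so it's caught here too.
    return [
        resource["address"]
        for resource in plan.get("resource_changes", [])
        if "delete" in resource["change"]["actions"]
    ]


# Hypothetical, trimmed plan. Load yours with json.load() from `terraform show -json`.
sample_plan = {
    "resource_changes": [
        {"address": "aws_iam_role.old_ingest", "change": {"actions": ["delete"]}},
        {"address": "aws_iam_role.new_ingest", "change": {"actions": ["create"]}},
    ]
}

for address in planned_deletes(sample_plan):
    print(f"Stop: the plan deletes {address}")
```

A script like this supplements reading the plan yourself and doesn’t replace it.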

<Tabs>
  <Tab title="CloudFormation">
    #### Deploy the CloudFormation stack

    1. **Check the AWS account.** Save the file in an empty folder. From that folder, run `aws sts get-caller-identity` and check that it shows the AWS account for your bucket.
    2. **Deploy the stack.** In the same terminal, run the dialog’s deploy command exactly as shown. It already has your values filled in. Don’t change the stack’s name, `anthropic-storage-<RoleDigest>`, because the template refuses any other. `RoleDigest` is a 20-character value that’s already in the command.

    **Check that it worked.** The command prints `Successfully created/updated stack` and your stack’s name. If the deploy fails, see [Troubleshooting](https://platform.claude.com/docs/en/manage-claude/enterprise-frontier-safeguards/external-storage#troubleshooting).
  </Tab>

  <Tab title="Terraform">
    #### Apply the Terraform file

    The Terraform file needs Terraform 1.5 or later and version 5 or 6 of the AWS provider.

    1. **Check the AWS account.** Save the file in an empty folder, because Terraform loads every `.tf` file in the folder. Run `aws sts get-caller-identity` and check that it shows the AWS account for your bucket.
    2. **Apply the file.** From that folder, run the dialog’s commands, which have your values filled in. Don’t edit the file. Read the plan before you type `yes`, on this apply and every later one, and stop if the first plan shows anything to destroy.

    **Check that it worked.** The apply ends with `Apply complete!` and lists its outputs, including the bucket’s name, its region, and the key’s ARN. If the apply fails, see [Troubleshooting](https://platform.claude.com/docs/en/manage-claude/enterprise-frontier-safeguards/external-storage#troubleshooting).

    Keep the whole folder, including `terraform.tfstate`, `.terraform/`, and `.terraform.lock.hcl`. The file has no backend block, so Terraform keeps its state in this folder. If you lose that state, the next apply fails at the bucket until you restore the state or run `terraform import` for the resources.
  </Tab>

  <Tab title="Your own tooling">
    #### Create the key and the bucket yourself

    With your own tooling, you build from the CloudFormation template. [Open the **Create in AWS** step](https://platform.claude.com/docs/en/manage-claude/enterprise-frontier-safeguards/external-storage#get-the-setup-file) of the **Connect storage** dialog, select **CloudFormation** to download the template, then select **Your own tooling** and note the external ID and the role ARNs. Copy every setting from that template, because **Test setup** checks parts of your setup against it. Replace the template’s `${…}` placeholders with your own values. For the partition, use `aws`.

    **Create the key:**

    * Create a single-region KMS key in your bucket’s AWS account, in the region where you create the bucket. Match the template’s key, which is symmetric and has rotation on.
    * Copy the template’s key policy, which lets your account administer the key. It also lets Amazon S3 call `kms:GenerateDataKey` for this account and this bucket, so that S3 Inventory can deliver its daily reports.

    **Create the bucket** with the settings in this step’s table. Copy the template’s lifecycle rules, S3 Inventory configurations, and bucket policy, and add no other lifecycle rule.

    In the bucket’s default encryption, name the key by its key ARN. **Test setup** fails if you name the key by an alias name, an alias ARN, or a bare key ID. It also fails if your bucket lacks one of the template’s required lifecycle rules, or has another rule that expires objects.

    **Test setup** doesn’t check the following parts of your setup, so compare them with the template yourself:

    * The rest of the bucket policy. **Test setup** checks only the two statements that refuse other setups’ roles.
    * The S3 Inventory configurations.
    * The KMS key’s policy and its settings, such as rotation. **Test setup** only confirms that Anthropic can use the key through Amazon S3.
  </Tab>
</Tabs>
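
If you build the bucket with your own tooling, you can check how its default encryption names the key before you click **Test setup**. This sketch assumes you load the JSON that `aws s3api get-bucket-encryption --bucket <your-bucket>` prints. The `encryption_problems` helper, the account ID, the region, and the alias name are hypothetical, and the sketch covers only the key reference, not everything that **Test setup** checks.

```python
import re

# A key ARN has a "key/<id>" resource. Alias names, alias ARNs, and bare IDs don't match.
KEY_ARN = re.compile(
    r"arn:aws:kms:(?P<region>[a-z0-9-]+):(?P<account>\d{12}):key/(?P<key_id>[^/]+)"
)


def encryption_problems(config: dict, account: str, region: str) -> list[str]:
    """Hypothetical helper: list problems with how the bucket names its KMS key."""
    rules = config["ServerSideEncryptionConfiguration"]["Rules"]
    problems = [] if rules else ["no default encryption rule"]
    for rule in rules:
        default = rule.get("ApplyServerSideEncryptionByDefault", {})
        match = KEY_ARN.fullmatch(default.get("KMSMasterKeyID", ""))
        if not match:
            problems.append("key isn't named by its key ARN")
            continue
        if match["account"] != account:
            problems.append("key is in another account")
        if match["region"] != region:
            problems.append("key is in another region")
        if match["key_id"].startswith("mrk-"):  # Multi-region key IDs start with "mrk-".
            problems.append("key is multi-region")
    return problems


# Hypothetical configuration that names the key by an alias ARN.
sample_config = {
    "ServerSideEncryptionConfiguration": {
        "Rules": [
            {
                "ApplyServerSideEncryptionByDefault": {
                    "SSEAlgorithm": "aws:kms",
                    "KMSMasterKeyID": "arn:aws:kms:us-east-1:111122223333:alias/efs",
                }
            }
        ]
    }
}

print(encryption_problems(sample_config, "111122223333", "us-east-1"))
```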

### 3. Create the IAM roles

This step covers the seven IAM roles that give Anthropic access to your bucket. Each role allows one kind of work. Each role’s name is `anthropic-efs-<RoleDigest>-<ending>`, where `RoleDigest` is a 20-character value that’s specific to this setup.

| Role name ends in | What Anthropic does through it | What it can do with your bucket’s KMS key |
| ----- | ----- | ----- |
| `ingest` | Writes your Sealed Safety Data under `slab/` and `media/`. | `kms:GenerateDataKey` and `kms:Decrypt` |
| `read` | Reads under `slab/`, `media/`, and `slab-manifest/`, and lists those three prefixes. | `kms:Decrypt` |
| `maintenance` | Reads and writes objects under `slab/`, `media/`, and `slab-manifest/`, and adds delete markers to them. Reads the inventory reports under `inventory/` and the bucket’s configuration. Lists `slab/`, `media/`, `slab-manifest/`, and `inventory/`. Can list unfinished multipart uploads anywhere in the bucket. It never removes an object version. | `kms:GenerateDataKey` and `kms:Decrypt` |
| `media-erasure` | Lists `media/` and permanently deletes object versions under it, and nothing else. | Nothing |
| `verify` | Writes, reads, and deletes test objects and their versions under `verify/`, and lists object versions there. Reads the bucket’s configuration. Can read the inventory report manifests under `inventory/`, and list `inventory/`. | `kms:GenerateDataKey`, `kms:Decrypt`, and `kms:DescribeKey` |
| `transcripts` | Writes Transcripts under `transcripts/`. Can list and permanently delete their versions. It can’t read a Transcript. | `kms:GenerateDataKey` and `kms:Decrypt` |
| `review` | Writes, reads, and lists Safety Cases under `review-cases/`. Writes summaries and Safety Notices under `review-summaries/` and `review-notices/`. Reads and lists your team’s responses under `review-responses/`. Can permanently delete cases, summaries, and Safety Notices. It can’t read a Transcript, or write, change, or delete a response. | `kms:GenerateDataKey` and `kms:Decrypt` |
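
The naming pattern makes it possible to check that all seven roles exist. This is a minimal sketch, assuming you pass in the role names that `aws iam list-roles --query 'Roles[].RoleName'` prints. The `missing_roles` helper and the sample `RoleDigest` are hypothetical, so use the value from your own setup.

```python
# The seven endings from the table above.
ROLE_ENDINGS = (
    "ingest",
    "read",
    "maintenance",
    "media-erasure",
    "verify",
    "transcripts",
    "review",
)


def missing_roles(role_digest: str, existing_names: set[str]) -> list[str]:
    """Hypothetical helper: list the expected role names that don't exist yet."""
    if len(role_digest) != 20:
        raise ValueError("RoleDigest must be 20 characters")
    expected = [f"anthropic-efs-{role_digest}-{ending}" for ending in ROLE_ENDINGS]
    return [name for name in expected if name not in existing_names]


# Hypothetical digest, with only the ingest role created so far.
digest = "0123456789abcdefghij"
for name in missing_roles(digest, {f"anthropic-efs-{digest}-ingest"}):
    print(f"Missing: {name}")
```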

Each role trusts only roles in Anthropic’s AWS account, `804820989669`, whose names start with `anthropic-storage-broker-` (for the review role, `anthropic-review-broker-`). The caller must be in Anthropic’s AWS organization. Each role also requires your external ID and a source identity from that role’s permitted set. Your setup file has each role’s full policy.
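
To see how these conditions combine, the following sketch models them as a single check in which every condition must hold. It’s an illustration, not the trust policy that AWS evaluates. The `Caller` class, the `may_assume` helper, and all sample values other than the account ID and name prefixes are hypothetical.

```python
from dataclasses import dataclass

ANTHROPIC_ACCOUNT = "804820989669"


@dataclass
class Caller:
    """Hypothetical model of the facts that the trust conditions look at."""

    role_arn: str
    in_anthropic_org: bool
    external_id: str
    source_identity: str


def may_assume(caller: Caller, ending: str, external_id: str, identities: set[str]) -> bool:
    """Hypothetical helper: return True only if every condition holds."""
    parts = caller.role_arn.split(":", 5)  # arn:partition:service:region:account:resource
    if len(parts) != 6 or parts[2] != "iam" or not parts[5].startswith("role/"):
        return False
    # The review role trusts a different name prefix from the other six roles.
    prefix = "anthropic-review-broker-" if ending == "review" else "anthropic-storage-broker-"
    role_name = parts[5].rsplit("/", 1)[-1]
    return (
        parts[4] == ANTHROPIC_ACCOUNT
        and role_name.startswith(prefix)
        and caller.in_anthropic_org
        and caller.external_id == external_id
        and caller.source_identity in identities
    )


# Hypothetical caller that matches the storage prefix but not the review prefix.
caller = Caller(
    role_arn=f"arn:aws:iam::{ANTHROPIC_ACCOUNT}:role/anthropic-storage-broker-example",
    in_anthropic_org=True,
    external_id="example-external-id",
    source_identity="example-identity",
)
print(may_assume(caller, "ingest", "example-external-id", {"example-identity"}))  # True
print(may_assume(caller, "review", "example-external-id", {"example-identity"}))  # False
```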

For each of the first five roles in the table, the permissions also apply to the same prefixes under `safeguards-data/`, such as `safeguards-data/slab/`. The lifecycle rules and the bucket policy cover those prefixes too. [What protects object versions in your bucket](https://platform.claude.com/docs/en/manage-claude/enterprise-frontier-safeguards/external-storage-manage#what-protects-object-versions) says what Anthropic’s roles can’t delete.
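
As a rough aid for reviewing a role’s permissions, this sketch expands each role’s prefixes from the table with the `safeguards-data/` rule. The `prefixes_for` helper is hypothetical. It lists prefixes only, not the actions allowed on each one, so treat your setup file as the source of truth.

```python
# Prefixes that each role touches in some way, taken from the roles table.
ROLE_PREFIXES = {
    "ingest": ["slab/", "media/"],
    "read": ["slab/", "media/", "slab-manifest/"],
    "maintenance": ["slab/", "media/", "slab-manifest/", "inventory/"],
    "media-erasure": ["media/"],
    "verify": ["verify/", "inventory/"],
    "transcripts": ["transcripts/"],
    "review": ["review-cases/", "review-summaries/", "review-notices/", "review-responses/"],
}

# Only the first five roles also cover the same prefixes under safeguards-data/.
MIRRORED_ROLES = {"ingest", "read", "maintenance", "media-erasure", "verify"}


def prefixes_for(ending: str) -> list[str]:
    """Hypothetical helper: list every prefix that a role's permissions cover."""
    prefixes = ROLE_PREFIXES[ending]
    if ending not in MIRRORED_ROLES:
        return list(prefixes)
    return prefixes + [f"safeguards-data/{prefix}" for prefix in prefixes]


print(prefixes_for("media-erasure"))  # ['media/', 'safeguards-data/media/']
```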

<Tabs>
  <Tab title="CloudFormation">
    #### Use the roles from the CloudFormation stack

    The stack you deployed in [step 2](https://platform.claude.com/docs/en/manage-claude/enterprise-frontier-safeguards/external-storage#create-the-bucket) created all the roles, so there’s nothing to run here.
  </Tab>

  <Tab title="Terraform">
    #### Use the roles from the Terraform apply

    The apply in [step 2](https://platform.claude.com/docs/en/manage-claude/enterprise-frontier-safeguards/external-storage#create-the-bucket) created all the roles, so there’s nothing to run here.
  </Tab>

  <Tab title="Your own tooling">
    #### Create the roles yourself

    The **Your own tooling** option in the **Create in AWS** step lists role ARNs. Create one role for each ARN, with the exact name that the ARN contains.

    Copy each role’s whole trust policy and its permissions from your CloudFormation template. The `transcripts` and `review` roles’ permissions are in `TranscriptsRolePolicy` and `ReviewRolePolicy`. Then, adjust each copy:

    * **Trust policy:** Set the external ID to the value that **Your own tooling** shows, and change nothing else.
    * **Permissions:** Replace the template’s references with your own values, including your region and your KMS key’s ARN.

    For every role, compare the permissions and the trust policy with the template yourself. **Test setup** doesn’t read any role’s permissions or trust policy.
  </Tab>
</Tabs>
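
If you create the roles with your own tooling, a script can help you compare each trust policy with the template. This is a minimal sketch. It assumes that the template sets the external ID through the `sts:ExternalId` condition key, that you’ve converted the template’s policy to plain JSON, and that you read the deployed policy with `aws iam get-role --role-name <name> --query Role.AssumeRolePolicyDocument`. The helpers and the sample policy are hypothetical.

```python
import copy
import json


def normalize(value):
    """Hypothetical helper: ignore list order and treat ["x"] the same as "x"."""
    if isinstance(value, dict):
        return {key: normalize(item) for key, item in value.items()}
    if isinstance(value, list):
        items = sorted(map(normalize, value), key=lambda v: json.dumps(v, sort_keys=True))
        return items[0] if len(items) == 1 else items
    return value


def trust_policy_matches(template: dict, deployed: dict, external_id: str) -> bool:
    """Hypothetical helper: True if only the external ID differs from the template."""
    expected = copy.deepcopy(template)
    statements = expected["Statement"]
    for statement in statements if isinstance(statements, list) else [statements]:
        for condition in statement.get("Condition", {}).values():
            # Assumption: the template sets the external ID with this condition key.
            if "sts:ExternalId" in condition:
                condition["sts:ExternalId"] = external_id
    return normalize(expected) == normalize(deployed)


# Hypothetical, trimmed policy. Use the whole policy from your template.
template_policy = {
    "Version": "2012-10-17",
    "Statement": [
        {
            "Effect": "Allow",
            "Action": ["sts:AssumeRole"],
            "Condition": {"StringEquals": {"sts:ExternalId": "placeholder"}},
        }
    ],
}
deployed_policy = copy.deepcopy(template_policy)
deployed_policy["Statement"][0]["Condition"]["StringEquals"]["sts:ExternalId"] = "example-id"

print(trust_policy_matches(template_policy, deployed_policy, "example-id"))  # True
```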

<Warning title="Leave the bucket and the roles as they are">
  After you create your bucket and the roles, don’t change the bucket, its bucket policy, its KMS key’s policy, or the roles. The one change that you can make is to set [`ReviewExpiryDays`](https://platform.claude.com/docs/en/manage-claude/enterprise-frontier-safeguards/external-storage#template-reference). If Anthropic’s checks find any other change, they fail.
</Warning>

<Where method="console" label="Claude Console">

### 4. Connect your bucket in the Claude Console

Sign in to the Claude Console in the Anthropic organization whose workspaces will use your bucket, because the roles accept only that organization’s ID.

On the [Data retention](https://platform.claude.com/data-controls/retention) page, select **Organization** at the top. Under **Storage destinations**, click **Connect storage**, or click **Finish setup** if you already started the dialog. A storage destination is the Claude Console’s record of your bucket.

#### Select your provider

Select **Amazon S3**, then click **Continue**.

#### Enter your bucket details

Enter the ID of the AWS account and the AWS region where you’ll create your bucket. Under **New bucket name**, enter the name you’ll give your new bucket. Don’t reuse the name of a bucket that you already own.

#### Create in AWS

If you’ve already run this step’s file, go to **Test setup**. If you haven’t, select **CloudFormation**, **Terraform**, or **Your own tooling**, then follow [steps 1 to 3](https://platform.claude.com/docs/en/manage-claude/enterprise-frontier-safeguards/external-storage#if-an-aws-organization-policy-blocks-anthropic).

#### Test the setup

Click **Test setup**. Anthropic checks your bucket, its key, and the roles for Sealed Safety Data, and lists anything to fix. If the test fails, see [Troubleshooting](https://platform.claude.com/docs/en/manage-claude/enterprise-frontier-safeguards/external-storage#troubleshooting).

</Where>

<Where method="api" label="Admin API">

### 4. Activate your bucket

Ask Anthropic to check your setup. The request has no body:

<CodeGroup>
  ```bash cURL
  curl -X POST https://api.anthropic.com/v1/organizations/external_storage/estrg_01SDCCSbTxrXDpWc1phhtcfK/activate \
    -H "authorization: Bearer $ANTHROPIC_AUTH_TOKEN" \
    -H "anthropic-version: 2026-10-21" \
    -H "anthropic-beta: efs-2026-10-01"
  ```

  ```bash CLI
  ant beta:organization:external-storage activate \
    --external-storage-id estrg_01SDCCSbTxrXDpWc1phhtcfK
  ```

  ```python Python
  import anthropic

  client = anthropic.Anthropic()

  storage = client.beta.organization.external_storage.activate(
      "estrg_01SDCCSbTxrXDpWc1phhtcfK"
  )

  print(f"status: {storage.status.type}")
  ```

  ```typescript TypeScript
  import Anthropic from "@anthropic-ai/sdk";

  const client = new Anthropic();

  const storage = await client.beta.organization.externalStorage.activate(
    "estrg_01SDCCSbTxrXDpWc1phhtcfK"
  );

  console.log(`status: ${storage.status.type}`);
  ```

  ```csharp C#
  using Anthropic;

  AnthropicClient client = new();

  var storage = await client.Beta.Organization.ExternalStorage.Activate(
      "estrg_01SDCCSbTxrXDpWc1phhtcfK"
  );

  Console.WriteLine($"status: {storage.Status.Type.Raw()}");
  ```

  ```go Go
  package main

  import (
  	"context"
  	"fmt"
  	"log"

  	"github.com/anthropics/anthropic-sdk-go/v2"
  )

  func main() {
  	client := anthropic.NewClient()

  	storage, err := client.Beta.Organization.ExternalStorage.Activate(
  		context.Background(),
  		"estrg_01SDCCSbTxrXDpWc1phhtcfK",
  		anthropic.BetaOrganizationExternalStorageActivateParams{},
  	)
  	if err != nil {
  		log.Fatal(err)
  	}

  	fmt.Printf("status: %s\n", storage.Status.Type)
  }
  ```

  ```java Java
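  import com.anthropic.client.AnthropicClient;
  import com.anthropic.client.okhttp.AnthropicOkHttpClient;

  void main() {
      AnthropicClient client = AnthropicOkHttpClient.fromEnv();

      var storage = client.beta().organization().externalStorage()
          .activate("estrg_01SDCCSbTxrXDpWc1phhtcfK");

      IO.println("status: " + storage.status().type());
  }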
  ```

  ```php PHP
  <?php

  require __DIR__ . '/vendor/autoload.php';

  use Anthropic\Client;

  $client = new Client();

  $storage = $client->beta->organization->externalStorage->activate(
      externalStorageID: 'estrg_01SDCCSbTxrXDpWc1phhtcfK',
  );

  echo "status: {$storage->status->type}\n";
  ```

  ```ruby Ruby
  require "anthropic"

  client = Anthropic::Client.new

  storage = client.beta.organization.external_storage.activate("estrg_01SDCCSbTxrXDpWc1phhtcfK")

  puts "status: #{storage.status.type}"
  ```

  ```rust Rust
  use anthropic::Client;

  #[tokio::main]
  async fn main() -> anthropic::Result<()> {
      let client = Client::from_env()?;

      let external_storage = client.beta().organization().external_storage();
      let storage = external_storage
          .activate("estrg_01SDCCSbTxrXDpWc1phhtcfK")
          .await?;

      println!("status: {}", storage.status.kind());
      Ok(())
  }
  ```
</CodeGroup>

Anthropic checks your bucket, its KMS key, and the roles for Sealed Safety Data while the request runs. If everything passes, the status becomes `available` and your bucket is ready to attach. If a check fails, see [Troubleshooting on Manage customer-owned storage](https://platform.claude.com/docs/en/manage-claude/enterprise-frontier-safeguards/external-storage-manage#api-troubleshooting).

If Anthropic refuses your bucket’s AWS account ID, bucket name, or region, the request returns a 400 error with no `error.details.error_code`. The error’s `message` says what to do.
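
If you script this step, you might sort the response into these outcomes as follows. This is a minimal sketch that assumes a successful response carries `status.type`, as the SDK examples read it, and that an error carries `error.message`. The `activation_result` helper and the sample bodies are hypothetical.

```python
def activation_result(http_status: int, body: dict) -> str:
    """Hypothetical helper: summarize the response to an activate request."""
    if http_status < 400:
        status = body["status"]["type"]  # Assumption: same shape as the SDK objects.
        return "ready to attach" if status == "available" else f"not ready: {status}"

    error = body.get("error", {})
    code = (error.get("details") or {}).get("error_code")
    if http_status == 400 and code is None:
        # No code can mean a refused account ID, bucket name, or region.
        return f"refused: {error.get('message')}"
    return f"see Troubleshooting: {code}"


print(activation_result(200, {"status": {"type": "available"}}))  # ready to attach
print(activation_result(400, {"error": {"message": "example"}}))  # refused: example
```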

</Where>

## Use your storage destination in a workspace

<Where method="console" label="Claude Console">

Once your bucket passes its test, select it for each workspace that should use it. Do this before the workspace carries traffic that you need stored in your bucket, because [the change doesn’t take effect right away](https://platform.claude.com/docs/en/manage-claude/enterprise-frontier-safeguards/external-storage#how-long-changes-take). <Where cloud="aws" label="Claude Platform on AWS">If your organization has a Legacy Zero Data Retention (ZDR) arrangement, use a new workspace, and select the **Enterprise Frontier Safeguards** card and your bucket as you create it. Follow the Legacy ZDR steps in [Set up Enterprise Frontier Safeguards on Claude Platform on AWS](https://platform.claude.com/docs/en/manage-claude/enterprise-frontier-safeguards/setup-claude-platform-on-aws#before-you-begin).</Where>

</Where>

Anthropic strongly recommends a customer-managed key for a workspace that uses customer-owned storage, but doesn’t require one. Before you decide, read [what a customer-managed key adds](https://platform.claude.com/docs/en/manage-claude/enterprise-frontier-safeguards/customer-managed-keys#if-you-use-your-own-bucket) beyond your bucket’s own KMS key.

<Where method="console" label="Claude Console">

<Warning>
  Selecting a bucket for a workspace [ties the bucket to this organization](https://platform.claude.com/docs/en/manage-claude/enterprise-frontier-safeguards/external-storage#before-you-begin). Treat the tie as permanent. Before you select a bucket, check that you’re in the Anthropic organization whose workspaces will use this bucket.
</Warning>

On the workspace’s [Data retention](https://platform.claude.com/data-controls/retention) page, select the **Enterprise Frontier Safeguards** card, then select your bucket under **Sealed Safety Data storage**. <Where cloud="aws" label="Claude Platform on AWS">Also select your bucket under **Safety Case and Transcript storage**.</Where> <Where cloud="claude" label="Claude Platform">**Safety Case and Transcript storage** is optional. Without a bucket under it, your team gets Safety Cases only if your organization has [access to the Safety Cases API](https://platform.claude.com/docs/en/manage-claude/enterprise-frontier-safeguards/safety-cases-api#get-access). You can select your bucket under it if your bucket [can receive Transcripts and Safety Cases](https://platform.claude.com/docs/en/manage-claude/enterprise-frontier-safeguards/external-storage#case-and-transcript-bucket).</Where>

Then, save the workspace. If Anthropic refuses your bucket when you save, see [Troubleshooting](https://platform.claude.com/docs/en/manage-claude/enterprise-frontier-safeguards/external-storage#troubleshooting).

Saving turns Anthropic Human Review off, which [can take up to 2 hours](https://platform.claude.com/docs/en/manage-claude/enterprise-frontier-safeguards/external-storage#how-long-changes-take). To check that your save worked, make sure that **Case review by** reads **My organization** in the workspace’s side panel on the [Workspaces](https://platform.claude.com/settings/workspaces) page.

If **Case review by** doesn’t read **My organization**, open the workspace on the [Data retention](https://platform.claude.com/data-controls/retention) page and click **Save** again, even if you’ve changed nothing. If you can’t save again, or **Case review by** still doesn’t read **My organization**, contact your Anthropic account team before you send real traffic.

</Where>

<Where method="api" label="Admin API">

### Attach your bucket to a workspace

Attach your bucket to each workspace that should use it. Attaching tells Anthropic to store that workspace’s Sealed Safety Data in your bucket.

If the workspace is on [Legacy Zero Data Retention (ZDR)](https://platform.claude.com/docs/en/manage-claude/enterprise-frontier-safeguards/faq#glossary), attaching your bucket moves the workspace to EFS. If the request fails and its `message` says the workspace can’t move to your own storage, [create a workspace with your bucket already attached](https://platform.claude.com/docs/en/manage-claude/enterprise-frontier-safeguards/external-storage#api-create-workspace-attached) instead.

<Warning>
  Before you send this request, check that your key or token belongs to the organization whose workspaces will use this bucket. The first attach request that succeeds [ties your bucket](https://platform.claude.com/docs/en/manage-claude/enterprise-frontier-safeguards/external-storage#before-you-begin), its name, its KMS key, and its IAM roles to that organization. Treat this as permanent.
</Warning>

To attach your bucket, update the workspace with `POST /v1/organizations/workspaces/{workspace_id}` and set `inference_data_privacy.safeguards_storage` to type `external` with your bucket’s ID. This field is the Claude Console’s **Sealed Safety Data storage**.

<CodeGroup>
  ```bash cURL
  curl https://api.anthropic.com/v1/organizations/workspaces/wrkspc_01JwQvzr7rXLA5AGx3HKfFUJ \
    -H "authorization: Bearer $ANTHROPIC_AUTH_TOKEN" \
    -H "anthropic-version: 2026-10-21" \
    -H "anthropic-beta: efs-2026-10-01" \
    -H "content-type: application/json" \
    -d '{
      "inference_data_privacy": {
        "safeguards_storage": {
          "type": "external",
          "external_storage_id": "estrg_01SDCCSbTxrXDpWc1phhtcfK"
        },
        "human_review": {
          "type": "disabled"
        }
      }
    }'
  ```

  ```bash CLI
  ant beta:organization:workspaces update \
    --workspace-id wrkspc_01JwQvzr7rXLA5AGx3HKfFUJ \
    --beta efs-2026-10-01 <<YAML
  inference_data_privacy:
    safeguards_storage:
      type: external
      external_storage_id: estrg_01SDCCSbTxrXDpWc1phhtcfK
    human_review:
      type: disabled
  YAML
  ```

  ```python Python
  import anthropic

  client = anthropic.Anthropic()

  workspace = client.beta.organization.workspaces.update(
      "wrkspc_01JwQvzr7rXLA5AGx3HKfFUJ",
      inference_data_privacy={
          "safeguards_storage": {
              "type": "external",
              "external_storage_id": "estrg_01SDCCSbTxrXDpWc1phhtcfK",
          },
          "human_review": {"type": "disabled"},
      },
      betas=["efs-2026-10-01"],
  )

  privacy = workspace.inference_data_privacy
  if privacy and privacy.safeguards_storage:
      print(f"safeguards_storage: {privacy.safeguards_storage.type}")
  ```

  ```typescript TypeScript
  import Anthropic from "@anthropic-ai/sdk";

  const client = new Anthropic();

  const workspace = await client.beta.organization.workspaces.update(
    "wrkspc_01JwQvzr7rXLA5AGx3HKfFUJ",
    {
      inference_data_privacy: {
        safeguards_storage: {
          type: "external",
          external_storage_id: "estrg_01SDCCSbTxrXDpWc1phhtcfK"
        },
        human_review: { type: "disabled" }
      },
      betas: ["efs-2026-10-01"]
    }
  );

  const type = workspace.inference_data_privacy?.safeguards_storage?.type;
  console.log(`safeguards_storage: ${type}`);
  ```

  ```csharp C#
  using Anthropic;
  using Anthropic.Models.Beta.Organization.Workspaces;

  AnthropicClient client = new();

  var workspace = await client.Beta.Organization.Workspaces.Update(
      "wrkspc_01JwQvzr7rXLA5AGx3HKfFUJ",
      new()
      {
          InferenceDataPrivacy = new()
          {
              SafeguardsStorage = new BetaExternalStorageMemberParam
              {
                  ExternalStorageID = "estrg_01SDCCSbTxrXDpWc1phhtcfK",
              },
              HumanReview = new() { Type = BetaAnthropicHumanReviewParamType.Disabled },
          },
          Betas = ["efs-2026-10-01"],
      }
  );

  var type = workspace.InferenceDataPrivacy?.SafeguardsStorage?.Type.Raw();
  Console.WriteLine($"safeguards_storage: {type}");
  ```

  ```go Go
  package main

  import (
  	"context"
  	"fmt"
  	"log"

  	"github.com/anthropics/anthropic-sdk-go/v2"
  )

  func main() {
  	client := anthropic.NewClient()

  	workspace, err := client.Beta.Organization.Workspaces.Update(
  		context.Background(),
  		"wrkspc_01JwQvzr7rXLA5AGx3HKfFUJ",
  		anthropic.BetaOrganizationWorkspaceUpdateParams{
  			InferenceDataPrivacy: anthropic.BetaInferenceDataPrivacyUpdateParam{
  				SafeguardsStorage: anthropic.BetaStorageMemberParamOfExternal("estrg_01SDCCSbTxrXDpWc1phhtcfK"),
  				HumanReview: anthropic.BetaAnthropicHumanReviewParam{
  					Type: anthropic.BetaAnthropicHumanReviewParamTypeDisabled,
  				},
  			},
  			Betas: []anthropic.AnthropicBeta{"efs-2026-10-01"},
  		},
  	)
  	if err != nil {
  		log.Fatal(err)
  	}

  	fmt.Printf("safeguards_storage: %s\n", workspace.InferenceDataPrivacy.SafeguardsStorage.Type)
  }
  ```

  ```java Java
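  import com.anthropic.client.AnthropicClient;
  import com.anthropic.client.okhttp.AnthropicOkHttpClient;
  import com.anthropic.models.beta.organization.workspaces.BetaAnthropicHumanReviewParam;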
  import com.anthropic.models.beta.organization.workspaces.BetaInferenceDataPrivacyUpdateParam;
  import com.anthropic.models.beta.organization.workspaces.WorkspaceUpdateParams;

  void main() {
      AnthropicClient client = AnthropicOkHttpClient.fromEnv();

      var params = WorkspaceUpdateParams.builder()
          .inferenceDataPrivacy(BetaInferenceDataPrivacyUpdateParam.builder()
              .externalSafeguardsStorage("estrg_01SDCCSbTxrXDpWc1phhtcfK")
              .humanReview(BetaAnthropicHumanReviewParam.builder()
                  .type(BetaAnthropicHumanReviewParam.Type.DISABLED)
                  .build())
              .build())
          .addBeta("efs-2026-10-01")
          .build();
      var workspace = client.beta().organization().workspaces()
          .update("wrkspc_01JwQvzr7rXLA5AGx3HKfFUJ", params);

      IO.println("safeguards_storage: " + workspace.inferenceDataPrivacy()
          .flatMap(privacy -> privacy.safeguardsStorage())
          .map(storage -> storage.type().asString())
          .orElse(null));
  }
  ```

  ```php PHP
  <?php

  require __DIR__ . '/vendor/autoload.php';

  use Anthropic\Client;

  $client = new Client();

  $workspace = $client->beta->organization->workspaces->update(
      workspaceID: 'wrkspc_01JwQvzr7rXLA5AGx3HKfFUJ',
      inferenceDataPrivacy: [
          'safeguardsStorage' => [
              'type' => 'external',
              'externalStorageID' => 'estrg_01SDCCSbTxrXDpWc1phhtcfK',
          ],
          'humanReview' => ['type' => 'disabled'],
      ],
      betas: ['efs-2026-10-01'],
  );

  echo "safeguards_storage: {$workspace->inferenceDataPrivacy?->safeguardsStorage?->type}\n";
  ```

  ```ruby Ruby
  require "anthropic"

  client = Anthropic::Client.new

  workspace = client.beta.organization.workspaces.update(
    "wrkspc_01JwQvzr7rXLA5AGx3HKfFUJ",
    inference_data_privacy: {
      safeguards_storage: {
        type: :external,
        external_storage_id: "estrg_01SDCCSbTxrXDpWc1phhtcfK"
      },
      human_review: {
        type: :disabled
      }
    },
    betas: ["efs-2026-10-01"]
  )

  puts "safeguards_storage: #{workspace.inference_data_privacy&.safeguards_storage&.type}"
  ```

  ```rust Rust
  use anthropic::{
      Client,
      types::beta::{
          AnthropicBeta,
          organization::workspaces::{
              BetaAnthropicHumanReviewParam, BetaAnthropicHumanReviewParamType,
              BetaInferenceDataPrivacyUpdateParam, BetaStorageMemberParam, WorkspaceUpdateParams,
          },
      },
  };

  #[tokio::main]
  async fn main() -> anthropic::Result<()> {
      let client = Client::from_env()?;

      let storage = BetaStorageMemberParam::external("estrg_01SDCCSbTxrXDpWc1phhtcfK");
      let review = BetaAnthropicHumanReviewParam::new(BetaAnthropicHumanReviewParamType::Disabled);
      let privacy = BetaInferenceDataPrivacyUpdateParam::new()
          .safeguards_storage(storage)
          .human_review(review);
      let params = WorkspaceUpdateParams::new("wrkspc_01JwQvzr7rXLA5AGx3HKfFUJ")
          .inference_data_privacy(privacy)
          .add_beta(AnthropicBeta::Efs2026_10_01);
      let workspaces = client.beta().organization().workspaces();
      let workspace = workspaces.update(params).await?;

      if let Some(privacy) = workspace.inference_data_privacy
          && let Some(storage) = privacy.safeguards_storage
      {
          println!("safeguards_storage: {}", storage.kind());
      }
      Ok(())
  }
  ```
</CodeGroup>

When the request succeeds, your bucket’s status becomes `active`. The example request also sets `inference_data_privacy.human_review` to type `disabled`. EFS needs [Anthropic Human Review](https://platform.claude.com/docs/en/manage-claude/enterprise-frontier-safeguards/human-review-and-access-transparency#turn-off-anthropic-human-review) off, and in the Admin API an attach alone doesn’t turn it off. Your own team then reviews the workspace’s [Safety Cases](https://platform.claude.com/docs/en/manage-claude/enterprise-frontier-safeguards/flagged-cases).

An attach [doesn’t take effect right away](https://platform.claude.com/docs/en/manage-claude/enterprise-frontier-safeguards/external-storage#how-long-changes-take). Until it does, Sealed Safety Data from a workspace that had no [safety data bucket](https://platform.claude.com/docs/en/manage-claude/enterprise-frontier-safeguards/faq#glossary) might go to Anthropic-managed storage.

To confirm that the attach has taken effect, watch for new objects under `slab/` or `safeguards-data/slab/` in your bucket. Neither the `active` status nor reading the workspace back confirms it. Send only test requests with no sensitive data until 10 minutes after the first new object arrives, because Anthropic’s servers don’t all pick up the change at once. If another workspace already sends data to this bucket, new objects don’t show that this attach has taken effect, so ask your Anthropic account team before you send real traffic.

To move a workspace to another bucket, follow [Change your bucket](https://platform.claude.com/docs/en/manage-claude/enterprise-frontier-safeguards/external-storage-manage#change-your-bucket). At step 1, [register your new bucket](https://platform.claude.com/docs/en/manage-claude/enterprise-frontier-safeguards/external-storage#api-register) and [activate the bucket](https://platform.claude.com/docs/en/manage-claude/enterprise-frontier-safeguards/external-storage#api-activate). At step 2, send the attach request with the new bucket’s ID. If `transcripts_storage` names your old bucket, set it to the new bucket’s ID in the same request. Don’t [detach the old bucket](https://platform.claude.com/docs/en/manage-claude/enterprise-frontier-safeguards/external-storage-manage#api-stop) first, or new Sealed Safety Data can go to Anthropic-managed storage.
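
The request body for step 2 could be built as follows. Pass the ID of the bucket that the workspace’s `transcripts_storage` names, or `None` if it names no bucket. The `move_request_body` helper and the `estrg_old` and `estrg_new` IDs are hypothetical.

```python
import json


def move_request_body(transcripts_id: str | None, old_id: str, new_id: str) -> dict:
    """Hypothetical helper: build the attach body that moves a workspace to new_id."""
    new_storage = {"type": "external", "external_storage_id": new_id}
    privacy = {
        "safeguards_storage": dict(new_storage),
        "human_review": {"type": "disabled"},
    }
    if transcripts_id == old_id:
        # Move both fields in the same request, without detaching the old bucket.
        privacy["transcripts_storage"] = dict(new_storage)
    return {"inference_data_privacy": privacy}


# Hypothetical current settings, with both fields on the old bucket.
transcripts_id = "estrg_old"
print(json.dumps(move_request_body(transcripts_id, "estrg_old", "estrg_new"), indent=2))
```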

If the request fails, check `error.details.error_code`. Unless the `message` lists changes that were saved, a request that fails with one of these codes changes nothing:

* `human_review_on_with_external_storage`: Anthropic Human Review is on. Set `human_review` to type `disabled` in the same request.
* `approval_required`: Your organization doesn’t have Anthropic’s approval to turn off Anthropic Human Review.
* `baa_confirmation_required`: Your organization has a Business Associate Agreement (BAA). [Turn on EFS in the Claude Console](https://platform.claude.com/docs/en/manage-claude/enterprise-frontier-safeguards/setup-console#turn-on-efs-for-a-workspace) and select the checkbox about protected health information.
* `workspace_policy_violation`: Your organization’s policy refuses the request, for example because it requires Anthropic Human Review.
* `transcripts_storage_required`: [Set `transcripts_storage` too](https://platform.claude.com/docs/en/manage-claude/enterprise-frontier-safeguards/external-storage#api-attach-transcripts) in the same request.
* `storage_not_attachable`: Your bucket isn’t activated, or `external_storage_id` doesn’t name External Storage in your organization. [Activate your bucket](https://platform.claude.com/docs/en/manage-claude/enterprise-frontier-safeguards/external-storage#api-activate) or correct the ID, then send the request again. If the `message` gives another reason, contact your Anthropic account team.
* `storage_profile_mismatch`: Your bucket and the workspace must have the same user profile, or both must have none. Follow the instructions in the `message`.
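
Two of these codes call for adding a setting to the same request. The following sketch shows one way to build the corrected body and returns `None` for every other code. The `corrected_body` helper and the sample error are hypothetical.

```python
import copy


def corrected_body(request_body: dict, error_body: dict):
    """Hypothetical helper: return a fixed request body, or None for any other code."""
    details = error_body.get("error", {}).get("details") or {}
    code = details.get("error_code")
    body = copy.deepcopy(request_body)
    privacy = body["inference_data_privacy"]

    if code == "human_review_on_with_external_storage":
        privacy["human_review"] = {"type": "disabled"}
    elif code == "transcripts_storage_required":
        # Use the same bucket ID as safeguards_storage.
        privacy["transcripts_storage"] = dict(privacy["safeguards_storage"])
    else:
        return None  # Read the error's message and follow the list of codes.
    return body


request_body = {
    "inference_data_privacy": {
        "safeguards_storage": {
            "type": "external",
            "external_storage_id": "estrg_01SDCCSbTxrXDpWc1phhtcfK",
        }
    }
}
# Hypothetical, trimmed error response.
error_body = {"error": {"details": {"error_code": "transcripts_storage_required"}}}
print(corrected_body(request_body, error_body))
```

Read the `message` before you resend, because it might list changes that were already saved.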

For more on attach errors, see [Troubleshooting on Manage customer-owned storage](https://platform.claude.com/docs/en/manage-claude/enterprise-frontier-safeguards/external-storage-manage#api-troubleshooting).

#### Send Transcripts and Safety Cases to a bucket

To send Transcripts and Safety Cases to your bucket, set `inference_data_privacy.transcripts_storage` to type `external` with the same ID as `safeguards_storage`. This field is the Claude Console’s **Safety Case and Transcript storage**. You can set both storage fields in the same request. If a check fails on either field, Anthropic stops the whole request. [Transcripts and Safety Cases in your bucket](https://platform.claude.com/docs/en/manage-claude/enterprise-frontier-safeguards/external-storage#case-and-transcript-bucket) says which buckets can receive them.
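
As a minimal sketch, the following code builds one request that sets both fields. It uses Python’s standard library instead of the SDK and reuses the URL and headers from the cURL attach example. The `build_attach_request` helper is hypothetical.

```python
import json
import os
import urllib.request


def build_attach_request(workspace_id: str, storage_id: str, token: str):
    """Hypothetical helper: build, but don't send, an update that sets both fields."""
    storage = {"type": "external", "external_storage_id": storage_id}
    body = {
        "inference_data_privacy": {
            "safeguards_storage": storage,
            "transcripts_storage": storage,  # Same ID as safeguards_storage.
            "human_review": {"type": "disabled"},
        }
    }
    return urllib.request.Request(
        f"https://api.anthropic.com/v1/organizations/workspaces/{workspace_id}",
        data=json.dumps(body).encode(),
        headers={
            "authorization": f"Bearer {token}",
            "anthropic-version": "2026-10-21",
            "anthropic-beta": "efs-2026-10-01",
            "content-type": "application/json",
        },
        method="POST",
    )


request = build_attach_request(
    "wrkspc_01JwQvzr7rXLA5AGx3HKfFUJ",
    "estrg_01SDCCSbTxrXDpWc1phhtcfK",
    os.environ.get("ANTHROPIC_AUTH_TOKEN", ""),
)
print(request.data.decode())
```

To send the request, pass it to `urllib.request.urlopen` after you check that your token belongs to the right organization.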

#### Create a workspace with your bucket already attached

To create a workspace with your bucket already attached, send the same `inference_data_privacy` settings (`inferenceDataPrivacy` in Java and PHP, `InferenceDataPrivacy` in C# and Go) in a [Create Workspace](https://platform.claude.com/docs/en/api/beta/organization/workspaces/create) request. The new workspace uses EFS, even if your organization has Legacy ZDR. The attach still [doesn’t take effect right away](https://platform.claude.com/docs/en/manage-claude/enterprise-frontier-safeguards/external-storage#how-long-changes-take).

If the request returns one of these error codes, the workspace isn’t created:

* `approval_required`, `baa_confirmation_required`, `human_review_on_with_external_storage`, or `transcripts_storage_required`: See the same code in the errors for [an attach request](https://platform.claude.com/docs/en/manage-claude/enterprise-frontier-safeguards/external-storage#api-attach).
* `authorization_check_unavailable`: Wait the number of seconds in the `Retry-After` header. Then, send the request again.
* `grant_required`: If Anthropic approved only specific workspaces, that approval doesn’t cover a new one. If your organization has Legacy ZDR, contact your Anthropic account team. Otherwise, create the workspace without a bucket and ask your account team to have it approved. Then, [attach your bucket](https://platform.claude.com/docs/en/manage-claude/enterprise-frontier-safeguards/external-storage#api-attach).

If the request returns `workspace_created_incomplete`, the workspace exists, so don’t send the request again. See [Troubleshooting on Manage customer-owned storage](https://platform.claude.com/docs/en/manage-claude/enterprise-frontier-safeguards/external-storage-manage#api-troubleshooting).
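
These retry rules can be sketched as follows. The sketch assumes that `workspace_created_incomplete` arrives in `error.details.error_code` like the other codes. The `create_workspace` helper, its `send` callback (which makes the Create Workspace request and returns the status, headers, and parsed body), and the limit of three attempts are hypothetical.

```python
import time


def create_workspace(send, max_attempts: int = 3, sleep=time.sleep) -> dict:
    """Hypothetical helper: resend only for authorization_check_unavailable."""
    for attempt in range(1, max_attempts + 1):
        status, headers, body = send()
        code = (body.get("error", {}).get("details") or {}).get("error_code")

        # Assumption: this value arrives in error.details.error_code.
        if code == "workspace_created_incomplete":
            raise RuntimeError("The workspace exists. Don't send the request again.")
        if status < 400:
            return body
        if code != "authorization_check_unavailable" or attempt == max_attempts:
            raise RuntimeError(f"The request failed: {code}")
        sleep(float(headers["Retry-After"]))  # Wait the number of seconds in the header.
    raise ValueError("max_attempts must be at least 1")


# Hypothetical responses: one retryable error, then success.
unavailable = {"error": {"details": {"error_code": "authorization_check_unavailable"}}}
responses = iter([(503, {"Retry-After": "0"}, unavailable), (200, {}, {"id": "wrkspc_example"})])
workspace = create_workspace(lambda: next(responses))
print(workspace["id"])  # wrkspc_example
```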

</Where>

<Where cloud="claude" label="Claude Platform">

For the full steps, including the workspace’s other settings, see [Set up Enterprise Frontier Safeguards on Claude Platform](https://platform.claude.com/docs/en/manage-claude/enterprise-frontier-safeguards/setup-console#turn-on-efs-for-a-workspace).

</Where>

<Where cloud="aws" label="Claude Platform on AWS">

For the full steps, including the workspace’s other settings, see [Set up Enterprise Frontier Safeguards on Claude Platform on AWS](https://platform.claude.com/docs/en/manage-claude/enterprise-frontier-safeguards/setup-claude-platform-on-aws#turn-on-efs-for-a-workspace).

</Where>

You can use [a policy for new workspaces](https://platform.claude.com/docs/en/manage-claude/enterprise-frontier-safeguards/setup-console#set-organization-defaults) to require customer-owned storage for every new workspace that keeps Sealed Safety Data.

### Confirm that the change took effect

Before the workspace carries traffic that you need stored in your bucket, do the following:

1. Send test requests with no sensitive data until new objects arrive under `slab/` or `safeguards-data/slab/`.
2. Wait 10 more minutes, because Anthropic’s servers don’t all pick up the change at once. Until that wait ends, send only test requests, because your Sealed Safety Data might go to Anthropic-managed storage.

If another workspace already sends data to this bucket, new objects don’t show that this change took effect, so ask your Anthropic account team before you send real traffic.

If no new objects have appeared under `slab/` or `safeguards-data/slab/` 4 hours after you make the change, contact your Anthropic account team.

The change doesn’t take effect right away. While you wait, the following are expected, even when setup succeeded:

* **The wait.** When a workspace with no bucket starts to use yours, the change usually takes effect within 10 minutes, but it can take longer. <Where cloud="claude" label="Claude Platform">If Messages API requests to the workspace return a 503 error with the code `storage_not_ready`, try again in a minute.</Where>
* **No new objects.** Until the change takes effect, new objects might not appear under `slab/` or `safeguards-data/slab/`, and your Sealed Safety Data from that workspace’s requests might go to Anthropic-managed storage. <Where cloud="claude" label="Claude Platform">One exception is an existing workspace on [Legacy Zero Data Retention (ZDR)](https://platform.claude.com/docs/en/manage-claude/enterprise-frontier-safeguards/faq#glossary) that gets its first bucket. Until the change takes effect, Anthropic retains no more of that workspace’s data than on Legacy ZDR.</Where>
* **An Active status with no objects.** Your bucket can show as **Active** in **Storage destinations** before the change takes effect, so **Active** doesn’t mean that objects are arriving.
* **Anthropic Human Review.** If the change also turns off Anthropic Human Review, that can take up to 2 hours. Until then, Anthropic’s review team might still review the workspace’s data.
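
The check for new objects, the 10-minute wait, and the 4-hour limit can be sketched as follows. The sketch assumes a boto3 S3 client whose identity can already list the bucket, time zone-aware timestamps, and no other workspace writing to the bucket. The function names and status strings are hypothetical.

```python
from datetime import datetime, timedelta
from typing import Optional

PREFIXES = ("slab/", "safeguards-data/slab/")
SETTLE = timedelta(minutes=10)  # extra wait after the first new object
GIVE_UP = timedelta(hours=4)    # contact your account team after this


def first_new_object(s3, bucket: str, changed_at: datetime) -> Optional[datetime]:
    """Hypothetical helper: time of the earliest object written after the change.

    It lists object metadata only and doesn't read any object.
    """
    paginator = s3.get_paginator("list_objects_v2")
    times = [
        obj["LastModified"]
        for prefix in PREFIXES
        for page in paginator.paginate(Bucket=bucket, Prefix=prefix)
        for obj in page.get("Contents", [])
        if obj["LastModified"] > changed_at
    ]
    return min(times, default=None)


def status(changed_at: datetime, first_seen: Optional[datetime], now: datetime) -> str:
    """Hypothetical helper. Assumption: no other workspace writes to this bucket."""
    if first_seen is None:
        if now - changed_at >= GIVE_UP:
            return "contact account team"
        return "test requests only"
    if now - first_seen < SETTLE:
        return "test requests only"
    return "ready"
```

For example, pass `boto3.client("s3")` as `s3` and `datetime.now(timezone.utc)` as `now`, and run the check again after each batch of test requests.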

If you later move a workspace to a different bucket or off EFS, that move doesn’t take effect right away either. After a move between two Amazon S3 buckets in one save or request, new Sealed Safety Data can still go to your old bucket for a while. That move doesn’t by itself send new data to Anthropic-managed storage. Keep your old bucket, and Anthropic’s access to it, as [Change or stop using your bucket](https://platform.claude.com/docs/en/manage-claude/enterprise-frontier-safeguards/external-storage-manage#change-or-stop-using-your-bucket) describes.

## Transcripts and Safety Cases in your bucket

To receive a workspace’s Transcripts and Safety Cases in your bucket, check that the bucket can receive them, then select it for the workspace. Transcripts and Safety Cases go to the same bucket, and you can’t choose one without the other.

<Where cloud="aws" label="Claude Platform on AWS">

[Set up Enterprise Frontier Safeguards on Claude Platform on AWS](https://platform.claude.com/docs/en/manage-claude/enterprise-frontier-safeguards/setup-claude-platform-on-aws) has the steps for **Safety Case and Transcript storage**.

</Where>

<Where cloud="gcp" label="Claude Models on Google Cloud (Anthropic managed)">

[Set up Enterprise Frontier Safeguards on Claude Models on Google Cloud (Anthropic managed)](https://platform.claude.com/docs/en/manage-claude/enterprise-frontier-safeguards/setup-claude-models-on-google-cloud-anthropic-managed#turn-on-efs-for-a-workspace) has the steps for **Safety Case and Transcript storage**.

</Where>

<Where cloud="claude" label="Claude Platform">

To find out whether a bucket can receive Transcripts and Safety Cases, look at the names of its roles:

* **Names that start with `anthropic-efs-<RoleDigest>-`:** The bucket can receive Transcripts and Safety Cases.
* **Fixed names, such as `anthropic-efs-ingest`:** The bucket can’t receive them. To receive them, [change to a new bucket](https://platform.claude.com/docs/en/manage-claude/enterprise-frontier-safeguards/external-storage-manage#change-your-bucket) and select it under both storage settings.
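
As a minimal sketch, the rule above is a prefix check. It assumes that you pass only this bucket’s role names and its `RoleDigest`. The function name, the digest `abc123`, and the role name built from it are hypothetical.

```python
from typing import Iterable


def can_receive_transcripts(role_names: Iterable[str], role_digest: str) -> bool:
    """Hypothetical helper: True only if every role name starts with the digest prefix."""
    prefix = f"anthropic-efs-{role_digest}-"
    names = list(role_names)
    return bool(names) and all(name.startswith(prefix) for name in names)


# Assumption: "abc123" and the "-example" suffix are placeholders.
print(can_receive_transcripts(["anthropic-efs-abc123-example"], "abc123"))  # True
print(can_receive_transcripts(["anthropic-efs-ingest"], "abc123"))          # False
```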

If the bucket can receive Transcripts and Safety Cases, open the workspace’s [Data retention](https://platform.claude.com/data-controls/retention) page. If it shows **Safety Case and Transcript storage**, select the same bucket under that setting and under **Sealed Safety Data storage**. If you select a different bucket, it might not receive Transcripts and Safety Cases, even if the save succeeds.

When you save, Anthropic checks that the bucket is set up for Transcripts and Safety Cases. If Anthropic refuses the bucket, the whole save stops. To fix it, see [Troubleshooting](https://platform.claude.com/docs/en/manage-claude/enterprise-frontier-safeguards/external-storage#troubleshooting).

If the **Enterprise Frontier Safeguards** card is selected and the page doesn’t show **Safety Case and Transcript storage**, contact your Anthropic account team.

Each kind of file has its own prefix:

| Prefix | What’s there | Who writes it |
| ----- | ----- | ----- |
| `transcripts/` | Transcripts | Anthropic |
| `review-cases/`, `review-summaries/`, and `review-notices/` | Safety Case files | Anthropic |
| `review-responses/` | Your team’s responses | Your team. No Anthropic role can write, change, or delete them. |

The setup file’s lifecycle rules expire all of these files after [the number of days set for each](https://platform.claude.com/docs/en/manage-claude/enterprise-frontier-safeguards/external-storage#create-the-bucket).

</Where>

### Give your team access to the bucket

To give your team access, add the following permissions to your own users’ IAM policies. Nothing that the setup file creates needs to change.

* **To read Transcripts and Safety Cases:** allow the following, and don’t grant S3 access to any other prefix.
  * `s3:GetObject` under `transcripts/` and the review prefixes (`review-cases/`, `review-responses/`, `review-summaries/`, and `review-notices/`)
  * `s3:ListBucket` on the bucket, with an `s3:prefix` condition that limits it to those prefixes
  * `kms:Decrypt` on the key
* **To read a file’s earlier versions:** also allow `s3:GetObjectVersion` and `s3:ListBucketVersions`, with the same limits.
* **To write responses under `review-responses/`:** also allow `s3:PutObject` on `review-responses/*` and `kms:GenerateDataKey` on the key. Write responses with the bucket’s default encryption, because Anthropic can’t read a response under another KMS key.
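
The following sketch builds an identity-based IAM policy from the permissions above. It assumes the standard `aws` partition. The function name, its options, and the bucket name and key ARN in the example are hypothetical placeholders, so review the output before you attach it.

```python
import json

PREFIXES = [
    "transcripts/",
    "review-cases/",
    "review-responses/",
    "review-summaries/",
    "review-notices/",
]


def team_policy(bucket: str, key_arn: str, versions: bool = False, write: bool = False) -> dict:
    """Hypothetical helper: IAM policy for your own users."""
    bucket_arn = f"arn:aws:s3:::{bucket}"  # assumption: standard "aws" partition
    get_actions = ["s3:GetObject"] + (["s3:GetObjectVersion"] if versions else [])
    list_actions = ["s3:ListBucket"] + (["s3:ListBucketVersions"] if versions else [])
    kms_actions = ["kms:Decrypt"] + (["kms:GenerateDataKey"] if write else [])

    statements = [
        {
            "Effect": "Allow",
            "Action": get_actions,
            "Resource": [f"{bucket_arn}/{p}*" for p in PREFIXES],
        },
        {
            # List actions apply to the bucket, so s3:prefix limits what can be listed.
            "Effect": "Allow",
            "Action": list_actions,
            "Resource": bucket_arn,
            "Condition": {"StringLike": {"s3:prefix": [f"{p}*" for p in PREFIXES]}},
        },
        {"Effect": "Allow", "Action": kms_actions, "Resource": key_arn},
    ]
    if write:
        # Writes are limited to your team's responses.
        statements.append({
            "Effect": "Allow",
            "Action": ["s3:PutObject"],
            "Resource": f"{bucket_arn}/review-responses/*",
        })
    return {"Version": "2012-10-17", "Statement": statements}


# Placeholder bucket name and key ARN.
policy = team_policy("example-bucket", "arn:aws:kms:REGION:ACCOUNT_ID:key/KEY_ID", write=True)
print(json.dumps(policy, indent=2))
```

The defaults give read-only access, so only the users who need earlier versions or write responses get those permissions.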

For the review process, see [Review Safety Cases](https://platform.claude.com/docs/en/manage-claude/enterprise-frontier-safeguards/flagged-cases).

## Troubleshooting

<AccordionGroup>
  <Accordion title="The CloudFormation deploy fails">
    If the deploy stops immediately with an error about `Fn::Select`, the stack’s name and `RoleDigest` don’t match. The failed deploy changed nothing, so run the dialog’s command exactly as shown. If you were updating a stack with another name, keep that stack as it is and contact your Anthropic account team.

    To find the reason for any other failure, either run the two read-only commands that the **Create in AWS** step shows below the deploy command, or open the stack’s **Events** tab in the AWS CloudFormation console.

    If the bucket name is taken, delete the failed stack and the storage destination, then connect a new storage destination with another bucket name. If the reason still isn’t clear, send all of the output to your Anthropic account team. Don’t add `--debug` to any command, because debug output can include your AWS session token.
  </Accordion>

  <Accordion title="The Terraform apply fails">
    If the first apply fails partway, run the same apply again to create what’s missing.

    If the apply fails because another AWS account already has a bucket with the name you entered, Terraform creates nothing, and running the apply again doesn’t help. Instead, delete the storage destination, connect a new storage destination with another bucket name, and apply with the commands that the dialog gives you for the new storage destination.

    If your own AWS account has the bucket from an earlier apply, keep the name, and either restore the folder’s state or run `terraform import`.
  </Accordion>

  <Accordion title="Test setup says that Anthropic couldn’t run the test">
    Run the test again in a few minutes. If the test keeps showing this message, tell your Anthropic account team.
  </Accordion>

  <Accordion title="Test setup says that Anthropic could not assume the verify role">
    With this problem, **Test setup** can show several failed checks. The first failed check’s message begins “Anthropic could not assume the verify role”, and the other messages say that a role “must have the setup template’s trust policy”. This can happen even when you created your bucket and the roles exactly as described.

    First, look at the names of your IAM roles. If this bucket has never passed **Test setup** and its roles have fixed names, such as `anthropic-efs-ingest`, your setup comes from an earlier setup file. Anthropic doesn’t accept a new bucket whose roles have fixed names, and changing the roles doesn’t make the test pass. Instead, do the following:

    1. Delete the storage destination.
    2. [Start again with **Connect storage**](https://platform.claude.com/docs/en/manage-claude/enterprise-frontier-safeguards/external-storage#create-the-bucket-and-roles), with a new bucket name, and use the file or the values that the dialog gives you. With Terraform, use a new folder, and don’t apply in the earlier one.
    3. Afterward, if no other bucket uses the earlier roles, you can remove them, as the step **Remove Anthropic’s access** in [Stop using your bucket](https://platform.claude.com/docs/en/manage-claude/enterprise-frontier-safeguards/external-storage-manage#stop-using-your-bucket) describes. Then, you can delete the unused bucket.

    If your roles don’t have fixed names, or this bucket has passed **Test setup** before, work through these checks:

    1. Check that your setup in AWS completed with the file or the values from the dialog. Check that the AWS account ID and the region you entered are the ones you deployed in. To change either, delete the storage destination and connect a new one. A copy of the file from anywhere else can create roles with other names, which the test can’t find. If you used one, delete the storage destination, connect a new one with a new bucket name, and use the file that the dialog gives you.

    2. Check that you ran the dialog’s command exactly as shown, so that the external ID and the role names are right. What to do depends on what you changed:

       * **The organization ID:** Run the dialog’s command again. If Terraform then stops because the organization ID changed, its message says what to add to the command. With CloudFormation, if your stack’s name differs from the one in the dialog’s command, follow the next item instead.

       * **`RoleDigest`, with CloudFormation:** Open the stack whose deploy succeeded in the AWS CloudFormation console. Check **Created time** on its **Stack info** tab and `BucketName` on its **Outputs** tab. What to do depends on what they show:

         * **Created time is when you first deployed for this bucket:** Delete the stack, which leaves its bucket and KMS key behind. Delete that unused bucket, and any failed stack that has the name in the dialog’s command. Then, run the dialog’s command with the dialog’s file.
         * **The stack is older than that, and shows another bucket:** Leave it alone, and run the dialog’s command for this bucket.
         * **The stack is older than that, and shows this bucket:** Your deploy changed another bucket’s stack. Run nothing more, and contact your Anthropic account team at once.

       * **The bucket name:** Tell your Anthropic account team.

    3. If the first two checks find nothing wrong, check whether [an AWS organization policy blocks Anthropic](https://platform.claude.com/docs/en/manage-claude/enterprise-frontier-safeguards/external-storage#if-an-aws-organization-policy-blocks-anthropic). A single policy that refuses Anthropic can cause every failed check. If a policy is the cause, the setup files need no change.

    After a fix, click **Test again**. If you closed the dialog, click **Finish setup** in **Storage destinations**, then click **Test setup**. If the test still fails, tell your Anthropic account team.
  </Accordion>

  <Accordion title="Test setup mentions another organization’s External Storage">
    This section applies when **Test setup** fails with one check whose message begins “Another organization’s External Storage”. The check fails when another Anthropic organization has used part of this setup, or when the bucket name is in use in a different AWS account. The check can also count storage destinations of a deleted organization.

    If another organization has used this AWS account, you can keep the account. First, check that you deployed the file that the dialog gives you for this bucket, then test again.

    If the test still fails, or no other organization has used this AWS account, use a new bucket name, with a key and roles of its own. Start again with **Connect storage**, because **Finish setup** keeps the AWS account and bucket name you entered. If the new bucket fails in the same way, tell your Anthropic account team.
  </Accordion>

  <Accordion title="Anthropic refuses your bucket when you save a workspace">
    The first time you select your bucket for a workspace and save, Anthropic repeats the checks from **Test setup**. If Anthropic refuses your bucket, one of those checks might have failed, for one of two reasons:

    * Something has changed since the test passed: a bucket setting, the bucket’s KMS key, an IAM role, or an AWS organization policy.
    * Another Anthropic organization has used part of this setup or, if your roles have fixed names, this AWS account.

    The Claude Console lists the failed checks in a dialog. Go to the next problem, “Anthropic refuses your bucket under Safety Case and Transcript storage”, if all three of these are true: you selected a bucket under **Safety Case and Transcript storage**, the dialog lists no checks, and the error doesn’t mention Human Review.

    If the only failed check starts with “Another organization’s External Storage”, what to do depends on which setting the error is under:

    * **Safety Case and Transcript storage:** Contact your Anthropic account team.
    * **Sealed Safety Data storage:** Use a new bucket name, with a key and roles of its own. Then, [start again with **Connect storage**](https://platform.claude.com/docs/en/manage-claude/enterprise-frontier-safeguards/external-storage#create-the-bucket-and-roles).

    For any other failed check, fix the cause, then save the workspace again. If you can’t tell the cause, contact your Anthropic account team. If the error is under **Safety Case and Transcript storage**, follow the next problem, “Anthropic refuses your bucket under Safety Case and Transcript storage”.

    If the error says that Enterprise Frontier Safeguards needs Anthropic Human Review off, or that Anthropic doesn’t offer Human Review of data in your own storage, the save changed nothing. Your organization needs Anthropic’s approval to turn off Anthropic Human Review, and your organization’s policy must not require Anthropic Human Review. What to do depends on which requirement isn’t met:

    * **Your organization lacks the approval:** Have an Organization Admin [accept the terms](https://platform.claude.com/docs/en/manage-claude/enterprise-frontier-safeguards/setup-console#get-access). If the terms aren’t offered, ask your Anthropic account team.
    * **The policy requires Anthropic Human Review:** Ask an admin to change the policy. Under that policy, the **Enterprise Frontier Safeguards** card might show **Ineligible**.
    * **Neither applies:** Reload the page and save again. If the error comes back, contact your Anthropic account team.
  </Accordion>

  <Accordion title="Anthropic refuses your bucket under Safety Case and Transcript storage">
    If your bucket’s roles have fixed names, such as `anthropic-efs-ingest`, the bucket can’t receive Transcripts and Safety Cases, and trying again doesn’t help. <Where cloud="aws" label="Claude Platform on AWS">Ask your Anthropic account team before you do anything else.</Where> Don’t use [the setup file](https://platform.claude.com/docs/en/manage-claude/enterprise-frontier-safeguards/external-storage#get-the-setup-file) to update that bucket’s setup.

    To receive Transcripts and Safety Cases, [change to a new bucket](https://platform.claude.com/docs/en/manage-claude/enterprise-frontier-safeguards/external-storage-manage#change-your-bucket) and select it under both **Sealed Safety Data storage** and **Safety Case and Transcript storage** before you save. If the dialog gives you a file with fixed role names, don’t run it, and contact your Anthropic account team.

    If your bucket’s roles don’t have fixed names, fix what the failed checks list, then save the workspace again. If the only failed check starts with “Another organization’s External Storage”, contact your Anthropic account team. Also contact your Anthropic account team if the message says that the bucket can’t store Cases and transcripts, or that storage can’t be attached for transcripts yet.

    If the error says that Anthropic can’t check the bucket’s setup, or only that workspace settings failed to update, check that your bucket is still selected under both storage settings and save again. If the error comes back, contact your Anthropic account team.

    <Where cloud="claude" label="Claude Platform">

    To save only **Sealed Safety Data storage**, select **Not copied to your storage** under **Safety Case and Transcript storage** if the page offers that choice. If it doesn’t, contact your Anthropic account team.

    </Where>
  </Accordion>
</AccordionGroup>
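
For a failed CloudFormation deploy, the following read-only sketch lists the failed entries from the stack’s events. It isn’t one of the commands that the **Create in AWS** step shows. It assumes a boto3 CloudFormation client for the region you deployed in, and the function name is hypothetical.

```python
from typing import List, Tuple


def failed_events(cfn, stack_name: str) -> List[Tuple[str, str, str]]:
    """Hypothetical helper: (resource, status, reason) for each failure, oldest first."""
    paginator = cfn.get_paginator("describe_stack_events")
    events = [
        event
        for page in paginator.paginate(StackName=stack_name)
        for event in page["StackEvents"]
        # Matches statuses such as CREATE_FAILED and UPDATE_FAILED.
        if event.get("ResourceStatus", "").endswith("_FAILED")
    ]
    events.sort(key=lambda event: event["Timestamp"])
    return [
        (e["LogicalResourceId"], e["ResourceStatus"], e.get("ResourceStatusReason", ""))
        for e in events
    ]
```

For example, pass `boto3.client("cloudformation")` as `cfn`, with the stack name from the dialog’s command. The oldest failure is often the cause, and later ones can be cancellations that follow from it.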

## Template reference

Review the CloudFormation template or Terraform file that the **Create in AWS** step gives you before you run it. The file has each role’s full policy, with every action and condition.

To change when Safety Case files and your team’s responses expire, set `ReviewExpiryDays` (in Terraform, `review_expiry_days`), the one value that you can set yourself. It’s the number of days after which those files expire, up to 9,999. The default is 2,555, about 7 years. Read these rules before you change it:

* A summary expires after 28 days, or after the number of days you set if that’s sooner.
* A file expires even if its review isn’t complete, so ask your Anthropic account team before you set a low number.
* A new number also applies to the files already in your bucket, so a lower number can expire older files and remove earlier versions.
* An expired, replaced, or deleted file stays in the bucket as an earlier version for the same number of days again. For a summary, the earlier version stays for at most 3 days. To remove a file immediately, delete all its versions.
* With Terraform, pass `review_expiry_days` on every apply. An apply without it goes back to the default.
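
Because an expired file stays as an earlier version, it can remain in the bucket longer than the number you set. The following sketch estimates the total from the rules above. It counts the full 3 days for a summary’s earlier version, which is the most it stays, and ignores any delay before Amazon S3 applies a lifecycle rule. The function name is hypothetical.

```python
def days_until_removed(review_expiry_days: int = 2555, summary: bool = False) -> int:
    """Hypothetical helper: days as the current version plus days as an earlier version."""
    if review_expiry_days > 9999:
        raise ValueError("ReviewExpiryDays can be up to 9,999")
    if summary:
        current = min(review_expiry_days, 28)
        earlier = 3  # at most 3 days for a summary
    else:
        current = earlier = review_expiry_days
    return current + earlier


print(days_until_removed())              # 5110
print(days_until_removed(summary=True))  # 31
```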

<AccordionGroup>
  <Accordion title="What the roles can do with your bucket’s KMS key">
    Each KMS permission in [the table of roles](https://platform.claude.com/docs/en/manage-claude/enterprise-frontier-safeguards/external-storage#create-the-roles) applies only to the KMS key that the setup file creates for your bucket. `kms:GenerateDataKey` and `kms:Decrypt` also carry the `kms:ViaService` condition for Amazon S3 in your bucket’s region, so a role can encrypt and decrypt with the key only through Amazon S3, not by calling AWS KMS itself.
  </Accordion>

  <Accordion title="What a narrower AWS organization policy exception has to allow">
    A narrower exception has to allow two calls, `sts:AssumeRole` and `sts:SetSourceIdentity`. The calls come from IAM roles in Anthropic’s AWS account whose names start with `anthropic-storage-broker-` or `anthropic-review-broker-`. The calls go only to this setup’s roles, in the AWS account that holds your bucket, and the setup files allow Anthropic’s callers nothing else. Anthropic’s work in Amazon S3 and AWS KMS then runs as this setup’s roles, which are principals in your own AWS account.

    An exception that allows those two calls should be enough, but Anthropic has seen **Test setup** pass only with the account-wide exception. **Test setup** never tries the `review` role, so a passing test doesn’t show that your exception covers `anthropic-review-broker-`.
  </Accordion>
</AccordionGroup>
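
The two notes above can be sketched as policy statements. The first shows the general form of a `kms:ViaService` condition, not the exact statement in the setup file. The second is an untested sketch of a narrower exception. It assumes that a resource control policy denies callers outside your organization, that the broker roles have no IAM path, and that you use the standard `aws` partition. The function names and all IDs are hypothetical placeholders.

```python
import json


def kms_through_s3_only(key_arn: str, region: str) -> dict:
    """Hypothetical helper: allow use of the key only through Amazon S3 in one region."""
    return {
        "Effect": "Allow",
        "Action": ["kms:GenerateDataKey", "kms:Decrypt"],
        "Resource": key_arn,
        "Condition": {"StringEquals": {"kms:ViaService": f"s3.{region}.amazonaws.com"}},
    }


def deny_sts_except_brokers(org_id: str, anthropic_account_id: str) -> dict:
    """Hypothetical helper: deny the two STS calls to outside callers, except the brokers."""
    # Assumption: the broker roles have no IAM path before the role name.
    role_base = f"arn:aws:iam::{anthropic_account_id}:role/"
    return {
        "Effect": "Deny",
        "Principal": "*",
        "Action": ["sts:AssumeRole", "sts:SetSourceIdentity"],
        "Resource": "*",
        # The deny applies only when all three conditions match.
        "Condition": {
            "StringNotEqualsIfExists": {"aws:PrincipalOrgID": org_id},
            "ArnNotLikeIfExists": {
                "aws:PrincipalArn": [
                    role_base + "anthropic-storage-broker-*",
                    role_base + "anthropic-review-broker-*",
                ]
            },
            "BoolIfExists": {"aws:PrincipalIsAWSService": "false"},
        },
    }


# Placeholder IDs.
print(json.dumps(deny_sts_except_brokers("ORG_ID", "ANTHROPIC_ACCOUNT_ID"), indent=2))
```

An explicit deny anywhere wins, so another statement that denies these two calls, for example through `sts:*`, still blocks Anthropic unless it carries the same exception.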

## Next steps

<CardGroup cols={3}>
  <Card title="Manage customer-owned storage" icon="database" href="https://platform.claude.com/docs/en/manage-claude/enterprise-frontier-safeguards/external-storage-manage">
    Check your bucket’s status, fix a bucket that stops working, and change or stop using it.
  </Card>

  <Where cloud="claude" label="Claude Platform">

  <Card title="Set up Enterprise Frontier Safeguards on Claude Platform" icon="settings" href="https://platform.claude.com/docs/en/manage-claude/enterprise-frontier-safeguards/setup-console">
    Select your storage destination for a workspace, then check your setup.
  </Card>

  </Where>

  <Where cloud="aws" label="Claude Platform on AWS">

  <Card title="Set up Enterprise Frontier Safeguards on Claude Platform on AWS" icon="settings" href="https://platform.claude.com/docs/en/manage-claude/enterprise-frontier-safeguards/setup-claude-platform-on-aws">
    Select your storage destination for a workspace, then check your setup.
  </Card>

  </Where>

  <Card title="Use a customer-managed key" icon="lock" href="https://platform.claude.com/docs/en/manage-claude/enterprise-frontier-safeguards/customer-managed-keys">
    Encrypt your data using a key you hold in your own key management service.
  </Card>
</CardGroup>

</Where>

<Where bucket="gcs" label="Google Cloud Storage">

## Set up customer-owned storage on Google Cloud Storage

A bucket in your own cloud account keeps a workspace’s [Sealed Safety Data](https://platform.claude.com/docs/en/manage-claude/enterprise-frontier-safeguards/customer-owned-storage#what-is-stored). <Where method="console" label="Claude Console">To set up the bucket, create it with Terraform and connect it in the Claude Console.</Where> <Where method="api" label="Admin API">To set up the bucket, register it with the Admin API, create it with a Terraform file from the Claude Console, and activate it with the Admin API.</Where> Your team can’t read Sealed Safety Data. Before you start, read [Use your Cloud Storage bucket in a workspace](https://platform.claude.com/docs/en/manage-claude/enterprise-frontier-safeguards/external-storage#gcs-use-your-bucket-in-a-workspace).

Setup has three parts:

1. [Check your Google Cloud organization policies](https://platform.claude.com/docs/en/manage-claude/enterprise-frontier-safeguards/external-storage#check-your-policies).
2. [Create and test the bucket](https://platform.claude.com/docs/en/manage-claude/enterprise-frontier-safeguards/external-storage#gcs-create-the-bucket).
3. [Use your Cloud Storage bucket in a workspace](https://platform.claude.com/docs/en/manage-claude/enterprise-frontier-safeguards/external-storage#gcs-use-your-bucket-in-a-workspace).

## Before you begin

Make sure that you have the following:

* **[Access to Enterprise Frontier Safeguards](https://platform.claude.com/docs/en/manage-claude/enterprise-frontier-safeguards/setup-console).** <Where cloud="claude" label="Claude Platform">If your organization has it, the [Programs](https://platform.claude.com/settings/programs) page in the Claude Console shows it with a **Configure** button.</Where>
* **A way to connect your bucket.** On Claude Platform, check that you can select **Google Cloud Storage** under **Connect storage**. **Connect storage** is on the [Data retention](https://platform.claude.com/data-controls/retention) page in the Claude Console, with **Organization** selected at the top. If you can’t select **Google Cloud Storage**, contact your Anthropic account team before you start part 1.
* **An Organization Admin** in the Claude Console, who gets the setup file and connects your bucket. <Where cloud="gcp" label="Claude Models on Google Cloud (Anthropic managed)">On Claude Models on Google Cloud (Anthropic managed), that’s someone with [`roles/claude.admin`](https://platform.claude.com/docs/en/build-with-claude/claude-models-on-google-cloud/anthropic-managed#using-the-claude-console) on the Google Cloud project whose organization will use this bucket.</Where>
* **A Google Cloud project** where no automation removes custom roles, grants, or buckets.
* **Tools:** [Terraform 1.9 or later](https://developer.hashicorp.com/terraform/install) and the [Google Cloud CLI](https://docs.cloud.google.com/sdk/docs/install-sdk).
* **Roles on the project:** Project Owner or all of `roles/storage.admin`, `roles/cloudkms.admin`, `roles/iam.roleAdmin`, and `roles/serviceusage.serviceUsageAdmin`.
* **A role for policy changes:** `roles/orgpolicy.policyAdmin` on the Google Cloud organization. Project Owner doesn’t include it.
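
You can check the Terraform version and the project roles before you start. The following is a minimal sketch that takes the output of `terraform version -json` and `gcloud projects get-iam-policy PROJECT_ID --format=json`. It counts only roles granted directly to the member on the project, so it misses grants through groups or inherited from a folder or organization, and it ignores IAM conditions. The function names and the sample member are hypothetical.

```python
import json
from typing import List

REQUIRED_ROLES = {
    "roles/storage.admin",
    "roles/cloudkms.admin",
    "roles/iam.roleAdmin",
    "roles/serviceusage.serviceUsageAdmin",
}


def terraform_ok(version_json: str) -> bool:
    """Hypothetical helper: True for Terraform 1.9 or later."""
    version = json.loads(version_json)["terraform_version"]
    major, minor = (int(part) for part in version.split(".")[:2])
    return (major, minor) >= (1, 9)


def missing_project_roles(policy_json: str, member: str) -> List[str]:
    """Hypothetical helper. Assumption: only direct grants on the project count."""
    bindings = json.loads(policy_json).get("bindings", [])
    granted = {b["role"] for b in bindings if member in b.get("members", [])}
    if "roles/owner" in granted:  # Project Owner stands in for all four roles
        return []
    return sorted(REQUIRED_ROLES - granted)


# Placeholder policy with one direct grant.
sample = json.dumps({"bindings": [
    {"role": "roles/storage.admin", "members": ["user:admin@example.com"]},
]})
print(missing_project_roles(sample, "user:admin@example.com"))
```

`roles/orgpolicy.policyAdmin` is granted on the organization, so check it in the organization’s IAM policy instead.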

<Where method="api" label="Admin API">

### Authenticate your requests

<Tabs>
  <Tab title="cURL">
    Every request on this page sends `anthropic-version: 2026-10-21` and `anthropic-beta: efs-2026-10-01`.

    Use an [access token with the `org:admin` scope](https://platform.claude.com/docs/en/manage-claude/admin-api-keys#get-a-token-with-the-org-admin-scope) for every request on this page. The account that it belongs to must have the admin role.

    The examples read an access token from `$ANTHROPIC_AUTH_TOKEN` and send it in the `authorization: Bearer` header. The token is short-lived: if a request returns a 401 error, get a new one.
  </Tab>

  <Tab title="CLI">
    Use an [access token with the `org:admin` scope](https://platform.claude.com/docs/en/manage-claude/admin-api-keys#get-a-token-with-the-org-admin-scope) for every request on this page. The account that it belongs to must have the admin role.

    Set `ANTHROPIC_AUTH_TOKEN` to the token, and unset `ANTHROPIC_API_KEY`. When both are set, the `ant` CLI sends the API key. The token is short-lived: if a request returns a 401 error, get a new one.

    The CLI sends your credential and the `anthropic-version` header for you. On the External Storage requests, it also sends `anthropic-beta: efs-2026-10-01`. On workspace requests that set `inference_data_privacy`, it doesn’t, so pass `efs-2026-10-01` with `--beta` yourself, as the attach and detach examples show.

    When the API refuses a request, the CLI prints the whole response body. Look there for `error.details.error_code`.
  </Tab>

  <Tab title="Python">
    Use an [access token with the `org:admin` scope](https://platform.claude.com/docs/en/manage-claude/admin-api-keys#get-a-token-with-the-org-admin-scope) for every request on this page. The account that it belongs to must have the admin role.

    Set `ANTHROPIC_AUTH_TOKEN` to the token, and unset `ANTHROPIC_API_KEY`. When both are set, the SDK sends the API key. The token is short-lived: if a request returns a 401 error, get a new one.

    The SDK sends your credential and the `anthropic-version` header for you. On the External Storage requests, it also sends `anthropic-beta: efs-2026-10-01`. On workspace requests that set `inference_data_privacy`, it doesn’t, so pass `efs-2026-10-01` to the SDK yourself, as the attach and detach examples show.

    When the API refuses a request, the SDK call fails with an error whose text holds the whole response body. Look there for `error.details.error_code`.
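
The following is a minimal sketch of both checks: one confirms that the SDK will send the token, and the other reads the error code from a parsed response body. Both function names and the sample body are hypothetical.

```python
import os
from typing import Mapping, Optional


def check_credentials(env: Mapping[str, str] = os.environ) -> None:
    """Hypothetical helper: fail early if the SDK wouldn't send the access token."""
    if not env.get("ANTHROPIC_AUTH_TOKEN"):
        raise RuntimeError("Set ANTHROPIC_AUTH_TOKEN")
    if "ANTHROPIC_API_KEY" in env:
        # When both are set, the SDK sends the API key.
        raise RuntimeError("Unset ANTHROPIC_API_KEY")


def error_code(body: object) -> Optional[str]:
    """Hypothetical helper: return error.details.error_code, or None if it's absent."""
    node = body
    for key in ("error", "details", "error_code"):
        if not isinstance(node, dict):
            return None
        node = node.get(key)
    return node if isinstance(node, str) else None


# Placeholder body that contains only the fields this helper reads.
print(error_code({"error": {"details": {"error_code": "grant_required"}}}))  # grant_required
```

For example, catch `anthropic.APIStatusError` and pass its `body` to `error_code`, assuming that `body` holds the parsed response in your SDK version.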
  </Tab>

  <Tab title="TypeScript">
    Use an [access token with the `org:admin` scope](https://platform.claude.com/docs/en/manage-claude/admin-api-keys#get-a-token-with-the-org-admin-scope) for every request on this page. The account that it belongs to must have the admin role.

    Set `ANTHROPIC_AUTH_TOKEN` to the token, and unset `ANTHROPIC_API_KEY`. When both are set, the SDK sends the API key. The token is short-lived: if a request returns a 401 error, get a new one.

    The SDK sends your credential and the `anthropic-version` header for you. On the External Storage requests, it also sends `anthropic-beta: efs-2026-10-01`. On workspace requests that set `inference_data_privacy`, it doesn’t, so pass `efs-2026-10-01` to the SDK yourself, as the attach and detach examples show.

    When the API refuses a request, the SDK call fails with an error whose text holds the whole response body. Look there for `error.details.error_code`.
  </Tab>

  <Tab title="C#">
    Use an [access token with the `org:admin` scope](https://platform.claude.com/docs/en/manage-claude/admin-api-keys#get-a-token-with-the-org-admin-scope) for every request on this page. The account that it belongs to must have the admin role.

    Set `ANTHROPIC_AUTH_TOKEN` to the token, and unset `ANTHROPIC_API_KEY`. When both are set, the SDK sends the API key. The token is short-lived: if a request returns a 401 error, get a new one.

    The SDK sends your credential and the `anthropic-version` header for you. On the External Storage requests, it also sends `anthropic-beta: efs-2026-10-01`. On workspace requests that set `inference_data_privacy`, it doesn’t, so pass `efs-2026-10-01` to the SDK yourself, as the attach and detach examples show.

    When the API refuses a request, the SDK call fails with an error whose text holds the whole response body. Look there for `error.details.error_code`.
  </Tab>

  <Tab title="Go">
    Use an [access token with the `org:admin` scope](https://platform.claude.com/docs/en/manage-claude/admin-api-keys#get-a-token-with-the-org-admin-scope) for every request on this page. The account that it belongs to must have the admin role.

    Set `ANTHROPIC_AUTH_TOKEN` to the token, and unset `ANTHROPIC_API_KEY`. When both are set, the SDK sends the API key. The token is short-lived: if a request returns a 401 error, get a new one.

    The SDK sends your credential and the `anthropic-version` header for you. On the External Storage requests, it also sends `anthropic-beta: efs-2026-10-01`. On workspace requests that set `inference_data_privacy`, it doesn’t, so pass `efs-2026-10-01` to the SDK yourself, as the attach and detach examples show.

    When the API refuses a request, the SDK call fails with an error whose text holds the whole response body. Look there for `error.details.error_code`.
  </Tab>

  <Tab title="Java">
    Use an [access token with the `org:admin` scope](https://platform.claude.com/docs/en/manage-claude/admin-api-keys#get-a-token-with-the-org-admin-scope) for every request on this page. The account that it belongs to must have the admin role.

    Set `ANTHROPIC_AUTH_TOKEN` to the token, and unset `ANTHROPIC_API_KEY`. When both are set, the SDK sends the API key. The token is short-lived: if a request returns a 401 error, get a new one.

    The SDK sends your credential and the `anthropic-version` header for you. On the External Storage requests, it also sends `anthropic-beta: efs-2026-10-01`. On workspace requests that set `inference_data_privacy`, it doesn’t, so pass `efs-2026-10-01` to the SDK yourself, as the attach and detach examples show.

    When the API refuses a request, the SDK call fails with an error whose text holds the whole response body. Look there for `error.details.error_code`.
  </Tab>

  <Tab title="PHP">
    Use an [access token with the `org:admin` scope](https://platform.claude.com/docs/en/manage-claude/admin-api-keys#get-a-token-with-the-org-admin-scope) for every request on this page. The account that it belongs to must have the admin role.

    Set `ANTHROPIC_AUTH_TOKEN` to the token, and unset `ANTHROPIC_API_KEY`. When both are set, the SDK sends the API key. The token is short-lived: if a request returns a 401 error, get a new one.

    The SDK sends your credential and the `anthropic-version` header for you. On the External Storage requests, it also sends `anthropic-beta: efs-2026-10-01`. On workspace requests that set `inference_data_privacy`, it doesn’t, so pass `efs-2026-10-01` to the SDK yourself, as the attach and detach examples show.

    When the API refuses a request, the SDK call fails with an error whose text holds the whole response body. Look there for `error.details.error_code`.
  </Tab>

  <Tab title="Ruby">
    Use an [access token with the `org:admin` scope](https://platform.claude.com/docs/en/manage-claude/admin-api-keys#get-a-token-with-the-org-admin-scope) for every request on this page. The account that it belongs to must have the admin role.

    Set `ANTHROPIC_AUTH_TOKEN` to the token, and unset `ANTHROPIC_API_KEY`. When both are set, the SDK sends the API key. The token is short-lived: if a request returns a 401 error, get a new one.

    The SDK sends your credential and the `anthropic-version` header for you. On the External Storage requests, it also sends `anthropic-beta: efs-2026-10-01`. On workspace requests that set `inference_data_privacy`, it doesn’t, so pass `efs-2026-10-01` to the SDK yourself, as the attach and detach examples show.

    When the API refuses a request, the SDK call fails with an error whose text holds the whole response body. Look there for `error.details.error_code`.
  </Tab>

  <Tab title="Rust">
    Turn on the SDK’s Admin API methods with `cargo add anthropic --features admin`.

    Use an [access token with the `org:admin` scope](https://platform.claude.com/docs/en/manage-claude/admin-api-keys#get-a-token-with-the-org-admin-scope) for every request on this page. The account that it belongs to must have the admin role.

    Set `ANTHROPIC_AUTH_TOKEN` to the token, and unset `ANTHROPIC_API_KEY`. When both are set, the SDK sends the API key. The token is short-lived: if a request returns a 401 error, get a new one.

    The SDK sends your credential and the `anthropic-version` header for you. On the External Storage requests, it also sends `anthropic-beta: efs-2026-10-01`. On workspace requests that set `inference_data_privacy`, it doesn’t, so pass `efs-2026-10-01` to the SDK yourself, as the attach and detach examples show.

    When the API refuses a request, the SDK call fails with an API error. In Rust, the error’s text doesn’t hold the response body, so call `error_code()` on the API error instead of looking for `error.details.error_code` in the text. [Catch errors by kind](https://platform.claude.com/docs/en/api/handle-errors#catch-errors-by-kind) shows how.
  </Tab>
</Tabs>
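
As a minimal sketch of reading the error code, the following Python function assumes that you already have the response body as JSON text. The name `error_code_of` and the sample body are hypothetical; only the `error.details.error_code` path comes from this page.

```python
import json
from typing import Optional


def error_code_of(body_text: str) -> Optional[str]:
    """Hypothetical helper: return error.details.error_code, or None if it's absent."""
    try:
        value = json.loads(body_text)
    except json.JSONDecodeError:
        return None  # The text isn't a JSON body.

    # Walk down one key at a time, because some errors have no details.
    for key in ("error", "details", "error_code"):
        if not isinstance(value, dict):
            return None
        value = value.get(key)
    return value


# Hypothetical sample body, trimmed to the fields this helper reads.
sample = '{"error": {"details": {"error_code": "grant_required"}}}'
print(error_code_of(sample))  # grant_required
```

Returning `None` instead of raising keeps errors without a code easy to tell apart from errors with one.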

</Where>

## 1. Check your Google Cloud organization policies

In this step, you make sure that your Google Cloud organization’s policies let the Terraform setup file create its resources and give Anthropic access to your bucket.

### Allow the accounts

If domain-restricted sharing is on, allow the following accounts so that the setup file can grant access to Anthropic. Domain-restricted sharing allows IAM grants only to your organization’s members, and it’s on by default in Google Cloud organizations created on or after May 3, 2024. If you don’t allow the accounts, the apply stops with an error such as “One or more users named in the policy do not belong to a permitted customer.”

The first seven accounts are Anthropic’s. The last is your project’s own Cloud Storage service agent, which uses the bucket’s key:

* `anthropic-efs-ingest@anthropic-storage-us.iam.gserviceaccount.com`
* `anthropic-efs-read@anthropic-storage-us.iam.gserviceaccount.com`
* `anthropic-efs-maintenance@anthropic-storage-us.iam.gserviceaccount.com`
* `anthropic-efs-media-erasure@anthropic-storage-us.iam.gserviceaccount.com`
* `anthropic-efs-verify@anthropic-storage-us.iam.gserviceaccount.com`
* `anthropic-efs-transcripts@anthropic-storage-us.iam.gserviceaccount.com`
* `anthropic-efs-review@anthropic-storage-us.iam.gserviceaccount.com`
* `service-123456789012@gs-project-accounts.iam.gserviceaccount.com`, with your project’s number

In a policy, write `serviceAccount:` before each address. Change each constraint that applies to this project:

* **`constraints/iam.managed.allowedPolicyMembers`** lists single accounts. Add them all.

* **`constraints/iam.allowedPolicyMemberDomains`** lists whole organizations only. Choose one of these options:

  * On this project, enforce `constraints/iam.managed.allowedPolicyMembers` with your own organization and these accounts, then override `constraints/iam.allowedPolicyMemberDomains`.
  * Take the constraint off this project, apply the setup file, and put the constraint back ([forcing account access](https://docs.cloud.google.com/organization-policy/restrict-domains#forcing_access)). Repeat these steps for any later apply that adds or replaces a grant.

Allow up to 15 minutes for a policy change to take effect.
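
To avoid typos in the member list, a short script can print each account in the form that a policy expects. This is a minimal sketch: the function `policy_members` is hypothetical, and it only prints the values. It doesn’t write or change a policy.

```python
ANTHROPIC_DOMAIN = "anthropic-storage-us.iam.gserviceaccount.com"
ANTHROPIC_ACCOUNTS = (
    "ingest",
    "read",
    "maintenance",
    "media-erasure",
    "verify",
    "transcripts",
    "review",
)


def policy_members(project_number: str) -> list:
    """Hypothetical helper: list every account to allow, with its policy prefix."""
    if not project_number.isdigit():
        raise ValueError("Use the project number, not the project ID.")

    addresses = [f"anthropic-efs-{name}@{ANTHROPIC_DOMAIN}" for name in ANTHROPIC_ACCOUNTS]
    # Your project's own Cloud Storage service agent comes last.
    addresses.append(f"service-{project_number}@gs-project-accounts.iam.gserviceaccount.com")
    return [f"serviceAccount:{address}" for address in addresses]


# Replace the example number with your project's number.
for member in policy_members("123456789012"):
    print(member)
```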

### Check your other policies

Check that your organization’s other policies give the setup what it needs:

| Policy | What the setup needs |
| ----- | ----- |
| `constraints/cloudkms.allowedProtectionLevels` | Allows `HSM` |
| `constraints/gcp.resourceLocations` | Allows your bucket’s [region](https://platform.claude.com/docs/en/manage-claude/enterprise-frontier-safeguards/external-storage#supported-regions) |
| `constraints/storage.softDeletePolicySeconds` | Allows `0` seconds (soft delete off) |
| `constraints/gcp.restrictCmekCryptoKeyProjects` | Allows this project |
| `constraints/storage.retentionPolicySeconds` | Doesn’t apply to this project |
| VPC Service Controls perimeter | An ingress rule admits Anthropic’s accounts, from any source, to `storage.googleapis.com` |
| IP filtering or an IAM deny policy | Doesn’t block Anthropic’s accounts |
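
One way to review the five constraints in the table is to read each effective policy with `gcloud org-policies describe`. The following sketch only prints those read-only commands. It assumes that you can view organization policies on the project; `describe_commands` is a hypothetical name, and the project ID is this page’s example.

```python
import shlex

# The constraints from the table, without the "constraints/" prefix.
CONSTRAINTS = (
    "cloudkms.allowedProtectionLevels",
    "gcp.resourceLocations",
    "storage.softDeletePolicySeconds",
    "gcp.restrictCmekCryptoKeyProjects",
    "storage.retentionPolicySeconds",
)


def describe_commands(project_id: str) -> list:
    """Hypothetical helper: build one read-only gcloud command per constraint."""
    commands = []
    for name in CONSTRAINTS:
        # --effective includes policies inherited from folders and the organization.
        args = ["gcloud", "org-policies", "describe", name, f"--project={project_id}", "--effective"]
        commands.append(shlex.join(args))
    return commands


for command in describe_commands("acme-claude-storage"):
    print(command)
```

These commands don’t cover VPC Service Controls, IP filtering, or IAM deny policies, so check those separately.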

## 2. Create and test the bucket

In this step, you <Where method="console" label="Claude Console">download a Terraform file from the Claude Console, apply it, and test the result.</Where> <Where method="api" label="Admin API">register your bucket with the Admin API, download a Terraform file from the Claude Console, apply it, and activate your bucket with the Admin API.</Where> The file creates the bucket, an `HSM` Cloud KMS key that encrypts it, custom roles, and grants to Anthropic’s accounts. It also prepares the bucket to hold Transcripts and Safety Cases.

The bucket’s own lifecycle rules delete each object of Sealed Safety Data after it’s 28 days old and permanently remove it at least a day later.
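
As a rough worked example of that timeline, the following sketch computes the earliest time for each stage. It assumes that age counts from the object’s creation time, and the creation time and the function name are hypothetical.

```python
from datetime import datetime, timedelta, timezone


def earliest_lifecycle_times(created: datetime) -> tuple:
    """Hypothetical helper: return the earliest delete and permanent removal times."""
    deleted = created + timedelta(days=28)  # Assumption: age counts from creation.
    removed = deleted + timedelta(days=1)  # At least a day after the delete.
    return deleted, removed


created_at = datetime(2026, 10, 8, 17, 0, tzinfo=timezone.utc)  # Hypothetical object.
deleted_at, removed_at = earliest_lifecycle_times(created_at)
print(deleted_at.isoformat())  # 2026-11-05T17:00:00+00:00
print(removed_at.isoformat())  # 2026-11-06T17:00:00+00:00
```

Treat both results as lower bounds, because Cloud Storage runs lifecycle actions asynchronously.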

<Warning>
  Anyone with the Viewer role on the project can download the objects in all its buckets, including any Transcripts and Safety Case files. Those files aren’t sealed, so anyone who downloads them can read them. Anyone with the Editor or Owner role can also change or delete the objects. Use one project for more than one Anthropic organization only if you accept that access.
</Warning>

<Where method="console" label="Claude Console">

1. On the [Data retention](https://platform.claude.com/data-controls/retention) page in the Claude Console, select **Organization** at the top and click **Connect storage**. Make sure that you’re in the Anthropic organization whose workspaces will use this bucket.

   * **On Claude Models on Google Cloud (Anthropic managed):** The dialog doesn’t ask for a provider, and it fills in the number of the project whose organization will use this bucket. If it asks for a provider or doesn’t fill in that number, you’re in the wrong organization. Open the Claude Console from that project.
   * **On Claude Platform:** Select **Google Cloud Storage**.
   * If **Connect storage** is missing or unavailable, or **Google Cloud Storage** shows **Not available yet**, contact your Anthropic account team.

2. Enter your project’s number, or check it if the dialog has filled it in. Then, enter a new bucket name that’s unlikely to be in use. Under **Google Cloud region**, keep `us-east5` or select [another region](https://platform.claude.com/docs/en/manage-claude/enterprise-frontier-safeguards/external-storage#supported-regions). After you click **Continue**, you can change these three values only by [deleting the storage destination](https://platform.claude.com/docs/en/manage-claude/enterprise-frontier-safeguards/external-storage#delete-a-storage-destination) and connecting it again.

3. Select **Terraform**, enter your project’s ID, and download `customer-bucket-setup-gcs.tf` to an empty folder.

4. In that folder, run the following commands. The dialog shows the two `terraform` commands with your own values.

</Where>

<Where method="api" label="Admin API">

### Register your bucket

Tell Anthropic which bucket you plan to use, so that the Claude Console can fill in your Terraform commands. Registering creates an External Storage, which is Anthropic’s record of your bucket. It creates nothing in Google Cloud. The Claude Console calls this record a storage destination.

<CodeGroup>
  ```bash cURL
  curl https://api.anthropic.com/v1/organizations/external_storage \
    -H "authorization: Bearer $ANTHROPIC_AUTH_TOKEN" \
    -H "anthropic-version: 2026-10-21" \
    -H "anthropic-beta: efs-2026-10-01" \
    -H "content-type: application/json" \
    -d '{
      "display_name": "Claude retention",
      "provider_config": {
        "type": "gcp",
        "project_number": "123456789012",
        "bucket_name": "acme-claude-retention",
        "region": "us-east5"
      }
    }'
  ```

  ```bash CLI
  ant beta:organization:external-storage create \
    --display-name "Claude retention" \
    --provider-config '{type: gcp, project_number: "123456789012", bucket_name: acme-claude-retention, region: us-east5}'
  ```

  ```python Python
  import anthropic

  client = anthropic.Anthropic()

  storage = client.beta.organization.external_storage.create(
      display_name="Claude retention",
      provider_config={
          "type": "gcp",
          "project_number": "123456789012",
          "bucket_name": "acme-claude-retention",
          "region": "us-east5",
      },
  )

  print(f"id: {storage.id}")
  print(f"status: {storage.status.type}")
  ```

  ```typescript TypeScript
  import Anthropic from "@anthropic-ai/sdk";

  const client = new Anthropic();

  const storage = await client.beta.organization.externalStorage.create({
    display_name: "Claude retention",
    provider_config: {
      type: "gcp",
      project_number: "123456789012",
      bucket_name: "acme-claude-retention",
      region: "us-east5"
    }
  });

  console.log(`id: ${storage.id}`);
  console.log(`status: ${storage.status.type}`);
  ```

  ```csharp C#
  using Anthropic;
  using Anthropic.Models.Beta.Organization.ExternalStorage;

  AnthropicClient client = new();

  var storage = await client.Beta.Organization.ExternalStorage.Create(new()
  {
      DisplayName = "Claude retention",
      ProviderConfig = new BetaGcpExternalStorageConfigParam
      {
          ProjectNumber = "123456789012",
          BucketName = "acme-claude-retention",
          Region = "us-east5",
      },
  });

  Console.WriteLine($"id: {storage.ID}");
  Console.WriteLine($"status: {storage.Status.Type.Raw()}");
  ```

  ```go Go
  package main

  import (
  	"context"
  	"fmt"
  	"log"

  	"github.com/anthropics/anthropic-sdk-go/v2"
  )

  func main() {
  	client := anthropic.NewClient()

  	storage, err := client.Beta.Organization.ExternalStorage.New(
  		context.Background(),
  		anthropic.BetaOrganizationExternalStorageNewParams{
  			DisplayName: anthropic.String("Claude retention"),
  			ProviderConfig: anthropic.BetaOrganizationExternalStorageNewParamsProviderConfigUnion{
  				OfGCP: &anthropic.BetaGCPExternalStorageConfigParam{
  					ProjectNumber: "123456789012",
  					BucketName:    "acme-claude-retention",
  					Region:        "us-east5",
  				},
  			},
  		},
  	)
  	if err != nil {
  		log.Fatal(err)
  	}

  	fmt.Printf("id: %s\n", storage.ID)
  	fmt.Printf("status: %s\n", storage.Status.Type)
  }
  ```

  ```java Java
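  import com.anthropic.client.AnthropicClient;
  import com.anthropic.client.okhttp.AnthropicOkHttpClient;
  import com.anthropic.models.beta.organization.externalstorage.BetaGcpExternalStorageConfigParam;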
  import com.anthropic.models.beta.organization.externalstorage.ExternalStorageCreateParams;

  void main() {
      AnthropicClient client = AnthropicOkHttpClient.fromEnv();

      var params = ExternalStorageCreateParams.builder()
          .displayName("Claude retention")
          .providerConfig(BetaGcpExternalStorageConfigParam.builder()
              .projectNumber("123456789012")
              .bucketName("acme-claude-retention")
              .region("us-east5")
              .build())
          .build();
      var storage = client.beta().organization().externalStorage().create(params);

      IO.println("id: " + storage.id());
      IO.println("status: " + storage.status().type());
  }
  ```

  ```php PHP
  <?php

  require_once __DIR__ . '/vendor/autoload.php';

  use Anthropic\Client;

  $client = new Client();

  $storage = $client->beta->organization->externalStorage->create(
      displayName: 'Claude retention',
      providerConfig: [
          'type' => 'gcp',
          'projectNumber' => '123456789012',
          'bucketName' => 'acme-claude-retention',
          'region' => 'us-east5',
      ],
  );

  echo "id: {$storage->id}\n";
  echo "status: {$storage->status->type}\n";
  ```

  ```ruby Ruby
  require "anthropic"

  client = Anthropic::Client.new

  storage = client.beta.organization.external_storage.create(
    display_name: "Claude retention",
    provider_config: {
      type: :gcp,
      project_number: "123456789012",
      bucket_name: "acme-claude-retention",
      region: "us-east5"
    }
  )

  puts "id: #{storage.id}"
  puts "status: #{storage.status.type}"
  ```

  ```rust Rust
  use anthropic::{
      Client,
      types::beta::organization::external_storage::{
          BetaGcpExternalStorageConfigParam, ExternalStorageCreateParams,
      },
  };

  #[tokio::main]
  async fn main() -> anthropic::Result<()> {
      let client = Client::from_env()?;

      let config = BetaGcpExternalStorageConfigParam::builder()
          .project_number("123456789012")
          .bucket_name("acme-claude-retention")
          .region("us-east5")
          .build();
      let params = ExternalStorageCreateParams::new(config).display_name("Claude retention");
      let external_storage = client.beta().organization().external_storage();
      let storage = external_storage.create(params).await?;

      println!("id: {}", storage.id);
      println!("status: {}", storage.status.kind());
      Ok(())
  }
  ```
</CodeGroup>

Set these fields in `provider_config`:

* `type`: `gcp`.
* `project_number`: your Google Cloud project’s number, as a string. Anthropic refuses a project ID.
* `bucket_name`: a new name, because the Terraform file creates your bucket. Use 3 to 63 lowercase letters, digits, and hyphens, starting and ending with a letter or digit. The name can’t start with `goog` or contain `google`.
* `region`: a single [supported region](https://platform.claude.com/docs/en/manage-claude/enterprise-frontier-safeguards/external-storage#supported-regions), not a dual-region or multi-region. **Connect storage** in the Claude Console lists them.
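
You can check a bucket name against these rules before you register it. The following minimal sketch encodes only the rules listed above, and `is_valid_bucket_name` is a hypothetical name.

```python
import re

# 3 to 63 characters: a letter or digit at each end, with hyphens allowed in between.
NAME_PATTERN = re.compile(r"[a-z0-9][a-z0-9-]{1,61}[a-z0-9]")


def is_valid_bucket_name(name: str) -> bool:
    """Hypothetical helper: apply the bucket_name rules from this page."""
    if not NAME_PATTERN.fullmatch(name):
        return False
    return not name.startswith("goog") and "google" not in name


print(is_valid_bucket_name("acme-claude-retention"))  # True
print(is_valid_bucket_name("acme-google-data"))  # False
```

A passing name can still be refused, for example if another bucket already uses it.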

The response has the `id` that later steps use:

```json
{
  "type": "external_storage",
  "id": "estrg_01SDCCSbTxrXDpWc1phhtcfK",
  "display_name": "Claude retention",
  "user_profile_id": null,
  "provider_config": {
    "type": "gcp",
    "project_number": "123456789012",
    "bucket_name": "acme-claude-retention",
    "region": "us-east5"
  },
  "status": {
    "type": "pending_configuration"
  },
  "setup_template_version": null,
  "created_at": "2026-10-08T17:00:00Z",
  "updated_at": "2026-10-08T17:00:00Z"
}
```

To change a field in `provider_config` before any workspace uses your bucket, [delete the External Storage](https://platform.claude.com/docs/en/manage-claude/enterprise-frontier-safeguards/external-storage#delete-a-storage-destination) and register your bucket again.

If the request fails, check `error.details.error_code`:

| Error code | What it means and what to do |
| ----- | ----- |
| `provider_not_allowed` | Customer-owned storage on Google Cloud Storage isn’t available for your organization. Contact your Anthropic account team. |
| `grant_required` | Anthropic hasn’t approved your organization to use customer-owned storage. [Troubleshooting for the Admin API](https://platform.claude.com/docs/en/manage-claude/enterprise-frontier-safeguards/external-storage-manage#api-troubleshooting) says what to check before you contact your Anthropic account team. |
| `organization_not_eligible` | Anthropic doesn’t offer customer-owned storage to your organization. The `message` says why, or asks you to contact your Anthropic account team. |
| `unsupported_region` | Use `us-east5` or another region from **Connect storage**. |
| `storage_already_registered` | Your organization already registered this bucket. Find its External Storage with `GET /v1/organizations/external_storage`, and use that `id`. |
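
For `storage_already_registered`, the lookup might look like the following sketch. It assumes that each record in the list response has the same shape as the registration response above. Fetching the list and handling any pagination are left out, and `find_storage_id` is a hypothetical name.

```python
from typing import Optional


def find_storage_id(records: list, bucket_name: str) -> Optional[str]:
    """Hypothetical helper: return the id of the record for this Cloud Storage bucket."""
    for record in records:
        config = record.get("provider_config", {})
        if config.get("type") == "gcp" and config.get("bucket_name") == bucket_name:
            return record["id"]
    return None


# Assumption: list records match the registration response, trimmed here.
records = [
    {
        "id": "estrg_01SDCCSbTxrXDpWc1phhtcfK",
        "provider_config": {"type": "gcp", "bucket_name": "acme-claude-retention"},
    }
]
print(find_storage_id(records, "acme-claude-retention"))  # estrg_01SDCCSbTxrXDpWc1phhtcfK
```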

### Get the Terraform file

1. On the [Data retention](https://platform.claude.com/data-controls/retention) page in the Claude Console, select **Organization** at the top. Make sure that you’re in the Anthropic organization that registered your bucket.
2. Click **Finish setup** beside the bucket you registered.
3. Select **Terraform**, enter your project’s ID, and download `customer-bucket-setup-gcs.tf` to an empty folder.
4. In that folder, run the following commands. The dialog shows the two `terraform` commands with your own values.

</Where>

```bash
gcloud auth login
gcloud auth application-default login
gcloud services enable storage.googleapis.com --project acme-claude-storage
gcloud services enable cloudkms.googleapis.com --project acme-claude-storage
gcloud services enable iam.googleapis.com --project acme-claude-storage

terraform init
terraform apply \
  -var "project_id=acme-claude-storage" \
  -var "project_number=123456789012" \
  -var "organization_id=8a3f2c1e-5b7d-4e9a-a1c6-2f4e8d0b7c35" \
  -var "bucket_name=acme-claude-retention" \
  -var "region=us-east5"
```

On your first apply, at `Enter a value:`, answer `yes` only if the plan shows `Plan: 42 to add, 0 to change, 0 to destroy.` If it doesn’t, answer `no`, download the file again over the old one, and run both `terraform` commands again. If the plan still differs, contact your Anthropic account team.
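
That rule can be sketched as a small check on the plan’s summary line. The sketch assumes plain text without color codes, such as output from Terraform’s `-no-color` option, and `first_apply_answer` is a hypothetical name.

```python
import re

EXPECTED_COUNTS = (42, 0, 0)  # To add, to change, to destroy.
PLAN_LINE = re.compile(r"Plan: (\d+) to add, (\d+) to change, (\d+) to destroy\.")


def first_apply_answer(plan_output: str) -> str:
    """Hypothetical helper: return "yes" only for the expected first-apply plan."""
    match = PLAN_LINE.search(plan_output)
    if match is None:
        return "no"  # No recognizable summary line, so don't apply.
    counts = tuple(int(group) for group in match.groups())
    return "yes" if counts == EXPECTED_COUNTS else "no"


print(first_apply_answer("Plan: 42 to add, 0 to change, 0 to destroy."))  # yes
print(first_apply_answer("Plan: 41 to add, 1 to change, 0 to destroy."))  # no
```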

Keep the whole folder and the apply command, because later applies must run from the same folder with the same values. The Claude Console doesn’t show the command again once <Where method="console" label="Claude Console">the test passes</Where> <Where method="api" label="Admin API">your bucket is activated</Where>.
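
One way to keep the command is to record its values once and rebuild the command from them. This minimal sketch uses the example values from this page; `apply_command` is a hypothetical name.

```python
import shlex

# Replace these example values with the ones from your first apply.
VALUES = {
    "project_id": "acme-claude-storage",
    "project_number": "123456789012",
    "organization_id": "8a3f2c1e-5b7d-4e9a-a1c6-2f4e8d0b7c35",
    "bucket_name": "acme-claude-retention",
    "region": "us-east5",
}


def apply_command(values: dict) -> str:
    """Hypothetical helper: rebuild the apply command as one shell-safe line."""
    args = ["terraform", "apply"]
    for name, value in values.items():
        args += ["-var", f"{name}={value}"]
    return shlex.join(args)


print(apply_command(VALUES))
```

Store the script, or its output, with the folder so that both stay together.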

<Where method="console" label="Claude Console">

After the apply, wait 10 minutes for the grants to take effect, then click **Test setup** and wait for **Ready**.

</Where>

<Where method="api" label="Admin API">

After the apply, wait 10 minutes for the grants to take effect, then [activate your bucket](https://platform.claude.com/docs/en/manage-claude/enterprise-frontier-safeguards/external-storage#gcs-api-activate).

</Where>

<Warning title="Leave what the file created as it is">
  If you change what the file created, you can lose data or end Anthropic’s access to your bucket.
</Warning>

In particular, don’t:

* Add a lifecycle rule that deletes objects.
* Turn off versioning.
* Change or remove the file’s rules, roles, grants, or labels.
* Turn on soft delete, a retention policy, object retention, a default hold, or Requester Pays.
* Change the bucket’s default key.
* Disable or destroy the key or its versions, or remove its grant to Cloud Storage. Objects would become unreadable.
* Change, move, delete, or add objects in the folder named after your Anthropic organization ID. The exception is your team’s [response files](https://platform.claude.com/docs/en/manage-claude/enterprise-frontier-safeguards/safety-case-files#response-file), which go under `review-responses/` in that folder.
* Remove `prevent_destroy` from the file.
* Run `terraform taint` or `terraform apply -replace=...` on a grant.
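
To spot some of these changes, you could run a read-only check on the bucket’s metadata. The following sketch assumes metadata in the Cloud Storage JSON API bucket format and reads “default hold” as the default event-based hold. The function name and the key name are hypothetical, and the check doesn’t cover lifecycle rules, grants, labels, objects, or the key’s own state.

```python
def setting_problems(bucket: dict, expected_key: str) -> list:
    """Hypothetical helper: list bucket settings that the setup says not to change."""
    problems = []
    if not bucket.get("versioning", {}).get("enabled"):
        problems.append("versioning is off")
    # The API can return this 64-bit value as a string, so convert it first.
    if int(bucket.get("softDeletePolicy", {}).get("retentionDurationSeconds", 0)) > 0:
        problems.append("soft delete is on")
    if bucket.get("retentionPolicy"):
        problems.append("a retention policy is set")
    if bucket.get("objectRetention", {}).get("mode") == "Enabled":
        problems.append("object retention is on")
    # Assumption: "default hold" means the default event-based hold.
    if bucket.get("defaultEventBasedHold"):
        problems.append("a default hold is on")
    if bucket.get("billing", {}).get("requesterPays"):
        problems.append("Requester Pays is on")
    if bucket.get("encryption", {}).get("defaultKmsKeyName") != expected_key:
        problems.append("the default key changed")
    return problems


# Hypothetical key name and trimmed metadata.
KEY = "projects/acme-claude-storage/locations/us-east5/keyRings/example/cryptoKeys/example"
bucket = {
    "versioning": {"enabled": True},
    "softDeletePolicy": {"retentionDurationSeconds": "0"},
    "encryption": {"defaultKmsKeyName": KEY},
}
print(setting_problems(bucket, KEY))  # []
```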

<Where method="api" label="Admin API">

### Activate your bucket

Ask Anthropic to check your setup. The request has no body:

<CodeGroup>
  ```bash cURL
  curl -X POST https://api.anthropic.com/v1/organizations/external_storage/estrg_01SDCCSbTxrXDpWc1phhtcfK/activate \
    -H "authorization: Bearer $ANTHROPIC_AUTH_TOKEN" \
    -H "anthropic-version: 2026-10-21" \
    -H "anthropic-beta: efs-2026-10-01"
  ```

  ```bash CLI
  ant beta:organization:external-storage activate \
    --external-storage-id estrg_01SDCCSbTxrXDpWc1phhtcfK
  ```

  ```python Python
  import anthropic

  client = anthropic.Anthropic()

  storage = client.beta.organization.external_storage.activate(
      "estrg_01SDCCSbTxrXDpWc1phhtcfK"
  )

  print(f"status: {storage.status.type}")
  ```

  ```typescript TypeScript
  import Anthropic from "@anthropic-ai/sdk";

  const client = new Anthropic();

  const storage = await client.beta.organization.externalStorage.activate(
    "estrg_01SDCCSbTxrXDpWc1phhtcfK"
  );

  console.log(`status: ${storage.status.type}`);
  ```

  ```csharp C#
  using Anthropic;

  AnthropicClient client = new();

  var storage = await client.Beta.Organization.ExternalStorage.Activate(
      "estrg_01SDCCSbTxrXDpWc1phhtcfK"
  );

  Console.WriteLine($"status: {storage.Status.Type.Raw()}");
  ```

  ```go Go
  package main

  import (
  	"context"
  	"fmt"
  	"log"

  	"github.com/anthropics/anthropic-sdk-go/v2"
  )

  func main() {
  	client := anthropic.NewClient()

  	storage, err := client.Beta.Organization.ExternalStorage.Activate(
  		context.Background(),
  		"estrg_01SDCCSbTxrXDpWc1phhtcfK",
  		anthropic.BetaOrganizationExternalStorageActivateParams{},
  	)
  	if err != nil {
  		log.Fatal(err)
  	}

  	fmt.Printf("status: %s\n", storage.Status.Type)
  }
  ```

  ```java Java
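  import com.anthropic.client.AnthropicClient;
  import com.anthropic.client.okhttp.AnthropicOkHttpClient;

  void main() {
      AnthropicClient client = AnthropicOkHttpClient.fromEnv();

      var storage = client.beta().organization().externalStorage()
          .activate("estrg_01SDCCSbTxrXDpWc1phhtcfK");

      IO.println("status: " + storage.status().type());
  }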
  ```

  ```php PHP
  <?php

  require_once __DIR__ . '/vendor/autoload.php';

  use Anthropic\Client;

  $client = new Client();

  $storage = $client->beta->organization->externalStorage->activate(
      externalStorageID: 'estrg_01SDCCSbTxrXDpWc1phhtcfK',
  );

  echo "status: {$storage->status->type}\n";
  ```

  ```ruby Ruby
  require "anthropic"

  client = Anthropic::Client.new

  storage = client.beta.organization.external_storage.activate("estrg_01SDCCSbTxrXDpWc1phhtcfK")

  puts "status: #{storage.status.type}"
  ```

  ```rust Rust
  use anthropic::Client;

  #[tokio::main]
  async fn main() -> anthropic::Result<()> {
      let client = Client::from_env()?;

      let external_storage = client.beta().organization().external_storage();
      let storage = external_storage
          .activate("estrg_01SDCCSbTxrXDpWc1phhtcfK")
          .await?;

      println!("status: {}", storage.status.kind());
      Ok(())
  }
  ```
</CodeGroup>

If every check passes, the status becomes `available`. **Test setup** in the Claude Console sends the same request.

If a check fails, the request returns a 400 error with `error.details.error_code` set to `storage_verification_failed`. Do what each `message` in `error.details.failed_checks` says, then send the request again. If the fix includes another apply, wait 10 minutes before you resend. If a `message` says to create a new External Storage, activate the new one instead.

For common failures, see [If an apply or Test setup fails](https://platform.claude.com/docs/en/manage-claude/enterprise-frontier-safeguards/external-storage#if-an-apply-fails) and [Update a bucket from an earlier setup file](https://platform.claude.com/docs/en/manage-claude/enterprise-frontier-safeguards/external-storage#update-a-bucket). [Troubleshooting for the Admin API](https://platform.claude.com/docs/en/manage-claude/enterprise-frontier-safeguards/external-storage-manage#api-troubleshooting) covers `grant_required` and other errors.

If Anthropic refuses your bucket’s region, project number, or bucket name, the request returns a 400 error with no `error.details.error_code`. Its `message` says what to do.

If this request, or the attach request in part 3, returns a 503 error with no `error.details.error_code`, Anthropic couldn’t run its check. Try again in a few minutes. If the error continues, contact your Anthropic account team.
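
The activate outcomes above can be sketched as one decision function. It assumes that success uses a 2xx status, that `failed_checks` is a list of objects with a `message`, and that the top-level message is at `error.message`. The function name and the sample message are hypothetical.

```python
def activation_next_step(http_status: int, body: dict) -> str:
    """Hypothetical helper: map an activate response to the next action."""
    # Assumption: a successful activate returns a 2xx status.
    if 200 <= http_status < 300 and body.get("status", {}).get("type") == "available":
        return "done"

    error = body.get("error") or {}
    details = error.get("details") or {}
    code = details.get("error_code")

    if http_status == 400 and code == "storage_verification_failed":
        # Assumption: each failed check is an object with a message.
        messages = [check["message"] for check in details.get("failed_checks", [])]
        return "fix: " + "; ".join(messages)
    if http_status == 400 and code is None:
        # Assumption: the message is at error.message.
        return "refused: " + error.get("message", "")
    if http_status == 503 and code is None:
        return "retry in a few minutes"
    return "see troubleshooting"


# Hypothetical failed-check body, trimmed to the fields this helper reads.
failed = {
    "error": {
        "details": {
            "error_code": "storage_verification_failed",
            "failed_checks": [{"message": "Example message."}],
        }
    }
}
print(activation_next_step(400, failed))  # fix: Example message.
```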

</Where>

### Supported regions

You can use any region in the **Google Cloud region** list of the **Connect storage** dialog. Anthropic recommends `us-east5` because it reads and writes your bucket from that region, so a bucket in another region can affect your network transfer costs. Your bucket’s region determines where your cloud provider stores the bucket’s objects. It doesn’t change [where model inference runs](https://platform.claude.com/docs/en/manage-claude/data-residency#inference-geo) or where Anthropic processes your data.

### If an apply or Test setup fails

To fix a failure, find it in this table and do what it says. For any other failure, apply again from the same folder with the same values.

| What you see | What to do |
| ----- | ----- |
| In a new project, Google Cloud refuses a grant or the bucket. | Wait 10 minutes, then apply again. |
| Google Cloud refuses a grant to an Anthropic account or to Cloud Storage. | [Allow the accounts](https://platform.claude.com/docs/en/manage-claude/enterprise-frontier-safeguards/external-storage#allow-the-accounts), then apply again. |
| An organization policy refuses the key or the bucket. | [Check your other policies](https://platform.claude.com/docs/en/manage-claude/enterprise-frontier-safeguards/external-storage#check-your-other-policies), then apply again. |
| “Instance cannot be destroyed.” or “organization\_id differs from the value that Terraform’s state keeps” | Pass the first apply’s values. If its `organization_id` was wrong, change nothing and contact your Anthropic account team. |
| A grant “is tainted, so must be replaced.” | Don’t apply the plan. If the grant is in Google Cloud, run `terraform untaint` with its address. If not, run `terraform state rm` with its address and apply again. |
| The bucket’s name is already taken. | [Delete the storage destination](https://platform.claude.com/docs/en/manage-claude/enterprise-frontier-safeguards/external-storage#delete-a-storage-destination), then start again from [Create and test the bucket](https://platform.claude.com/docs/en/manage-claude/enterprise-frontier-safeguards/external-storage#gcs-create-the-bucket) with a new name and a new empty folder. The first apply’s key and roles stay in your project. |
| **Test setup**, or the activate request, says that another organization has used this bucket. | [Delete the storage destination](https://platform.claude.com/docs/en/manage-claude/enterprise-frontier-safeguards/external-storage#delete-a-storage-destination), then start again from [Create and test the bucket](https://platform.claude.com/docs/en/manage-claude/enterprise-frontier-safeguards/external-storage#gcs-create-the-bucket) with a new bucket name and a new empty folder. The first apply’s bucket, key, and roles stay where they are. |
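
For a tainted grant, the choice between the two commands can be sketched as follows. The function name and the resource address are hypothetical, so copy the real address from your plan. The sketch only prints the command.

```python
import shlex


def tainted_grant_command(address: str, grant_in_google_cloud: bool) -> str:
    """Hypothetical helper: build the Terraform command for a tainted grant."""
    if grant_in_google_cloud:
        args = ["terraform", "untaint", address]
    else:
        args = ["terraform", "state", "rm", address]  # Apply again afterward.
    # shlex.join quotes brackets and double quotes so a POSIX shell passes them through.
    return shlex.join(args)


# Hypothetical address; use the one that your plan shows.
ADDRESS = 'google_storage_bucket_iam_member.example["ingest"]'
print(tainted_grant_command(ADDRESS, grant_in_google_cloud=True))
```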

### Update a bucket from an earlier setup file

If **Test setup**, or the activate request, says that the bucket comes from an earlier setup template, update the bucket with the current file:

1. Wherever you listed Anthropic’s accounts, add any that are new in [Allow the accounts](https://platform.claude.com/docs/en/manage-claude/enterprise-frontier-safeguards/external-storage#allow-the-accounts).
2. Click **Finish setup**, enter your project’s ID, and download the file over the old one in your folder.
3. Run `terraform init`, then your apply command with the same values. If the plan fails or would destroy or replace anything, answer `no` and contact your Anthropic account team.
4. Wait 10 minutes, then <Where method="console" label="Claude Console">click **Test setup**</Where> <Where method="api" label="Admin API">[activate your bucket](https://platform.claude.com/docs/en/manage-claude/enterprise-frontier-safeguards/external-storage#gcs-api-activate) again</Where>.
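
To check whether a plan would destroy or replace anything, you could inspect it as JSON. This sketch assumes that you saved a plan with `terraform plan -out=FILE` and the same `-var` values, then converted it with `terraform show -json FILE`. The function name and the sample addresses are hypothetical.

```python
def destructive_changes(plan: dict) -> list:
    """Hypothetical helper: list addresses that the plan would destroy or replace."""
    # A replacement lists both "delete" and "create", so "delete" catches both cases.
    return [
        change["address"]
        for change in plan.get("resource_changes", [])
        if "delete" in change["change"]["actions"]
    ]


# Hypothetical plan, trimmed to the fields this helper reads.
plan = {
    "resource_changes": [
        {"address": "example.added", "change": {"actions": ["create"]}},
        {"address": "example.replaced", "change": {"actions": ["delete", "create"]}},
    ]
}
print(destructive_changes(plan))  # ['example.replaced']
```

If the list isn’t empty, don’t apply the plan.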

### Delete a storage destination

<Where method="console" label="Claude Console">

To delete a storage destination that shows **Needs setup** or **Ready**, select **Delete** in its row menu under **Storage destinations**. The bucket and Anthropic’s grants stay in your project.

</Where>

<Where method="api" label="Admin API">

You can delete an External Storage only if no workspace has ever used it. Its status is then `pending_configuration` or `available`, and Anthropic deletes it at once. The delete leaves your bucket and Anthropic’s grants in your project.

<CodeGroup>
  ```bash cURL
  curl -X DELETE https://api.anthropic.com/v1/organizations/external_storage/estrg_01SDCCSbTxrXDpWc1phhtcfK \
    -H "authorization: Bearer $ANTHROPIC_AUTH_TOKEN" \
    -H "anthropic-version: 2026-10-21" \
    -H "anthropic-beta: efs-2026-10-01"
  ```

  ```bash CLI
  ant beta:organization:external-storage delete \
    --external-storage-id estrg_01SDCCSbTxrXDpWc1phhtcfK
  ```

  ```python Python
  import anthropic

  client = anthropic.Anthropic()

  deleted = client.beta.organization.external_storage.delete(
      "estrg_01SDCCSbTxrXDpWc1phhtcfK"
  )

  print(f"id: {deleted.id}")
  ```

  ```typescript TypeScript
  import Anthropic from "@anthropic-ai/sdk";

  const client = new Anthropic();

  const deleted = await client.beta.organization.externalStorage.delete(
    "estrg_01SDCCSbTxrXDpWc1phhtcfK"
  );

  console.log(`id: ${deleted.id}`);
  ```

  ```csharp C#
  using Anthropic;

  AnthropicClient client = new();

  var deleted = await client.Beta.Organization.ExternalStorage.Delete(
      "estrg_01SDCCSbTxrXDpWc1phhtcfK"
  );

  Console.WriteLine($"id: {deleted.ID}");
  ```

  ```go Go
  package main

  import (
  	"context"
  	"fmt"
  	"log"

  	"github.com/anthropics/anthropic-sdk-go/v2"
  )

  func main() {
  	client := anthropic.NewClient()

  	deleted, err := client.Beta.Organization.ExternalStorage.Delete(
  		context.Background(),
  		"estrg_01SDCCSbTxrXDpWc1phhtcfK",
  		anthropic.BetaOrganizationExternalStorageDeleteParams{},
  	)
  	if err != nil {
  		log.Fatal(err)
  	}

  	fmt.Printf("id: %s\n", deleted.ID)
  }
  ```

  ```java Java
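  import com.anthropic.client.AnthropicClient;
  import com.anthropic.client.okhttp.AnthropicOkHttpClient;

  void main() {
      AnthropicClient client = AnthropicOkHttpClient.fromEnv();

      var deleted = client.beta().organization().externalStorage()
          .delete("estrg_01SDCCSbTxrXDpWc1phhtcfK");

      IO.println("id: " + deleted.id());
  }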
  ```

  ```php PHP
  <?php

  require_once __DIR__ . '/vendor/autoload.php';

  use Anthropic\Client;

  $client = new Client();

  $deleted = $client->beta->organization->externalStorage->delete(
      externalStorageID: 'estrg_01SDCCSbTxrXDpWc1phhtcfK',
  );

  echo "id: {$deleted->id}\n";
  ```

  ```ruby Ruby
  require "anthropic"

  client = Anthropic::Client.new

  deleted = client.beta.organization.external_storage.delete("estrg_01SDCCSbTxrXDpWc1phhtcfK")

  puts "id: #{deleted.id}"
  ```

  ```rust Rust
  let client = Client::from_env()?;

  let external_storage = client.beta().organization().external_storage();
  let deleted = external_storage
      .delete("estrg_01SDCCSbTxrXDpWc1phhtcfK")
      .await?;

  println!("id: {}", deleted.external_storage_id);
  ```
</CodeGroup>

If the delete fails, check `error.details.error_code`:

| Error code | What it means and what to do |
| ----- | ----- |
| `external_storage_in_use` | A workspace has used your bucket. Its status stays `active` or `draining`, even after the last detach. Contact your Anthropic account team. |
| `external_storage_in_workspace_policy` | [Your organization’s policy](https://platform.claude.com/docs/en/manage-claude/enterprise-frontier-safeguards/setup-console#set-organization-defaults) lists your bucket. Remove the bucket from the policy in the Claude Console, then send the delete again. |
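
As a rough pre-check, the delete rules can be sketched as a function of the status and your organization’s policy. The function name is hypothetical; the API’s response decides the outcome.

```python
def expected_delete_errors(status: str, listed_in_policy: bool) -> list[str]:
    """Hypothetical helper: predict which error codes a delete might return."""
    codes = []
    if status in ("active", "draining"):
        codes.append("external_storage_in_use")
    if listed_in_policy:
        codes.append("external_storage_in_workspace_policy")
    return codes  # Empty when neither rule from the table blocks the delete.


print(expected_delete_errors("draining", listed_in_policy=False))  # ['external_storage_in_use']
print(expected_delete_errors("available", listed_in_policy=False))  # []
```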

</Where>

## 3. Use your Cloud Storage bucket in a workspace

<Where method="console" label="Claude Console">

Once your bucket passes its test, select it for each workspace that should use it. <Where cloud="gcp" label="Claude Models on Google Cloud (Anthropic managed)">If your organization has a Legacy Zero Data Retention (ZDR) arrangement, use a new workspace, and select the **Enterprise Frontier Safeguards** card and your bucket as you create it.</Where>

</Where>

<Where method="api" label="Admin API">

Once your bucket is activated, attach it to each workspace that should use it. If a workspace is on [Legacy Zero Data Retention (ZDR)](https://platform.claude.com/docs/en/manage-claude/enterprise-frontier-safeguards/faq#glossary), attaching your bucket moves the workspace to EFS. If the request fails and its `message` says the workspace can’t move to your own storage, [create a workspace with your bucket already attached](https://platform.claude.com/docs/en/manage-claude/enterprise-frontier-safeguards/external-storage#gcs-api-create-workspace-attached) instead.

</Where>

With EFS, Anthropic Human Review is always off, so reviewing [Safety Cases](https://platform.claude.com/docs/en/manage-claude/enterprise-frontier-safeguards/flagged-cases) is your own team’s job.

<Where method="console" label="Claude Console">

Before you select the bucket, check that you’re in the Anthropic organization whose workspaces will use it. Once you save or create a workspace with the bucket selected, you can’t delete the storage destination. After that, no other Anthropic organization can use the bucket for customer-owned storage.

</Where>

<Where method="api" label="Admin API">

Before you send the attach request, check that your key or token belongs to the organization whose workspaces will use your bucket. After the first successful attach request, you can’t delete the External Storage. From then on, no other Anthropic organization can use your bucket for customer-owned storage.

</Where>

<Warning>
  Talk to your Anthropic account team before you <Where method="console" label="Claude Console">select</Where> <Where method="api" label="Admin API">attach</Where> the bucket if:

  <Where cloud="gcp" label="Claude Models on Google Cloud (Anthropic managed)">

  * **Your organization uses Legacy Zero Data Retention.** Sealed Safety Data [might go to Anthropic-managed storage at first](https://platform.claude.com/docs/en/manage-claude/enterprise-frontier-safeguards/external-storage#confirm-that-objects-arrive).

  </Where>

  * **You want more than one bucket or many workspaces.** Anthropic limits the number of each. If you go over a limit, data doesn’t arrive in your bucket, and the Claude Console shows no error.
</Warning>

Attaching a [customer-managed key](https://platform.claude.com/docs/en/manage-claude/enterprise-frontier-safeguards/customer-managed-keys#attach-a-customer-managed-key) to the workspace is permanent. Use a key other than the bucket’s own key.

<Where method="console" label="Claude Console">

On the workspace’s [Data retention](https://platform.claude.com/data-controls/retention) page, select the **Enterprise Frontier Safeguards** card, then select your bucket under **Sealed Safety Data storage**.

**Safety Case and Transcript storage** sets the bucket for Transcripts and Safety Cases, which aren’t sealed, so your team can read them. If the page shows that setting, you can select the same bucket. <Where cloud="gcp" label="Claude Models on Google Cloud (Anthropic managed)">Your save fails if you don’t select a bucket under that setting. If the page doesn’t show the setting, contact your Anthropic account team before you save.</Where>

Then, save the workspace. If Anthropic refuses your bucket when you save, contact your Anthropic account team before you connect another bucket. <Where cloud="claude" label="Claude Platform">For the full steps, see [Set up Enterprise Frontier Safeguards on Claude Platform](https://platform.claude.com/docs/en/manage-claude/enterprise-frontier-safeguards/setup-console#turn-on-efs-for-a-workspace).</Where> <Where cloud="gcp" label="Claude Models on Google Cloud (Anthropic managed)">For the full steps, see [Set up Enterprise Frontier Safeguards on Claude Models on Google Cloud (Anthropic managed)](https://platform.claude.com/docs/en/manage-claude/enterprise-frontier-safeguards/setup-claude-models-on-google-cloud-anthropic-managed#turn-on-efs-for-a-workspace).</Where>

</Where>

<Where method="api" label="Admin API">

### Attach your bucket to a workspace

To attach your bucket, update the workspace with `POST /v1/organizations/workspaces/{workspace_id}` and set `inference_data_privacy.safeguards_storage` to type `external` with your bucket’s `id`. This field is the Claude Console’s **Sealed Safety Data storage**. To find a workspace’s ID, [list your workspaces](https://platform.claude.com/docs/en/api/organization/workspaces/list).

<CodeGroup>
  ```bash cURL
  curl https://api.anthropic.com/v1/organizations/workspaces/wrkspc_01AbCdEfGhJkLmNpQrStUvWx \
    -H "authorization: Bearer $ANTHROPIC_AUTH_TOKEN" \
    -H "anthropic-version: 2026-10-21" \
    -H "anthropic-beta: efs-2026-10-01" \
    -H "content-type: application/json" \
    -d '{
      "inference_data_privacy": {
        "safeguards_storage": {
          "type": "external",
          "external_storage_id": "estrg_01SDCCSbTxrXDpWc1phhtcfK"
        },
        "human_review": {
          "type": "disabled"
        }
      }
    }'
  ```

  ```bash CLI
  ant beta:organization:workspaces update \
    --workspace-id wrkspc_01AbCdEfGhJkLmNpQrStUvWx \
    --beta efs-2026-10-01 <<YAML
  inference_data_privacy:
    safeguards_storage:
      type: external
      external_storage_id: estrg_01SDCCSbTxrXDpWc1phhtcfK
    human_review:
      type: disabled
  YAML
  ```

  ```python Python
  import anthropic

  client = anthropic.Anthropic()

  workspace = client.beta.organization.workspaces.update(
      "wrkspc_01AbCdEfGhJkLmNpQrStUvWx",
      inference_data_privacy={
          "safeguards_storage": {
              "type": "external",
              "external_storage_id": "estrg_01SDCCSbTxrXDpWc1phhtcfK",
          },
          "human_review": {"type": "disabled"},
      },
      betas=["efs-2026-10-01"],
  )

  privacy = workspace.inference_data_privacy
  if privacy and privacy.safeguards_storage:
      print(f"safeguards_storage: {privacy.safeguards_storage.type}")
  ```

  ```typescript TypeScript
  import Anthropic from "@anthropic-ai/sdk";

  const client = new Anthropic();

  const workspace = await client.beta.organization.workspaces.update(
    "wrkspc_01AbCdEfGhJkLmNpQrStUvWx",
    {
      inference_data_privacy: {
        safeguards_storage: {
          type: "external",
          external_storage_id: "estrg_01SDCCSbTxrXDpWc1phhtcfK"
        },
        human_review: { type: "disabled" }
      },
      betas: ["efs-2026-10-01"]
    }
  );

  const type = workspace.inference_data_privacy?.safeguards_storage?.type;
  console.log(`safeguards_storage: ${type}`);
  ```

  ```csharp C#
  using Anthropic;
  using Anthropic.Models.Beta.Organization.Workspaces;

  AnthropicClient client = new();

  var workspace = await client.Beta.Organization.Workspaces.Update(
      "wrkspc_01AbCdEfGhJkLmNpQrStUvWx",
      new()
      {
          InferenceDataPrivacy = new()
          {
              SafeguardsStorage = new BetaExternalStorageMemberParam
              {
                  ExternalStorageID = "estrg_01SDCCSbTxrXDpWc1phhtcfK",
              },
              HumanReview = new() { Type = BetaAnthropicHumanReviewParamType.Disabled },
          },
          Betas = ["efs-2026-10-01"],
      }
  );

  var type = workspace.InferenceDataPrivacy?.SafeguardsStorage?.Type.Raw();
  Console.WriteLine($"safeguards_storage: {type}");
  ```

  ```go Go
  package main

  import (
  	"context"
  	"fmt"
  	"log"

  	"github.com/anthropics/anthropic-sdk-go/v2"
  )

  func main() {
  	client := anthropic.NewClient()

  	workspace, err := client.Beta.Organization.Workspaces.Update(
  		context.Background(),
  		"wrkspc_01AbCdEfGhJkLmNpQrStUvWx",
  		anthropic.BetaOrganizationWorkspaceUpdateParams{
  			InferenceDataPrivacy: anthropic.BetaInferenceDataPrivacyUpdateParam{
  				SafeguardsStorage: anthropic.BetaStorageMemberParamOfExternal("estrg_01SDCCSbTxrXDpWc1phhtcfK"),
  				HumanReview: anthropic.BetaAnthropicHumanReviewParam{
  					Type: anthropic.BetaAnthropicHumanReviewParamTypeDisabled,
  				},
  			},
  			Betas: []anthropic.AnthropicBeta{"efs-2026-10-01"},
  		},
  	)
  	if err != nil {
  		log.Fatal(err)
  	}

  	fmt.Printf("safeguards_storage: %s\n", workspace.InferenceDataPrivacy.SafeguardsStorage.Type)
  }
  ```

  ```java Java
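  import com.anthropic.client.AnthropicClient;
  import com.anthropic.client.okhttp.AnthropicOkHttpClient;
  import com.anthropic.models.beta.organization.workspaces.BetaAnthropicHumanReviewParam;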
  import com.anthropic.models.beta.organization.workspaces.BetaInferenceDataPrivacyUpdateParam;
  import com.anthropic.models.beta.organization.workspaces.WorkspaceUpdateParams;

  void main() {
      AnthropicClient client = AnthropicOkHttpClient.fromEnv();

      var params = WorkspaceUpdateParams.builder()
          .inferenceDataPrivacy(BetaInferenceDataPrivacyUpdateParam.builder()
              .externalSafeguardsStorage("estrg_01SDCCSbTxrXDpWc1phhtcfK")
              .humanReview(BetaAnthropicHumanReviewParam.builder()
                  .type(BetaAnthropicHumanReviewParam.Type.DISABLED)
                  .build())
              .build())
          .addBeta("efs-2026-10-01")
          .build();
      var workspace = client.beta().organization().workspaces()
          .update("wrkspc_01AbCdEfGhJkLmNpQrStUvWx", params);

      IO.println("safeguards_storage: " + workspace.inferenceDataPrivacy()
          .flatMap(privacy -> privacy.safeguardsStorage())
          .map(storage -> storage.type().asString())
          .orElse(null));
  }
  ```

  ```php PHP
  use Anthropic\Client;

  $client = new Client();

  $workspace = $client->beta->organization->workspaces->update(
      workspaceID: 'wrkspc_01AbCdEfGhJkLmNpQrStUvWx',
      inferenceDataPrivacy: [
          'safeguardsStorage' => [
              'type' => 'external',
              'externalStorageID' => 'estrg_01SDCCSbTxrXDpWc1phhtcfK',
          ],
          'humanReview' => ['type' => 'disabled'],
      ],
      betas: ['efs-2026-10-01'],
  );

  echo "safeguards_storage: {$workspace->inferenceDataPrivacy?->safeguardsStorage?->type}\n";
  ```

  ```ruby Ruby
  require "anthropic"

  client = Anthropic::Client.new

  workspace = client.beta.organization.workspaces.update(
    "wrkspc_01AbCdEfGhJkLmNpQrStUvWx",
    inference_data_privacy: {
      safeguards_storage: {
        type: :external,
        external_storage_id: "estrg_01SDCCSbTxrXDpWc1phhtcfK"
      },
      human_review: {
        type: :disabled
      }
    },
    betas: ["efs-2026-10-01"]
  )

  puts "safeguards_storage: #{workspace.inference_data_privacy&.safeguards_storage&.type}"
  ```

  ```rust Rust
  use anthropic::{
      Client,
      types::beta::{
          AnthropicBeta,
          organization::workspaces::{
              BetaAnthropicHumanReviewParam, BetaAnthropicHumanReviewParamType,
              BetaInferenceDataPrivacyUpdateParam, BetaStorageMemberParam, WorkspaceUpdateParams,
          },
      },
  };

  #[tokio::main]
  async fn main() -> anthropic::Result<()> {
      let client = Client::from_env()?;

      let storage = BetaStorageMemberParam::external("estrg_01SDCCSbTxrXDpWc1phhtcfK");
      let review = BetaAnthropicHumanReviewParam::new(BetaAnthropicHumanReviewParamType::Disabled);
      let privacy = BetaInferenceDataPrivacyUpdateParam::new()
          .safeguards_storage(storage)
          .human_review(review);
      let params = WorkspaceUpdateParams::new("wrkspc_01AbCdEfGhJkLmNpQrStUvWx")
          .inference_data_privacy(privacy)
          .add_beta(AnthropicBeta::Efs2026_10_01);
      let workspaces = client.beta().organization().workspaces();
      let workspace = workspaces.update(params).await?;

      if let Some(privacy) = workspace.inference_data_privacy
          && let Some(storage) = privacy.safeguards_storage
      {
          println!("safeguards_storage: {}", storage.kind());
      }
      Ok(())
  }
  ```
</CodeGroup>

After the attach succeeds, your bucket’s status becomes `active`. The example also sets `inference_data_privacy.human_review` to type `disabled`, because an attach alone doesn’t turn [Anthropic Human Review](https://platform.claude.com/docs/en/manage-claude/enterprise-frontier-safeguards/human-review-and-access-transparency#turn-off-anthropic-human-review) off.

To send Transcripts and Safety Cases to your bucket, also set `inference_data_privacy.transcripts_storage` to type `external` with the same `id` in the same request. This field is the Claude Console’s **Safety Case and Transcript storage**.
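
The following minimal sketch builds a request body that points both storage fields at one bucket. The `build_attach_body` helper is hypothetical, and the sketch assumes `transcripts_storage` takes the same keys as `safeguards_storage`.

```python
import json


def build_attach_body(storage_id: str) -> dict:
    """Hypothetical helper: send sealed and unsealed data to one bucket."""
    external = {"type": "external", "external_storage_id": storage_id}
    return {
        "inference_data_privacy": {
            "safeguards_storage": dict(external),
            # Assumption: same shape as safeguards_storage.
            "transcripts_storage": dict(external),
            # An attach alone doesn't turn Anthropic Human Review off.
            "human_review": {"type": "disabled"},
        }
    }


print(json.dumps(build_attach_body("estrg_01SDCCSbTxrXDpWc1phhtcfK"), indent=2))
```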

To create a workspace with your bucket already attached, send the same `inference_data_privacy` settings (`inferenceDataPrivacy` in Java and PHP, `InferenceDataPrivacy` in C# and Go) in a [Create Workspace](https://platform.claude.com/docs/en/api/beta/organization/workspaces/create) request. The new workspace uses EFS, even if your organization has Legacy ZDR. If the request returns `workspace_created_incomplete`, the workspace exists, so don’t send the request again.
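
If you automate workspace creation, a sketch like this one keeps `workspace_created_incomplete` apart from other failures so that a retry loop doesn’t send the request again. The `create_workspace_once` helper, its `send` callback, and its result strings are hypothetical. The sketch assumes `send` makes one HTTP request and returns the status code and parsed JSON body, that the request takes a `name`, and that the code arrives in `error.details.error_code`.

```python
from typing import Callable


def create_workspace_once(
    send: Callable[[dict], tuple], name: str, privacy: dict
) -> str:
    """Hypothetical helper: send one create request and classify the result."""
    # Assumption: send() returns (HTTP status, parsed JSON body).
    status, payload = send({"name": name, "inference_data_privacy": privacy})
    if status < 400:
        return "created"

    # Assumption: the code is in error.details.error_code.
    details = (payload.get("error") or {}).get("details") or {}
    if details.get("error_code") == "workspace_created_incomplete":
        # The workspace exists, so the caller must not resend.
        return "exists_incomplete"
    return "failed"
```

Make sure that whatever you pass as `send` doesn’t retry on its own.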

An attach doesn’t take effect right away, so [confirm that objects arrive](https://platform.claude.com/docs/en/manage-claude/enterprise-frontier-safeguards/external-storage#confirm-that-objects-arrive) before you send traffic that you need stored in your bucket.

If the request fails, check `error.details.error_code`. Unless the `message` lists changes that were saved, a request that fails with one of these codes changes nothing:

| Error code | What to do |
| ----- | ----- |
| `storage_verification_failed` | Do what `error.details.failed_checks` says. Contact your Anthropic account team before you register another bucket. |
| `human_review_on_with_external_storage` | Set `human_review` to type `disabled` in the same request. |
| `approval_required` | Get Anthropic’s approval to turn Anthropic Human Review off. See [Set up Enterprise Frontier Safeguards on Claude Platform](https://platform.claude.com/docs/en/manage-claude/enterprise-frontier-safeguards/setup-console#get-access). |
| `baa_confirmation_required` | Your organization has a Business Associate Agreement (BAA). [Turn on EFS in the Claude Console](https://platform.claude.com/docs/en/manage-claude/enterprise-frontier-safeguards/setup-console#turn-on-efs-for-a-workspace) and select the checkbox about protected health information. |
| `workspace_policy_violation` | Your organization’s policy refuses the request, for example because it requires Anthropic Human Review. [Change the policy](https://platform.claude.com/docs/en/manage-claude/enterprise-frontier-safeguards/setup-console#set-organization-defaults) first. |
| `storage_not_attachable` | Your bucket isn’t activated, or `external_storage_id` doesn’t name External Storage in your organization. [Activate your bucket](https://platform.claude.com/docs/en/manage-claude/enterprise-frontier-safeguards/external-storage#gcs-api-activate) or correct the ID, then send the request again. If the `message` gives another reason, contact your Anthropic account team. |
| `storage_profile_mismatch` | Your bucket and the workspace must have the same user profile, or both have none. Do what the `message` says. |

[Troubleshooting for the Admin API](https://platform.claude.com/docs/en/manage-claude/enterprise-frontier-safeguards/external-storage-manage#api-troubleshooting) covers `grant_required`, `workspace_created_incomplete`, and errors on `transcripts_storage`.
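
A script that attaches buckets can route these codes to a next step instead of retrying blindly. In this sketch, the `next_step` helper, the grouping, and the step names are hypothetical, and the input is assumed to be the parsed JSON error body.

```python
# Hypothetical grouping of the attach error codes by who has to act.
NEXT_STEPS = {
    "storage_verification_failed": "follow_failed_checks",
    "human_review_on_with_external_storage": "fix_request",
    "storage_not_attachable": "activate_or_fix_id",
    "storage_profile_mismatch": "follow_message",
    "approval_required": "get_approval",
    "baa_confirmation_required": "use_console",
    "workspace_policy_violation": "change_policy",
}


def next_step(error_body: dict) -> str:
    """Return the next step for a failed attach request."""
    # Assumption: error_body is the parsed JSON response.
    details = (error_body.get("error") or {}).get("details") or {}
    # Codes not listed here go to the troubleshooting page.
    return NEXT_STEPS.get(details.get("error_code"), "see_troubleshooting")


sample = {"error": {"details": {"error_code": "approval_required"}}}
print(next_step(sample))  # get_approval
```

Log the `message` too, because it can list changes that were saved before the request failed.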

</Where>

<Where method="console" label="Claude Console">

Saving turns Anthropic Human Review off, which can take up to 2 hours. To check that your save worked, make sure that **Case review by** reads **My organization** in the workspace’s side panel on the [Workspaces](https://platform.claude.com/settings/workspaces) page. If it doesn’t read **My organization**, open the workspace on the [Data retention](https://platform.claude.com/data-controls/retention) page and click **Save** again, even if you’ve changed nothing. If you can’t, or **Case review by** still doesn’t read **My organization**, contact your Anthropic account team before you send real traffic.

</Where>

<Where method="api" label="Admin API">

Turning off Anthropic Human Review can take up to 2 hours. To check that it’s off, make sure that **Case review by** reads **My organization** in the workspace’s side panel on the [Workspaces](https://platform.claude.com/settings/workspaces) page. If it doesn’t, contact your Anthropic account team before you send real traffic.

</Where>

In your bucket, the files that [Safety Case files](https://platform.claude.com/docs/en/manage-claude/enterprise-frontier-safeguards/safety-case-files) describes go in the folder named after your Anthropic organization ID, such as `<organization ID>/review-cases/<id>.json` and `<organization ID>/review-responses/<case_id>.json`.
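
As a sketch of how this layout might be used, the following code finds cases that have no response file yet. The helper and the sample IDs are hypothetical, and the sketch assumes a response file’s name matches the name of its case file.

```python
from pathlib import PurePosixPath


def cases_without_response(object_names: list, org_id: str) -> list:
    """Hypothetical helper: return case IDs that have no response file."""

    def ids_under(folder: str) -> set:
        prefix = f"{org_id}/{folder}/"
        return {
            PurePosixPath(name).stem
            for name in object_names
            if name.startswith(prefix) and name.endswith(".json")
        }

    # Assumption: a case file and its response file share one ID.
    return sorted(ids_under("review-cases") - ids_under("review-responses"))


# Hypothetical object names, relative to the bucket root.
names = [
    "org-1/review-cases/case-a.json",
    "org-1/review-cases/case-b.json",
    "org-1/review-responses/case-a.json",
]
print(cases_without_response(names, "org-1"))  # ['case-b']
```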

To review Safety Cases in your bucket, your team needs to list and read the files under `transcripts/`, `review-cases/`, `review-summaries/`, `review-notices/`, and `review-responses/` in your organization’s folder. To respond, your team also needs to create files under `review-responses/`. The setup file doesn’t give your team this access, so grant it yourself in Google Cloud IAM. Limit read access to these folders, and limit create access to `review-responses/`.

### Confirm that objects arrive

Before the workspace carries traffic that you need stored in your bucket, confirm that new objects arrive. Then, wait 10 more minutes, because Anthropic’s servers don’t all pick up the change at once. Until those 10 minutes have passed, send only test requests, because the workspace’s Sealed Safety Data might go to Anthropic-managed storage. <Where cloud="claude" label="Claude Platform">One exception is an existing workspace on [Legacy Zero Data Retention (ZDR)](https://platform.claude.com/docs/en/manage-claude/enterprise-frontier-safeguards/faq#glossary) that gets its first bucket. Until the change takes effect, Anthropic retains no more of that workspace’s data than on Legacy ZDR.</Where>

If another workspace already sends data to this bucket, new objects don’t show that this change took effect, so ask your Anthropic account team before you send real traffic.

Send test requests with no sensitive data to that workspace. <Where cloud="claude" label="Claude Platform">Use a credential for that workspace. If Messages API requests to the workspace return a 503 error with the code `storage_not_ready`, try again in a minute.</Where> Then, list the `slab/` folder, replacing the example bucket name and organization ID with the `bucket_name` and `organization_id` from your apply command:

```bash
gcloud storage ls gs://acme-claude-retention/8a3f2c1e-5b7d-4e9a-a1c6-2f4e8d0b7c35/safeguards-data/slab/
```

The **Active** status can show before objects arrive, so don’t rely on it. If the command still stops with “One or more URLs matched no objects.”, contact your Anthropic account team. Objects under `slab/` show that Sealed Safety Data arrives. They don’t show that Transcripts or Safety Cases arrive.
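
To script this check, you might record which objects exist, send test requests, then poll for new objects and wait the extra 10 minutes. Both helpers, the 60-second interval, and the 30 attempts are hypothetical. The sketch assumes `gcloud` is installed and signed in, and that no other workspace sends data to this bucket.

```python
import subprocess
import time


def list_slab(bucket: str, org_id: str) -> set:
    """Hypothetical helper: return the object URLs under slab/."""
    url = f"gs://{bucket}/{org_id}/safeguards-data/slab/"
    result = subprocess.run(
        ["gcloud", "storage", "ls", "--recursive", url],
        capture_output=True,
        text=True,
    )
    if result.returncode != 0:
        if "matched no objects" in result.stderr:
            return set()
        raise RuntimeError(result.stderr)
    # Assumption: folder lines end in "/" or ":", so skip them.
    return {
        line
        for line in result.stdout.splitlines()
        if line.startswith("gs://") and not line.endswith(("/", ":"))
    }


def wait_for_new_objects(list_objects, baseline, attempts=30, sleep=time.sleep):
    """Return True once new objects arrive and 10 more minutes pass."""
    for _ in range(attempts):
        if list_objects() - baseline:
            sleep(600)  # servers don't all pick up the change at once
            return True
        sleep(60)  # hypothetical polling interval
    return False
```

Call `list_slab` once before you send test requests to get `baseline`, then pass `lambda: list_slab(bucket, org_id)` as `list_objects`.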

<Where method="api" label="Admin API">

### Check your bucket’s status

Get your bucket’s External Storage to see its status:

<CodeGroup>
  ```bash cURL
  curl https://api.anthropic.com/v1/organizations/external_storage/estrg_01SDCCSbTxrXDpWc1phhtcfK \
    -H "authorization: Bearer $ANTHROPIC_AUTH_TOKEN" \
    -H "anthropic-version: 2026-10-21" \
    -H "anthropic-beta: efs-2026-10-01"
  ```

  ```bash CLI
  ant beta:organization:external-storage retrieve \
    --external-storage-id estrg_01SDCCSbTxrXDpWc1phhtcfK
  ```

  ```python Python
  import anthropic

  client = anthropic.Anthropic()

  storage = client.beta.organization.external_storage.retrieve(
      "estrg_01SDCCSbTxrXDpWc1phhtcfK"
  )

  print(f"status: {storage.status.type}")
  ```

  ```typescript TypeScript
  import Anthropic from "@anthropic-ai/sdk";

  const client = new Anthropic();

  const storage = await client.beta.organization.externalStorage.retrieve(
    "estrg_01SDCCSbTxrXDpWc1phhtcfK"
  );

  console.log(`status: ${storage.status.type}`);
  ```

  ```csharp C#
  using Anthropic;

  AnthropicClient client = new();

  var storage = await client.Beta.Organization.ExternalStorage.Retrieve(
      "estrg_01SDCCSbTxrXDpWc1phhtcfK"
  );

  Console.WriteLine($"status: {storage.Status.Type.Raw()}");
  ```

  ```go Go
  package main

  import (
  	"context"
  	"fmt"
  	"log"

  	"github.com/anthropics/anthropic-sdk-go/v2"
  )

  func main() {
  	client := anthropic.NewClient()

  	storage, err := client.Beta.Organization.ExternalStorage.Get(
  		context.Background(),
  		"estrg_01SDCCSbTxrXDpWc1phhtcfK",
  		anthropic.BetaOrganizationExternalStorageGetParams{},
  	)
  	if err != nil {
  		log.Fatal(err)
  	}

  	fmt.Printf("status: %s\n", storage.Status.Type)
  }
  ```

  ```java Java
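  import com.anthropic.client.AnthropicClient;
  import com.anthropic.client.okhttp.AnthropicOkHttpClient;

  void main() {
      AnthropicClient client = AnthropicOkHttpClient.fromEnv();

      var storage = client.beta().organization().externalStorage()
          .retrieve("estrg_01SDCCSbTxrXDpWc1phhtcfK");

      IO.println("status: " + storage.status().type());
  }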
  ```

  ```php PHP
  use Anthropic\Client;

  $client = new Client();

  $storage = $client->beta->organization->externalStorage->retrieve(
      externalStorageID: 'estrg_01SDCCSbTxrXDpWc1phhtcfK',
  );

  echo "status: {$storage->status->type}\n";
  ```

  ```ruby Ruby
  require "anthropic"

  client = Anthropic::Client.new

  storage = client.beta.organization.external_storage.retrieve("estrg_01SDCCSbTxrXDpWc1phhtcfK")

  puts "status: #{storage.status.type}"
  ```

  ```rust Rust
  use anthropic::Client;

  #[tokio::main]
  async fn main() -> anthropic::Result<()> {
      let client = Client::from_env()?;

      let external_storage = client.beta().organization().external_storage();
      let storage = external_storage
          .retrieve("estrg_01SDCCSbTxrXDpWc1phhtcfK")
          .await?;

      println!("status: {}", storage.status.kind());
      Ok(())
  }
  ```
</CodeGroup>

To list all your buckets, call `GET /v1/organizations/external_storage`. Results come newest first, 20 per page by default. To get up to 1,000 per page, pass `?limit=`. To get the next page, pass the response’s `next_page` as `?page=`.
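
The following minimal sketch walks every page with the same headers as the cURL example. Both helpers are hypothetical. Each response lists its items in `data`, and `next_page` is `null` on the last page.

```python
import json
import os
import urllib.parse
import urllib.request

URL = "https://api.anthropic.com/v1/organizations/external_storage"


def fetch_page(params: dict) -> dict:
    """Hypothetical helper: request one page of External Storage."""
    request = urllib.request.Request(
        f"{URL}?{urllib.parse.urlencode(params)}",
        headers={
            "authorization": f"Bearer {os.environ['ANTHROPIC_AUTH_TOKEN']}",
            "anthropic-version": "2026-10-21",
            "anthropic-beta": "efs-2026-10-01",
        },
    )
    with urllib.request.urlopen(request, timeout=30) as response:
        return json.load(response)


def list_all_storage(fetch=fetch_page, limit: int = 1000):
    """Yield every item, following next_page until it's null."""
    params = {"limit": limit}
    while True:
        page = fetch(params)
        yield from page["data"]  # items are in "data"
        if not page.get("next_page"):  # null on the last page
            return
        params = {"limit": limit, "page": page["next_page"]}
```

For example, `[item["id"] for item in list_all_storage()]` collects every bucket’s ID.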

Each value of `status.type` matches a status that the Claude Console shows under **Storage destinations**:

| API status | Console status | Meaning |
| ----- | ----- | ----- |
| `pending_configuration` | Needs setup | Registered, not yet activated. |
| `available` | Ready | Activated, and no workspace uses it. |
| `active` | Active | At least one workspace is set to use it. |
| `draining` | Draining | No workspace uses it now, but at least one did before. Keep your bucket and Anthropic’s access to it, as [Stop using your bucket](https://platform.claude.com/docs/en/manage-claude/enterprise-frontier-safeguards/external-storage#gcs-stop-using-your-bucket) describes. |

For `available` and `active`, `status.healthy` says whether your bucket passed its latest check, and `false` shows as **Failed last check** in the Claude Console. `healthy` can stay `true` after your bucket stops working, so watch for new objects under `slab/`, as the next section says.
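
This sketch combines `status.type` and `status.healthy` into one label for a report. The `console_label` helper is hypothetical.

```python
CONSOLE_LABELS = {
    "pending_configuration": "Needs setup",
    "available": "Ready",
    "active": "Active",
    "draining": "Draining",
}


def console_label(status: dict) -> str:
    """Hypothetical helper: turn an API status into a display label."""
    kind = status["type"]
    # For available and active, healthy = false shows as "Failed last check".
    if kind in ("available", "active") and status.get("healthy") is False:
        return "Failed last check"
    # Fall back to the raw value for a type not listed above.
    return CONSOLE_LABELS.get(kind, kind)


print(console_label({"type": "active", "healthy": False}))  # Failed last check
```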

</Where>

### If your bucket stops working

To avoid losing data, restore a bucket that stops working as soon as you can. If a write to your bucket fails, Anthropic retries it. Restore your bucket within about 46 hours of the request and keep each workspace on it, or you can lose that data. Anthropic stops retrying by about 72 hours after the request, then deletes the data. Nobody can recover that data, and it doesn’t go to Anthropic-managed storage.

To notice a failure, watch for new objects under `slab/`. Don’t rely on an email or on the bucket’s status to warn you. If you notice a failure, tell your Anthropic account team as soon as you can.
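
A monitor might alert when the newest object under `slab/` gets too old, and estimate the retry deadlines from that object’s time. The `check_bucket` helper, the one-hour threshold, and the sample times are hypothetical. The sketch assumes steady traffic and that writes started to fail right after the newest object arrived, so treat its deadlines as rough estimates.

```python
from datetime import datetime, timedelta, timezone


def check_bucket(newest_object_at, now, max_quiet=timedelta(hours=1)):
    """Hypothetical helper: return None, or estimated deadlines if it's quiet."""
    if now - newest_object_at <= max_quiet:
        return None
    # Assumption: the first failed request came at about newest_object_at.
    return {
        "restore_by": newest_object_at + timedelta(hours=46),
        "retries_end_by": newest_object_at + timedelta(hours=72),
    }


# Hypothetical times: no new objects for 3 hours.
newest = datetime(2026, 11, 2, 8, 0, tzinfo=timezone.utc)
alert = check_bucket(newest, newest + timedelta(hours=3))
print(alert["restore_by"].isoformat())  # 2026-11-04T06:00:00+00:00
```

An idle workspace also produces no new objects, so pick a threshold that fits your traffic.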

To restore your bucket, do what fits the change:

* **Grants or settings:** Run your apply command again with the same values. Check that the plan destroys nothing.
* **A deleted custom role:** Run `gcloud iam roles undelete` within 7 days. An apply doesn’t restore it.
* **A disabled key version:** Run `gcloud kms keys versions enable`. If the version is scheduled for destruction, run `gcloud kms keys versions restore` first.
* **Anything else:** Contact your Anthropic account team.
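
For a key version, order matters: `restore` leaves the version disabled, so `enable` comes second. This sketch prints the commands for you to review and doesn’t run them. The helper and the key, key ring, and location values are hypothetical.

```python
import shlex


def key_recovery_commands(state, version, key, keyring, location):
    """Hypothetical helper: list the commands that re-enable a key version."""
    base = ["gcloud", "kms", "keys", "versions"]
    target = [
        version, f"--key={key}", f"--keyring={keyring}", f"--location={location}"
    ]
    if state == "DESTROY_SCHEDULED":
        actions = ["restore", "enable"]  # restore leaves the version disabled
    elif state == "DISABLED":
        actions = ["enable"]
    else:
        actions = []  # these commands don't apply to other states
    return [base + [action] + target for action in actions]


# Hypothetical key, key ring, and location.
for command in key_recovery_commands(
    "DESTROY_SCHEDULED", "1", "my-key", "my-keyring", "us"
):
    print(shlex.join(command))
```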

## Stop using your bucket

To stop using your bucket, follow these steps in order, or you can lose data. <Where cloud="gcp" label="Claude Models on Google Cloud (Anthropic managed)">Follow them before you cancel your subscription or delete your project. Neither action takes a workspace off the bucket.</Where>

Before you change or remove a workspace’s bucket, [respond to its open Safety Cases](https://platform.claude.com/docs/en/manage-claude/enterprise-frontier-safeguards/flagged-cases#respond-to-a-case) and [wait until they close](https://platform.claude.com/docs/en/manage-claude/enterprise-frontier-safeguards/flagged-cases#after-you-respond). If you change or remove the bucket first, Anthropic might not read your response file.

<Warning title="Keep the setup file with its state">
  Without the file, Terraform plans to destroy everything still in the state, and `prevent_destroy` no longer stops it.
</Warning>

<Where method="console" label="Claude Console">

1. Take every workspace off the bucket. On each workspace’s [Data retention](https://platform.claude.com/data-controls/retention) page, select another bucket under **Sealed Safety Data storage**. Or, select the **Anthropic managed** card or, if listed, the **Legacy ZDR** card. Talk to your Anthropic account team before you select another bucket. If **Safety Case and Transcript storage** still shows this bucket, change that setting too. Then, save.

   * **If you can’t select the Anthropic managed card,** first change your organization’s [policy for new workspaces](https://platform.claude.com/docs/en/manage-claude/enterprise-frontier-safeguards/setup-console#set-organization-defaults).
   * The FAQ’s [Glossary](https://platform.claude.com/docs/en/manage-claude/enterprise-frontier-safeguards/faq#glossary) describes each card. Either card takes the workspace off EFS, and the **Anthropic managed** card can [turn Anthropic Human Review back on](https://platform.claude.com/docs/en/manage-claude/enterprise-frontier-safeguards/human-review-and-access-transparency#turn-off-anthropic-human-review). <Where cloud="claude" label="Claude Platform">To use EFS again after **Legacy ZDR**, see [Turn on EFS for a workspace](https://platform.claude.com/docs/en/manage-claude/enterprise-frontier-safeguards/setup-console#turn-on-efs-for-a-workspace).</Where> <Where cloud="gcp" label="Claude Models on Google Cloud (Anthropic managed)">To use EFS again after **Legacy ZDR**, create a new workspace on the **Enterprise Frontier Safeguards** card.</Where>

</Where>

<Where method="api" label="Admin API">

1. Detach your bucket from each workspace.

   If [your organization’s policy](https://platform.claude.com/docs/en/manage-claude/enterprise-frontier-safeguards/setup-console#set-organization-defaults) requires customer-owned storage or requires Anthropic Human Review to be off, change the policy first. Otherwise, the detach can return `workspace_policy_violation`.

   Set each storage field that names your bucket to type `internal`: `safeguards_storage`, `transcripts_storage`, or both in one request. The example sets only `safeguards_storage`, so if `transcripts_storage` also names your bucket, add it to the request. With `safeguards_storage` on `internal`, the workspace leaves Enterprise Frontier Safeguards. Once the change takes effect, its new Sealed Safety Data goes to Anthropic-managed storage, unless the workspace returns to Legacy ZDR. With both fields on `internal`, your bucket receives no more Transcripts or Safety Case files from that workspace.

   The example also sets `human_review` to type `enabled`, because Anthropic can refuse a detach that leaves [Anthropic Human Review](https://platform.claude.com/docs/en/manage-claude/enterprise-frontier-safeguards/human-review-and-access-transparency#turn-off-anthropic-human-review) off:

   <CodeGroup>
     ```bash cURL
     curl https://api.anthropic.com/v1/organizations/workspaces/wrkspc_01AbCdEfGhJkLmNpQrStUvWx \
       -H "authorization: Bearer $ANTHROPIC_AUTH_TOKEN" \
       -H "anthropic-version: 2026-10-21" \
       -H "anthropic-beta: efs-2026-10-01" \
       -H "content-type: application/json" \
       -d '{
         "inference_data_privacy": {
           "safeguards_storage": {
             "type": "internal"
           },
           "human_review": {
             "type": "enabled"
           }
         }
       }'
     ```

     ```bash CLI
     ant beta:organization:workspaces update \
       --workspace-id wrkspc_01AbCdEfGhJkLmNpQrStUvWx \
       --beta efs-2026-10-01 <<YAML
     inference_data_privacy:
       safeguards_storage:
         type: internal
       human_review:
         type: enabled
     YAML
     ```

     ```python Python
     import anthropic

     client = anthropic.Anthropic()

     workspace = client.beta.organization.workspaces.update(
         "wrkspc_01AbCdEfGhJkLmNpQrStUvWx",
         inference_data_privacy={
             "safeguards_storage": {"type": "internal"},
             "human_review": {"type": "enabled"},
         },
         betas=["efs-2026-10-01"],
     )

     privacy = workspace.inference_data_privacy
     if privacy and privacy.safeguards_storage:
         print(f"safeguards_storage: {privacy.safeguards_storage.type}")
     ```

     ```typescript TypeScript
     import Anthropic from "@anthropic-ai/sdk";

     const client = new Anthropic();

     const workspace = await client.beta.organization.workspaces.update(
       "wrkspc_01AbCdEfGhJkLmNpQrStUvWx",
       {
         inference_data_privacy: {
           safeguards_storage: { type: "internal" },
           human_review: { type: "enabled" }
         },
         betas: ["efs-2026-10-01"]
       }
     );

     const type = workspace.inference_data_privacy?.safeguards_storage?.type;
     console.log(`safeguards_storage: ${type}`);
     ```

     ```csharp C#
     using Anthropic;
     using Anthropic.Models.Beta.Organization.Workspaces;

     AnthropicClient client = new();

     var workspace = await client.Beta.Organization.Workspaces.Update(
         "wrkspc_01AbCdEfGhJkLmNpQrStUvWx",
         new()
         {
             InferenceDataPrivacy = new()
             {
                 SafeguardsStorage = new BetaInternalStorageParam(),
                 HumanReview = new() { Type = BetaAnthropicHumanReviewParamType.Enabled },
             },
             Betas = ["efs-2026-10-01"],
         }
     );

     var type = workspace.InferenceDataPrivacy?.SafeguardsStorage?.Type.Raw();
     Console.WriteLine($"safeguards_storage: {type}");
     ```

     ```go Go
     package main

     import (
     	"context"
     	"fmt"
     	"log"

     	"github.com/anthropics/anthropic-sdk-go/v2"
     )

     func main() {
     	client := anthropic.NewClient()

     	internal := anthropic.NewBetaInternalStorageParam()
     	workspace, err := client.Beta.Organization.Workspaces.Update(
     		context.Background(),
     		"wrkspc_01AbCdEfGhJkLmNpQrStUvWx",
     		anthropic.BetaOrganizationWorkspaceUpdateParams{
     			InferenceDataPrivacy: anthropic.BetaInferenceDataPrivacyUpdateParam{
     				SafeguardsStorage: anthropic.BetaStorageMemberParamUnion{OfInternal: &internal},
     				HumanReview: anthropic.BetaAnthropicHumanReviewParam{
     					Type: anthropic.BetaAnthropicHumanReviewParamTypeEnabled,
     				},
     			},
     			Betas: []anthropic.AnthropicBeta{"efs-2026-10-01"},
     		},
     	)
     	if err != nil {
     		log.Fatal(err)
     	}

     	fmt.Printf("safeguards_storage: %s\n", workspace.InferenceDataPrivacy.SafeguardsStorage.Type)
     }
     ```

     ```java Java
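     import com.anthropic.client.AnthropicClient;
     import com.anthropic.client.okhttp.AnthropicOkHttpClient;
     import com.anthropic.models.beta.organization.workspaces.BetaAnthropicHumanReviewParam;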
     import com.anthropic.models.beta.organization.workspaces.BetaInferenceDataPrivacyUpdateParam;
     import com.anthropic.models.beta.organization.workspaces.BetaInternalStorageParam;
     import com.anthropic.models.beta.organization.workspaces.WorkspaceUpdateParams;

     void main() {
         AnthropicClient client = AnthropicOkHttpClient.fromEnv();

         var params = WorkspaceUpdateParams.builder()
             .inferenceDataPrivacy(BetaInferenceDataPrivacyUpdateParam.builder()
                 .safeguardsStorage(BetaInternalStorageParam.builder().build())
                 .humanReview(BetaAnthropicHumanReviewParam.builder()
                     .type(BetaAnthropicHumanReviewParam.Type.ENABLED)
                     .build())
                 .build())
             .addBeta("efs-2026-10-01")
             .build();
         var workspace = client.beta().organization().workspaces()
             .update("wrkspc_01AbCdEfGhJkLmNpQrStUvWx", params);

         IO.println("safeguards_storage: " + workspace.inferenceDataPrivacy()
             .flatMap(privacy -> privacy.safeguardsStorage())
             .map(storage -> storage.type().asString())
             .orElse(null));
     }
     ```

     ```php PHP
     use Anthropic\Client;

     $client = new Client();

     $workspace = $client->beta->organization->workspaces->update(
         workspaceID: 'wrkspc_01AbCdEfGhJkLmNpQrStUvWx',
         inferenceDataPrivacy: [
             'safeguardsStorage' => ['type' => 'internal'],
             'humanReview' => ['type' => 'enabled'],
         ],
         betas: ['efs-2026-10-01'],
     );

     echo "safeguards_storage: {$workspace->inferenceDataPrivacy?->safeguardsStorage?->type}\n";
     ```

     ```ruby Ruby
     require "anthropic"

     client = Anthropic::Client.new

     workspace = client.beta.organization.workspaces.update(
       "wrkspc_01AbCdEfGhJkLmNpQrStUvWx",
       inference_data_privacy: {
         safeguards_storage: {
           type: :internal
         },
         human_review: {
           type: :enabled
         }
       },
       betas: ["efs-2026-10-01"]
     )

     puts "safeguards_storage: #{workspace.inference_data_privacy&.safeguards_storage&.type}"
     ```

     ```rust Rust
     use anthropic::{
         Client,
         types::beta::{
             AnthropicBeta,
             organization::workspaces::{
                 BetaAnthropicHumanReviewParam, BetaAnthropicHumanReviewParamType,
                 BetaInferenceDataPrivacyUpdateParam, BetaStorageMemberParam, WorkspaceUpdateParams,
             },
         },
     };

     #[tokio::main]
     async fn main() -> anthropic::Result<()> {
         let client = Client::from_env()?;

         let storage = BetaStorageMemberParam::internal();
         let review = BetaAnthropicHumanReviewParam::new(BetaAnthropicHumanReviewParamType::Enabled);
         let privacy = BetaInferenceDataPrivacyUpdateParam::new()
             .safeguards_storage(storage)
             .human_review(review);
         let params = WorkspaceUpdateParams::new("wrkspc_01AbCdEfGhJkLmNpQrStUvWx")
             .inference_data_privacy(privacy)
             .add_beta(AnthropicBeta::Efs2026_10_01);
         let workspaces = client.beta().organization().workspaces();
         let workspace = workspaces.update(params).await?;

         if let Some(privacy) = workspace.inference_data_privacy
             && let Some(storage) = privacy.safeguards_storage
         {
             println!("safeguards_storage: {}", storage.kind());
         }
         Ok(())
     }
     ```
   </CodeGroup>

   After you detach the last workspace, your bucket’s status becomes `draining`.

</Where>

2. Send test requests that contain no sensitive data from each workspace, and rerun the [list command](https://platform.claude.com/docs/en/manage-claude/enterprise-frontier-safeguards/external-storage#confirm-that-objects-arrive) with `--recursive --long` until no new objects arrive. Don’t rely on the **Draining** status for this check, because it can show early and has no end date.
3. Stop any pipeline that applies the Terraform file, because a `terraform apply` creates Anthropic’s grants again. Then talk to your Anthropic account team and wait for their answer. Even after it stops writing, Anthropic needs its access to read what’s stored and to delete what has expired. Once the team confirms that Anthropic has stopped using the bucket, remove only Anthropic’s grants, passing the same variable values as your last apply:

```bash
terraform destroy \
  -target=google_storage_bucket_iam_member.object \
  -target=google_storage_bucket_iam_member.list \
  -target=google_storage_bucket_iam_member.bucket \
  -target=google_storage_bucket_iam_member.review_object \
  -target=google_storage_bucket_iam_member.review_bucket \
  -var "project_id=acme-claude-storage" \
  -var "project_number=123456789012" \
  -var "organization_id=8a3f2c1e-5b7d-4e9a-a1c6-2f4e8d0b7c35" \
  -var "bucket_name=acme-claude-retention" \
  -var "region=us-east5"
```
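A targeted destroy also removes any resource that depends on a target, so you may want to check the plan with a script instead of by eye. This is a minimal sketch, assuming you first save the plan with `terraform plan -destroy -out=revoke.tfplan` (same `-target` and `-var` flags) and export it with `terraform show -json revoke.tfplan > revoke.json`. The file names, the script name `check_plan.py`, and the function name are hypothetical.

```python
import json
import sys

# The only resource type this plan is allowed to destroy.
ALLOWED_TYPE = "google_storage_bucket_iam_member"


def unexpected_changes(plan):
    """Hypothetical helper: list every change that isn't a delete of an allowed grant."""
    problems = []
    for resource in plan.get("resource_changes", []):
        actions = resource["change"]["actions"]
        # "no-op" and "read" leave infrastructure untouched.
        if actions in (["no-op"], ["read"]):
            continue
        # Flags creates, updates, replacements, and deletes of any other type.
        if actions != ["delete"] or resource["type"] != ALLOWED_TYPE:
            problems.append(f"{resource['address']}: {', '.join(actions)}")
    return problems


if __name__ == "__main__" and len(sys.argv) > 1:
    # Assumption: the argument is the output of `terraform show -json`.
    with open(sys.argv[1], encoding="utf-8") as plan_file:
        found = unexpected_changes(json.load(plan_file))
    for problem in found:
        print(f"unexpected change: {problem}", file=sys.stderr)
    sys.exit(1 if found else 0)
```

Running `python check_plan.py revoke.json && terraform apply revoke.tfplan` applies the saved plan only when the check passes, so the plan you reviewed is the one that runs.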

The destroy plan must add nothing, change nothing, and destroy only `google_storage_bucket_iam_member` resources. Disabling the key doesn’t end Anthropic’s access, because Anthropic’s accounts can still list and delete objects.
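The step 2 check, waiting until no new objects arrive, can also be scripted by comparing repeated listings. This is a minimal sketch, assuming the list command is `gcloud storage ls` and that each object in its `--long` output is one line containing a `gs://` URL. The function names, the 10-minute interval, and the six quiet checks are illustrative assumptions, not values Anthropic specifies.

```python
import subprocess
import sys
import time


def object_lines(listing):
    """Keep object rows; skip folder headers (ending in ':' or '/') and the total line."""
    return {
        line.strip()
        for line in listing.splitlines()
        if "gs://" in line and not line.rstrip().endswith((":", "/"))
    }


def list_bucket(bucket):
    # Assumption: the list command is `gcloud storage ls`.
    result = subprocess.run(
        ["gcloud", "storage", "ls", "--recursive", "--long", f"gs://{bucket}"],
        capture_output=True, text=True, check=True,
    )
    return object_lines(result.stdout)


def wait_until_quiet(snapshot, quiet_checks=6, interval_s=600):
    """Hypothetical helper: return the number of new rows seen before the bucket went quiet."""
    seen = set(snapshot())
    quiet = 0
    new_total = 0
    while quiet < quiet_checks:  # Both defaults are illustrative assumptions.
        time.sleep(interval_s)
        # Set difference ignores deleted objects and reports only new rows.
        new = snapshot() - seen
        for row in sorted(new):
            print(f"new: {row}")
        seen |= new
        new_total += len(new)
        # Any new row restarts the quiet count.
        quiet = 0 if new else quiet + 1
    return new_total


if __name__ == "__main__" and len(sys.argv) > 1:
    wait_until_quiet(lambda: list_bucket(sys.argv[1]))
```

Keep sending test requests from each workspace while the script runs, because a quiet bucket means little if no requests were made. A quiet result doesn’t replace the confirmation from your Anthropic account team.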

</Where>
