---
title: Customer eligibility rules for Enterprise Frontier Safeguards
url: https://platform.claude.com/docs/en/manage-claude/enterprise-frontier-safeguards/platforms-eligibility-rules
description: How written criteria and your mark work, and how to serve customers who don't get Enterprise Frontier Safeguards.
---

Not every customer can get [Enterprise Frontier Safeguards (EFS)](https://platform.claude.com/docs/en/manage-claude/enterprise-frontier-safeguards/platforms) through you. When you [onboard a customer](https://platform.claude.com/docs/en/manage-claude/enterprise-frontier-safeguards/platforms-onboard), these rules set how you establish their eligibility and how you serve them without EFS.

## Criteria that Anthropic approved in writing

If Anthropic approved your eligibility criteria in writing, apply them to the customer first. Record the criteria, the date, and the result. If the customer meets them and has a [direct agreement with you](https://platform.claude.com/docs/en/manage-claude/enterprise-frontier-safeguards/platforms-onboard#check-eligibility), [mark the customer as eligible](https://platform.claude.com/docs/en/manage-claude/enterprise-frontier-safeguards/platforms-onboard#mark-eligible) without checking Anthropic’s eligibility list. If they don’t meet the criteria, check the [eligibility list](https://platform.claude.com/docs/en/manage-claude/enterprise-frontier-safeguards/platforms-onboard#check-eligibility) next.
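
The following minimal sketch shows one way to record the check and pick the next step. `CriteriaCheck`, `NextStep`, and `next_step` are hypothetical names for your own code, not part of any SDK. The sketch also assumes that a customer who meets the criteria without a direct agreement stays unmarked.

```python
from dataclasses import dataclass
from datetime import date
from enum import Enum


class NextStep(Enum):  # Hypothetical labels for your onboarding flow
    MARK = "mark the customer as eligible"
    CHECK_LIST = "check Anthropic's eligibility list"
    HOLD = "leave the customer unmarked"


@dataclass(frozen=True)
class CriteriaCheck:
    """Hypothetical record of the criteria, the date, and the result."""

    criteria: str
    checked_on: date
    met: bool


def next_step(check: CriteriaCheck, has_direct_agreement: bool) -> NextStep:
    if not check.met:
        # The criteria didn't establish eligibility, so fall back to the list.
        return NextStep.CHECK_LIST
    if has_direct_agreement:
        # Criteria met and direct agreement in place: the list isn't needed.
        return NextStep.MARK
    # Assumption: without a direct agreement, don't mark the customer.
    return NextStep.HOLD
```

Passing the stored record into the decision means that every mark traces back to a dated result.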

## Your mark and verification links

For a customer you marked, Anthropic accepts your mark in place of its own verification. On Claude Platform, you don’t create or send that customer a verification link for EFS. You also don’t need the [Verification Portal](https://portal.anthropic.com) link that the Claude Console might display when you add or mark a user profile.

## Customers who apply to Anthropic

If Anthropic told you that your customers apply directly, you don’t get the eligibility list or mark customers. On this path, each customer must hold their own bucket and key. Each customer also reviews their own Safety Cases.

For the steps, see [Onboard a customer who applies to Anthropic](https://platform.claude.com/docs/en/manage-claude/enterprise-frontier-safeguards/platforms-onboard#customers-who-apply).
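
As a rough sketch, you could check these conditions against your own records before you onboard a customer on this path. `DirectApplicant`, its fields, and `setup_problems` are hypothetical names.

```python
from dataclasses import dataclass


@dataclass(frozen=True)
class DirectApplicant:
    """Hypothetical record for a customer who applies to Anthropic."""

    holds_own_bucket: bool
    holds_own_key: bool
    reviews_own_safety_cases: bool
    marked_by_you: bool


def setup_problems(customer: DirectApplicant) -> list[str]:
    """Return one message per unmet condition, or an empty list if all are met."""
    checks = [
        (customer.holds_own_bucket, "customer must hold their own bucket"),
        (customer.holds_own_key, "customer must hold their own key"),
        (customer.reviews_own_safety_cases, "customer must review their own Safety Cases"),
        (not customer.marked_by_you, "you don't mark customers on this path"),
    ]
    return [message for ok, message in checks if not ok]
```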

## One request that creates and marks

To create and mark a [user profile](https://platform.claude.com/docs/en/manage-claude/enterprise-frontier-safeguards/platforms#how-it-works) in one request, add two things to the [create request](https://platform.claude.com/docs/en/manage-claude/user-profiles/attribute-requests#send-the-create-request):

* The `platform-efs-attestation-2026-11-05` beta
* The `policy_attestations` field (java, php: `policyAttestations`; csharp, go: `PolicyAttestations`) from [Mark each eligible end customer](https://platform.claude.com/docs/en/manage-claude/user-profiles/check-eligibility#mark-each-eligible-end-customer)

Both are the same for EFS and for zero data retention (ZDR). In the SDK and the CLI, call the beta create method and pass the beta.
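
If you build the HTTP request yourself, the two additions might look like the following sketch. `add_mark` is a hypothetical helper that only assembles the headers and body and sends nothing. It assumes that betas go in a comma-separated `anthropic-beta` header and that `policy_attestations` is a top-level body field. Take the value itself from the linked page.

```python
from typing import Any

ATTESTATION_BETA = "platform-efs-attestation-2026-11-05"


def add_mark(
    headers: dict[str, str],
    body: dict[str, Any],
    policy_attestations: Any,
) -> tuple[dict[str, str], dict[str, Any]]:
    """Hypothetical helper: return copies of a create request that also mark."""
    # Assumption: betas are a comma-separated list in the anthropic-beta header.
    existing = headers.get("anthropic-beta", "").split(",")
    betas = [beta.strip() for beta in existing if beta.strip()]
    if ATTESTATION_BETA not in betas:
        betas.append(ATTESTATION_BETA)

    new_headers = {**headers, "anthropic-beta": ",".join(betas)}
    # Assumption: the field sits at the top level of the body.
    new_body = {**body, "policy_attestations": policy_attestations}
    return new_headers, new_body
```

The helper appends to the header instead of overwriting it, so any beta that your create request already sends stays in place.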

## Customers without EFS

For a customer who isn’t eligible, or who gets neither EFS nor ZDR from you, create a user profile if they have none, but don’t mark it. Their requests carry the user profile’s ID and go through the [workspace without EFS](https://platform.claude.com/docs/en/manage-claude/enterprise-frontier-safeguards/platforms-set-up#workspace-without-efs).

<Warning>
  If [Access Transparency](https://platform.claude.com/docs/en/manage-claude/access-transparency) is on for the workspace without EFS or your whole organization, Anthropic can refuse these requests, because the user profile isn’t approved. Before you send them, ask your Anthropic account team how to serve these customers.
</Warning>

Never send these customers’ requests through the workspace with EFS on, because EFS applies to every request there and your bucket holds the resulting safety data. For a customer who’s already on EFS, follow [Move a customer’s traffic off EFS](https://platform.claude.com/docs/en/manage-claude/enterprise-frontier-safeguards/platforms-offboard#move-off-efs).
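
The following minimal sketch puts these rules into one routing step. Every name in it is hypothetical, including the workspace label and the `create_unmarked_profile` callback, which stands in for your own create request without the mark.

```python
from dataclasses import dataclass
from typing import Callable, Optional

WORKSPACE_WITHOUT_EFS = "workspace-without-efs"  # Hypothetical label


class RoutingHold(Exception):
    """Hypothetical signal that a step must happen before traffic flows."""


@dataclass(frozen=True)
class Route:
    workspace: str
    user_profile_id: str


def route_without_efs(
    profile_id: Optional[str],
    create_unmarked_profile: Callable[[], str],
    already_on_efs: bool,
    access_transparency_on: bool,
    account_team_advised: bool,
) -> Route:
    if already_on_efs:
        raise RoutingHold("follow the steps to move traffic off EFS")
    if access_transparency_on and not account_team_advised:
        # Anthropic can refuse these requests, so ask before sending them.
        raise RoutingHold("ask your Anthropic account team first")
    if profile_id is None:
        # Create the user profile, but don't mark it.
        profile_id = create_unmarked_profile()
    return Route(WORKSPACE_WITHOUT_EFS, profile_id)
```

The function takes no workspace parameter, so a caller can’t use it to send this traffic through the workspace with EFS on.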

## Customers who get ZDR instead of EFS

ZDR uses the same mark as EFS, but it has its own terms and workspace. To set up both and mark an eligible customer, follow [Check which end customers are eligible](https://platform.claude.com/docs/en/manage-claude/user-profiles/check-eligibility). If your customers apply to Anthropic directly, follow [Let end customers apply for zero data retention](https://platform.claude.com/docs/en/manage-claude/user-profiles/end-customer-applications) instead.

Anthropic can decline or withdraw ZDR for a customer you marked, and the workspace for ZDR traffic might still serve their requests with no error. Because ZDR and EFS share the mark, the customer’s status appears in `programs.efs.status` (csharp, go: `Programs.Efs.Status`). [Track the status on a schedule](https://platform.claude.com/docs/en/manage-claude/enterprise-frontier-safeguards/platforms-manage-customers#respond-to-status-changes), and act on these results:

| Status | What to do |
| ----- | ----- |
| `rejected` | Stop ZDR, [remove their mark](https://platform.claude.com/docs/en/manage-claude/user-profiles/check-eligibility#remove-a-mark), and treat them as a [customer without EFS](https://platform.claude.com/docs/en/manage-claude/enterprise-frontier-safeguards/platforms-eligibility-rules#customers-without-efs). |
| `active`, but the [`data_retention_exemption` feature](https://platform.claude.com/docs/en/manage-claude/enterprise-frontier-safeguards/platforms-status-fields-and-events#programs-field) stays `inactive` for more than a few minutes | Stop ZDR.<br />Keep the mark, because removing it ends their EFS approval. |
| `pending` after it was `active` | Stop ZDR. |

To stop ZDR, move the customer’s requests for models under your ZDR terms to [30-day retention](https://platform.claude.com/docs/en/manage-claude/user-profiles/check-eligibility#separate-eligible-traffic). The status doesn’t show every refusal, so also stop ZDR whenever Anthropic tells you to.
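
A scheduled check could map each result in the table to actions as in the following sketch. `Actions`, `zdr_actions`, and the parameter names are hypothetical. You pass in your own `grace_period` for “a few minutes,” and the sketch removes the mark only for `rejected`, the one result where the table says to remove it.

```python
from dataclasses import dataclass
from datetime import timedelta
from typing import Optional


@dataclass(frozen=True)
class Actions:
    """Hypothetical result of one scheduled check."""

    stop_zdr: bool = False  # Move requests to 30-day retention
    remove_mark: bool = False
    treat_as_without_efs: bool = False


def zdr_actions(
    status: str,  # Value of programs.efs.status
    was_active: bool,  # From your own history of earlier checks
    exemption_inactive_for: Optional[timedelta],  # None unless inactive
    grace_period: timedelta,  # Your value for "a few minutes"
    told_to_stop: bool = False,  # Anthropic told you to stop ZDR
) -> Actions:
    if status == "rejected":
        return Actions(stop_zdr=True, remove_mark=True, treat_as_without_efs=True)
    if (
        status == "active"
        and exemption_inactive_for is not None
        and exemption_inactive_for > grace_period
    ):
        # Keep the mark: removing it ends the EFS approval.
        return Actions(stop_zdr=True)
    if status == "pending" and was_active:
        return Actions(stop_zdr=True)
    # The status doesn't show every refusal, so honor a direct instruction.
    return Actions(stop_zdr=told_to_stop)
```

Two rows of the table depend on history: whether the status was `active` before, and how long `data_retention_exemption` has been `inactive`. A check like this one therefore needs the results of earlier runs, not only the latest value.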

## Customers who serve Claude to their own customers

If a customer serves Claude to their own customers, the [onboarding steps](https://platform.claude.com/docs/en/manage-claude/enterprise-frontier-safeguards/platforms-onboard) can set up EFS only for that customer’s internal use. If they’re eligible and want EFS, have them tell you which requests are internal. To ask about EFS for their own customers, contact your Anthropic account team.

Use two user profiles for this customer, and record which is which:

* **Internal use:** Send these requests through a workspace with EFS on, using a user profile that you set up through the onboarding steps for this use only.
* **Their own customers:** Send these requests through the workspace without EFS, using the other user profile. Treat those customers together as one [customer without EFS](https://platform.claude.com/docs/en/manage-claude/enterprise-frontier-safeguards/platforms-eligibility-rules#customers-without-efs).
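
The split might look like the following minimal sketch, assuming that the customer labels each internal request. The class, the function, and the workspace labels are hypothetical, and treating unlabeled requests as non-internal is an assumption.

```python
from dataclasses import dataclass
from typing import Optional

WORKSPACE_WITH_EFS = "workspace-with-efs"  # Hypothetical label
WORKSPACE_WITHOUT_EFS = "workspace-without-efs"  # Hypothetical label


@dataclass(frozen=True)
class ProfilePair:
    """Hypothetical record of which user profile serves which traffic."""

    internal_profile_id: str  # Onboarded for internal use only
    downstream_profile_id: str  # Shared by all of their own customers

    def __post_init__(self) -> None:
        if self.internal_profile_id == self.downstream_profile_id:
            raise ValueError("use two separate user profiles")


def route(pair: ProfilePair, is_internal: Optional[bool]) -> tuple[str, str]:
    """Return the (workspace, user profile ID) pair for one request."""
    if is_internal is True:
        return WORKSPACE_WITH_EFS, pair.internal_profile_id
    # Assumption: a request with no label isn't treated as internal.
    return WORKSPACE_WITHOUT_EFS, pair.downstream_profile_id
```

Choosing the workspace and the user profile together keeps either profile from ending up in the wrong workspace.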

## Reference

<CardGroup cols={2}>
  <Card title="Workspace and platform rules" icon="sitemap" href="https://platform.claude.com/docs/en/manage-claude/enterprise-frontier-safeguards/platforms-workspace-rules">
    Credentials, Access Transparency, and other platforms.
  </Card>

  <Card title="Status fields and events" icon="book" href="https://platform.claude.com/docs/en/manage-claude/enterprise-frontier-safeguards/platforms-status-fields-and-events">
    Status values, features, and the change event.
  </Card>
</CardGroup>

## Related topics

<CardGroup cols={2}>
  <Card title="Onboard a customer" icon="check" href="https://platform.claude.com/docs/en/manage-claude/enterprise-frontier-safeguards/platforms-onboard">
    Get a customer’s user profile approved.
  </Card>

  <Card title="End EFS for a customer" icon="lock" href="https://platform.claude.com/docs/en/manage-claude/enterprise-frontier-safeguards/platforms-offboard">
    Move traffic, remove the mark, or delete the user profile.
  </Card>
</CardGroup>