---
title: End Enterprise Frontier Safeguards for a customer
url: https://platform.claude.com/docs/en/manage-claude/enterprise-frontier-safeguards/platforms-offboard
description: Move a customer's traffic, end Enterprise Frontier Safeguards for them, or delete their user profile.
---

To end [Enterprise Frontier Safeguards (EFS)](https://platform.claude.com/docs/en/manage-claude/enterprise-frontier-safeguards/platforms) for a customer, move their traffic off EFS. Then, unless you’ll serve them with zero data retention (ZDR), remove the [eligibility mark](https://platform.claude.com/docs/en/manage-claude/enterprise-frontier-safeguards/platforms-onboard#mark-eligible) from their [user profile](https://platform.claude.com/docs/en/manage-claude/enterprise-frontier-safeguards/platforms#how-it-works). Deleting the user profile also removes the mark.
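
The following minimal sketch shows how that choice branches. The function name, its parameters, and the action strings are hypothetical. It only lists actions in order and makes no API calls.

```python
# Hypothetical helper: the names and action strings are illustrative, not part of any API.
def offboarding_plan(keeps_zdr: bool, delete_profile: bool = False) -> list[str]:
    """Return the actions that end EFS for one customer, in order."""
    plan = ["move traffic off EFS"]
    if delete_profile:
        if keeps_zdr:
            # Deleting removes the mark, so a ZDR customer needs a new profile first.
            plan.append("move to a new, approved user profile")
        plan.append("delete user profile")
    elif not keeps_zdr:
        # ZDR relies on the same mark, so remove it only for other customers.
        plan.append("remove eligibility mark")
    return plan
```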

## Move a customer’s traffic off EFS

The [workspace without EFS](https://platform.claude.com/docs/en/manage-claude/enterprise-frontier-safeguards/platforms-set-up#workspace-without-efs) doesn’t use a customer’s own bucket or key. It applies its own storage, retention, and [Anthropic Human Review](https://platform.claude.com/docs/en/manage-claude/enterprise-frontier-safeguards/human-review-and-access-transparency#turn-off-anthropic-human-review) settings. For a customer with a [customer-held bucket](https://platform.claude.com/docs/en/manage-claude/enterprise-frontier-safeguards/platforms#choose-who-holds-keys-and-buckets), that bucket and any key stay attached to their [linked workspace](https://platform.claude.com/docs/en/manage-claude/enterprise-frontier-safeguards/platforms-customer-bucket-set-up#link-a-workspace).

These steps move a customer’s traffic:

<Steps>
  <Step title="Check for refusals">
    Read [how to serve customers without EFS](https://platform.claude.com/docs/en/manage-claude/enterprise-frontier-safeguards/platforms-eligibility-rules#customers-without-efs). After the customer’s approval ends, the workspace without EFS can also refuse their requests.
  </Step>

  <Step title="Ask the customer">
    If the customer holds their own bucket, ask them before you move their traffic.
  </Step>

  <Step title="Move the requests">
    Send their requests through the workspace without EFS, and keep sending their user profile ID. For a customer moving to ZDR, use the [workspace for ZDR traffic](https://platform.claude.com/docs/en/manage-claude/user-profiles/check-eligibility#separate-eligible-traffic) unless the [rules for stopping ZDR](https://platform.claude.com/docs/en/manage-claude/enterprise-frontier-safeguards/platforms-eligibility-rules#customers-with-zdr) apply.
  </Step>
</Steps>
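
The last two steps can be sketched as a routing rule in your own code. The `Customer` fields, the function, and the workspace labels are hypothetical.

```python
from dataclasses import dataclass


# Hypothetical record: these fields come from your own system, not from the API.
@dataclass(frozen=True)
class Customer:
    user_profile_id: str
    holds_own_bucket: bool = False
    asked_about_move: bool = False
    moving_to_zdr: bool = False
    zdr_stop_rules_apply: bool = False


def route_off_efs(customer: Customer) -> dict[str, str]:
    """Pick the workspace for a customer's requests after they leave EFS."""
    # Ask a customer who holds their own bucket before you move their traffic.
    if customer.holds_own_bucket and not customer.asked_about_move:
        raise ValueError("ask the customer before moving their traffic")

    # Use the workspace for ZDR traffic unless the rules for stopping ZDR apply.
    use_zdr = customer.moving_to_zdr and not customer.zdr_stop_rules_apply
    return {
        "workspace": "zdr" if use_zdr else "without_efs",
        # The user profile ID stays on every request, whichever workspace serves it.
        "user_profile_id": customer.user_profile_id,
    }
```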

## Remove the mark and keep the user profile

One eligibility mark covers both EFS and ZDR. If you’ll serve the customer with ZDR, keep the mark and only [move their traffic off EFS](https://platform.claude.com/docs/en/manage-claude/enterprise-frontier-safeguards/platforms-offboard#move-off-efs).

For any other customer, these steps end EFS:

<Steps>
  <Step title="Move the traffic">
    Follow [Move a customer’s traffic off EFS](https://platform.claude.com/docs/en/manage-claude/enterprise-frontier-safeguards/platforms-offboard#move-off-efs).
  </Step>

  <Step title="Remove the mark">
    Turn off **EFS eligible** on their user profile in the Claude Console, or [remove the mark with the API](https://platform.claude.com/docs/en/manage-claude/user-profiles/check-eligibility#remove-a-mark). That section describes ZDR, but the request is the same for EFS.
  </Step>

  <Step title="Check the status">
    Retrieve their user profile. `programs.efs` (csharp, go: `Programs.Efs`) usually becomes `null` (python, rust: `None`; ruby: `nil`; java: `Optional.empty()`) within seconds. If it still has a value after 10 minutes, some features might still be in effect, so contact your Anthropic account team.

    If Anthropic also approved [the customer’s own application](https://platform.claude.com/docs/en/manage-claude/enterprise-frontier-safeguards/platforms-eligibility-rules#customers-who-apply), `programs.efs` (csharp, go: `Programs.Efs`) can keep or regain its value, because removing your mark doesn’t end that approval. In that case, moving the traffic is what ends EFS for the requests you send.
  </Step>
</Steps>
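
The status check can be sketched as a polling loop with the 10-minute limit. It assumes a hypothetical `fetch_profile` function, which you supply, that returns the user profile as parsed JSON. The function name, the result strings, and the 5-second interval are also assumptions.

```python
import time
from collections.abc import Callable


def check_efs_status(
    fetch_profile: Callable[[], dict],  # Hypothetical: returns the profile as parsed JSON.
    own_application_approved: bool,
    timeout_s: float = 600,  # 10 minutes
    interval_s: float = 5,  # Assumed polling interval.
) -> str:
    """Poll until programs.efs is null, or explain why it still has a value."""
    deadline = time.monotonic() + timeout_s
    while True:
        if fetch_profile()["programs"]["efs"] is None:
            return "cleared"
        if time.monotonic() >= deadline:
            break
        time.sleep(interval_s)

    # The customer's own approval outlasts your mark, so a value is expected here.
    if own_application_approved:
        return "own_approval_remains"
    return "contact_account_team"
```

For a customer whose own application was approved, `cleared` might not be final, because the value can return.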

## Delete a customer’s user profile

The API refuses to [delete a user profile](https://platform.claude.com/docs/en/manage-claude/user-profiles/manage-profiles#delete-a-profile) until you archive every [workspace linked to the user profile](https://platform.claude.com/docs/en/manage-claude/enterprise-frontier-safeguards/platforms-customer-bucket-set-up#link-a-workspace).

If you still serve the customer, keep their existing user profile. If you must replace it, stay within the [limit on changes](https://platform.claude.com/docs/en/manage-claude/enterprise-frontier-safeguards/platforms-onboard#mark-eligible). Deleting a user profile removes the mark, so if the customer keeps ZDR, first move them to a new, approved user profile.

<Warning>
  Archiving can’t be undone. It stops requests, though not always immediately. It doesn’t delete the workspace’s files or message batch results, and you can’t download or delete them after you archive.
</Warning>
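
Because archiving is permanent, a check before you archive can catch unfinished work. This minimal sketch assumes that you track each file or message batch result in your own inventory. The `StoredItem` fields and the function name are hypothetical.

```python
from dataclasses import dataclass


# Hypothetical inventory entry for one file or message batch result.
@dataclass(frozen=True)
class StoredItem:
    name: str
    needed: bool = False
    downloaded: bool = False
    must_erase: bool = False
    deleted: bool = False


def archive_blockers(items: list[StoredItem]) -> list[str]:
    """List the actions that become impossible after the workspace is archived."""
    blockers = []
    for item in items:
        # List the download first so that a needed item is saved before it is erased.
        if item.needed and not item.downloaded:
            blockers.append(f"download {item.name}")
        if item.must_erase and not item.deleted:
            blockers.append(f"delete {item.name}")
    return blockers
```

Archive the workspace only when the list is empty.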

These steps delete a user profile that has a linked workspace:

<Steps>
  <Step title="Stop requests and close Safety Cases">
    Stop every request that carries the user profile ID. Then have the customer [respond to open Safety Cases](https://platform.claude.com/docs/en/manage-claude/enterprise-frontier-safeguards/flagged-cases#respond-to-a-case), and wait until the cases close. After the bucket is detached, Anthropic might not read a response.
  </Step>

  <Step title="Save or delete files">
    Download the files and results that you need, and delete those that you must erase.
  </Step>

  <Step title="Archive the workspaces">
    [Archive each linked workspace](https://platform.claude.com/docs/en/manage-claude/workspaces#archive-a-workspace), following the [steps for an attached user profile](https://platform.claude.com/docs/en/manage-claude/user-profiles/manage-profiles#if-the-user-profile-is-attached-to-a-workspace). Archiving detaches the workspace’s bucket.
  </Step>

  <Step title="Wait for the bucket">
    If a bucket was attached, wait 3 hours after you archive the workspace. The API refuses the delete request until then.
  </Step>

  <Step title="Delete the user profile">
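    Send the [delete request](https://platform.claude.com/docs/en/manage-claude/user-profiles/manage-profiles#delete-a-profile).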
  </Step>
</Steps>
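
The two conditions that block the delete request, an unarchived workspace and the 3-hour wait, can be sketched as one check. The `LinkedWorkspace` fields and the function name are hypothetical, and the sketch assumes that the wait starts when the workspace is archived.

```python
from dataclasses import dataclass
from datetime import datetime, timedelta
from typing import Optional

BUCKET_WAIT = timedelta(hours=3)


# Hypothetical record of a workspace linked to the user profile.
@dataclass(frozen=True)
class LinkedWorkspace:
    had_bucket: bool
    archived_at: Optional[datetime] = None  # None means not archived yet.


def can_delete_profile(workspaces: list[LinkedWorkspace], now: datetime) -> bool:
    """Return True when no linked workspace should still block the delete request."""
    for workspace in workspaces:
        if workspace.archived_at is None:
            return False
        # Assumption: the 3 hours count from the time of archiving.
        if workspace.had_bucket and now < workspace.archived_at + BUCKET_WAIT:
            return False
    return True
```

A local check like this only avoids early attempts. The API decides whether the delete succeeds, so handle a refusal even when the check passes.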

Have the customer keep the bucket, any key, and Anthropic’s access to both, as described in [Change or stop using your bucket](https://platform.claude.com/docs/en/manage-claude/enterprise-frontier-safeguards/external-storage-manage?cloud=claude#change-or-stop-using-your-bucket). Talk to your Anthropic account team before the customer removes that access.

## Related topics

<CardGroup cols={3}>
  <Card title="Customer eligibility rules" icon="list" href="https://platform.claude.com/docs/en/manage-claude/enterprise-frontier-safeguards/platforms-eligibility-rules">
    Approved criteria, marks, and customers without EFS.
  </Card>

  <Card title="Manage customers" icon="sliders" href="https://platform.claude.com/docs/en/manage-claude/enterprise-frontier-safeguards/platforms-manage-customers">
    Approvals, Safety Cases, and failures.
  </Card>

  <Card title="Troubleshooting" icon="wrench" href="https://platform.claude.com/docs/en/manage-claude/enterprise-frontier-safeguards/platforms-troubleshooting">
    Refused changes, missing controls, and error codes.
  </Card>
</CardGroup>