---
title: Get Enterprise Frontier Safeguards for your internal organization
url: https://platform.claude.com/docs/en/manage-claude/enterprise-frontier-safeguards/platforms-internal-organization
description: If you serve Claude to your own customers, get Enterprise Frontier Safeguards for your own internal use of Claude.
---

What if your engineers and analysts use Claude daily, and your security lead wants their prompts under the same safeguards as your customers’? If you [offer Enterprise Frontier Safeguards (EFS) to your customers](https://platform.claude.com/docs/en/manage-claude/enterprise-frontier-safeguards/platforms), you can also get EFS for your internal organization, under the same EFS terms. Your internal organization is the separate organization for your staff’s use of Claude.

If you don’t serve Claude to customers, follow [Set up Enterprise Frontier Safeguards on Claude Platform](https://platform.claude.com/docs/en/manage-claude/enterprise-frontier-safeguards/setup-console) instead. If your customers’ traffic runs on another platform, start from [EFS availability](https://platform.claude.com/docs/en/manage-claude/enterprise-frontier-safeguards/platforms#availability).

<Warning>
  Enterprise Frontier Safeguards is in beta. It’s available under your agreement with Anthropic, such as the Internal use only terms, the [Commercial Terms of Service](https://www.anthropic.com/legal/commercial-terms), and the [Service Specific Terms](https://www.anthropic.com/legal/service-specific-terms).
</Warning>

## Prerequisites

You must be an admin of the organization that carries your customers’ traffic and of every organization you link to it. If you’re an admin of only your internal organization, ask someone who is an admin of both organizations to link it, even if your customers already have EFS. Then, you can set up EFS yourself in the Claude Console.
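
The admin requirement amounts to a set check: the person who links must be an admin of every organization involved. The following is a minimal sketch of that rule, not a call to any Anthropic API. The function `can_link` and the organization names are hypothetical.

```python
# Illustrative only: can_link and the organization names are hypothetical.
def can_link(admin_of: set[str], customer_org: str, orgs_to_link: set[str]) -> bool:
    """Return True if this person is an admin of every organization involved."""
    required = {customer_org} | orgs_to_link
    # The person's admin roles must cover all required organizations.
    return required <= admin_of


# An admin of only the internal organization can't link it.
print(can_link({"internal"}, "customer-traffic", {"internal"}))  # False

# An admin of both organizations can.
print(can_link({"internal", "customer-traffic"}, "customer-traffic", {"internal"}))  # True
```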

## What can block EFS for your internal organization

On Claude Platform, accepting the terms gives EFS access only to organizations that [don’t process protected health information (PHI)](https://platform.claude.com/docs/en/manage-claude/enterprise-frontier-safeguards/setup-console#phi). A Business Associate Agreement (BAA) with Anthropic doesn’t change that. If you have a BAA, EFS isn’t currently available on Claude Models on Google Cloud (Google managed) or Amazon Bedrock.

If your company has both a BAA with Anthropic and Legacy zero data retention (Legacy ZDR), [use EFS in a new organization](https://platform.claude.com/docs/en/manage-claude/enterprise-frontier-safeguards/setup-console#baa). In that case, don’t confirm that your current organization is free of PHI, either in the Verification Portal or through your account team.

Follow these rules to avoid blocking EFS or the link:

* **HIPAA readiness:** Keep [HIPAA readiness](https://platform.claude.com/docs/en/manage-claude/api-and-data-retention#hipaa-readiness) off for your internal organization. Once it’s on, you can’t turn it off, and the organization can’t get EFS.
* **Portal, terms, and ZDR:** Until your internal organization is linked, don’t use it to open the [Verification Portal](https://portal.anthropic.com) or accept terms, and don’t request zero data retention (ZDR) for it. Any of these actions can block the link.
* **Cyber Verification Program:** Linking can also rule out some [Cyber Verification Program](https://support.claude.com/en/articles/14604842) access levels. If you plan to apply for one, ask your Anthropic account team first.
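
You can go through these conditions as a checklist before you link. The following sketch assumes you fill in each answer by hand, and it reads nothing from the Console or the portal. The names `Preflight` and `review`, all field names, and the message strings are hypothetical.

```python
from dataclasses import dataclass


# Illustrative only: the class, fields, and messages are hypothetical.
@dataclass
class Preflight:
    processes_phi: bool = False
    hipaa_readiness_on: bool = False
    company_has_baa: bool = False
    company_has_legacy_zdr: bool = False
    # Actions taken for the internal organization before it was linked.
    opened_portal: bool = False
    accepted_terms: bool = False
    requested_zdr: bool = False
    plans_cyber_verification: bool = False


def review(p: Preflight) -> list[str]:
    """Return one finding for each rule that applies."""
    findings = []
    if p.processes_phi:
        findings.append("PHI: accepting the terms doesn't give access to EFS")
    if p.hipaa_readiness_on:
        findings.append("HIPAA readiness: this organization can't get EFS")
    if p.company_has_baa and p.company_has_legacy_zdr:
        findings.append("BAA and Legacy ZDR: use EFS in a new organization")
    if p.opened_portal or p.accepted_terms or p.requested_zdr:
        findings.append("Pre-link action: the link might be blocked")
    if p.plans_cyber_verification:
        findings.append("Cyber Verification Program: ask your account team first")
    return findings


for finding in review(Preflight(company_has_baa=True, company_has_legacy_zdr=True)):
    print(finding)
```

An empty result means only that none of these listed conditions applies. It doesn’t guarantee access.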

## 1. Create or link your internal organization

<Warning>
  Whether you create a new internal organization or link an existing one, the link between the two organizations can’t be undone.
</Warning>

After the organizations are linked, only someone who is an admin of all the linked organizations can make changes in the Verification Portal.

The organization that carries your customers’ traffic might have [Legacy zero data retention (Legacy ZDR)](https://platform.claude.com/docs/en/manage-claude/enterprise-frontier-safeguards/faq#glossary) turned on for the whole organization. If so, Legacy ZDR is copied to a new internal organization only if you accept the EFS terms before you create that organization.
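
The order of these two events matters. The following minimal sketch expresses it as a timestamp comparison. The function `zdr_copy_possible`, its parameters, and the dates are hypothetical. It checks a required condition only, so rely on what the portal says about the copy.

```python
from datetime import datetime
from typing import Optional


# Illustrative only: the function, parameters, and dates are hypothetical.
def zdr_copy_possible(
    org_wide_legacy_zdr: bool,
    terms_accepted_at: Optional[datetime],
    new_org_created_at: datetime,
) -> bool:
    """Return True if Legacy ZDR could be copied to the new organization."""
    # No copy without organization-wide Legacy ZDR and accepted terms.
    if not org_wide_legacy_zdr or terms_accepted_at is None:
        return False
    # The terms must be accepted before the organization is created.
    return terms_accepted_at < new_org_created_at


created = datetime(2030, 1, 2)
print(zdr_copy_possible(True, datetime(2030, 1, 1), created))  # True
print(zdr_copy_possible(True, datetime(2030, 1, 3), created))  # False
```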

Read [what getting access to EFS changes](https://platform.claude.com/docs/en/manage-claude/enterprise-frontier-safeguards/setup-console#what-getting-access-changes) and [Keep PHI out of EFS](https://platform.claude.com/docs/en/manage-claude/enterprise-frontier-safeguards/setup-console#phi). Then, in the portal, select the organization that carries your customers’ traffic, and follow the setup steps on the **Enterprise Frontier Safeguards** card under **Programs**.

## 2. Wait for any copy of Legacy ZDR

If the portal says it copies ZDR to the organization you create, wait until Legacy ZDR is on for that organization. Requests that you send from that organization before then are retained. Your other organizations aren’t affected.

Until Legacy ZDR is on, don’t set up EFS or a [customer-managed key](https://platform.claude.com/docs/en/manage-claude/enterprise-frontier-safeguards/customer-managed-keys) in that organization, and don’t [turn off Anthropic Human Review](https://platform.claude.com/docs/en/manage-claude/enterprise-frontier-safeguards/human-review-and-access-transparency#turn-off-anthropic-human-review). Any of these actions stops the copy.

To check whether Legacy ZDR is on, switch to your internal organization in the Console and reload its [Data retention](https://platform.claude.com/data-controls/retention) page. Under **Policy for new workspaces**, **Legacy ZDR** replaces **Anthropic managed** once it’s on. If it doesn’t turn on, ask your Anthropic account team.
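
The waiting rules in this step can be sketched as a lookup from an action to its effect on a pending copy. The sketch assumes you copy the **Policy for new workspaces** label from the Console by hand. The function `effect_of`, the action names, and the returned strings are hypothetical.

```python
# Illustrative only: the function, action names, and results are hypothetical.
STOPS_COPY = {
    "set_up_efs",
    "set_up_customer_managed_key",
    "turn_off_human_review",
}


def effect_of(action: str, copy_expected: bool, policy_label: str) -> str:
    """Describe what an action does while a Legacy ZDR copy might be pending."""
    # The copy is pending until the label changes to "Legacy ZDR".
    pending = copy_expected and policy_label != "Legacy ZDR"
    if not pending:
        return "no copy pending"
    if action in STOPS_COPY:
        return "stops the copy"
    if action == "send_request":
        return "request is retained"
    return "not covered by these rules"


print(effect_of("set_up_efs", True, "Anthropic managed"))  # stops the copy
print(effect_of("set_up_efs", True, "Legacy ZDR"))  # no copy pending
```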

## 3. Set up EFS in your internal organization

[Set up EFS](https://platform.claude.com/docs/en/manage-claude/enterprise-frontier-safeguards/setup-console#plan-your-setup) in a new workspace in your internal organization. If the organization has no access to EFS, find your case under [Accept the terms](https://platform.claude.com/docs/en/manage-claude/enterprise-frontier-safeguards/setup-console#accept-the-terms-steps).

If you created your internal organization in the portal, it needs its own credits or a contract before it can send requests. If you also use [US-only inference](https://platform.claude.com/docs/en/manage-claude/data-residency#workspace-level-restrictions), check that each of its workspaces has that setting before you send requests.
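
One way to track these two checks is a short function that lists what’s left before the first request. This is a sketch that assumes you record each workspace’s US-only setting yourself. The function `remaining_tasks`, its parameters, and the workspace names are hypothetical.

```python
# Illustrative only: the function, parameters, and workspace names are hypothetical.
def remaining_tasks(
    created_in_portal: bool,
    has_credits_or_contract: bool,
    uses_us_only: bool,
    workspace_us_only: dict[str, bool],
) -> list[str]:
    """List what to do before sending requests from the internal organization."""
    tasks = []
    # An organization created in the portal needs its own credits or a contract.
    if created_in_portal and not has_credits_or_contract:
        tasks.append("add credits or a contract")
    # US-only inference is checked for each workspace.
    if uses_us_only:
        for name, enabled in workspace_us_only.items():
            if not enabled:
                tasks.append(f"set US-only inference on {name}")
    return tasks


print(remaining_tasks(True, False, True, {"efs": True, "analytics": False}))
# ['add credits or a contract', 'set US-only inference on analytics']
```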

## Verify

Follow [Check your setup](https://platform.claude.com/docs/en/manage-claude/enterprise-frontier-safeguards/setup-console#check-your-setup) in the EFS setup guide.

## Related topics

<CardGroup cols={2}>
  <Card title="Set up your organization" icon="settings" href="https://platform.claude.com/docs/en/manage-claude/enterprise-frontier-safeguards/platforms-set-up">
    Terms, bucket, and workspaces, once.
  </Card>

  <Card title="Troubleshooting" icon="wrench" href="https://platform.claude.com/docs/en/manage-claude/enterprise-frontier-safeguards/platforms-troubleshooting">
    Refused changes, missing controls, and error codes.
  </Card>
</CardGroup>