---
title: Manage customers on Enterprise Frontier Safeguards
url: https://platform.claude.com/docs/en/manage-claude/enterprise-frontier-safeguards/platforms-manage-customers
description: Track approvals, review Safety Cases, trace access records, and respond when a customer's key or bucket fails.
---

Anthropic can withdraw a customer’s approval for [Enterprise Frontier Safeguards (EFS)](https://platform.claude.com/docs/en/manage-claude/enterprise-frontier-safeguards/platforms) and then refuse that customer’s requests in a workspace with EFS on. After you [onboard a customer](https://platform.claude.com/docs/en/manage-claude/enterprise-frontier-safeguards/platforms-onboard), regular checks catch such a change sooner than failed requests do.

## Track approval status

On a schedule, retrieve each customer’s [user profile](https://platform.claude.com/docs/en/manage-claude/enterprise-frontier-safeguards/platforms#how-it-works) and read `programs.efs` (csharp, go: `Programs.Efs`), as in [Wait for Anthropic’s approval](https://platform.claude.com/docs/en/manage-claude/enterprise-frontier-safeguards/platforms-onboard#check-status). [Status change events](https://platform.claude.com/docs/en/manage-claude/enterprise-frontier-safeguards/platforms-manage-customers#receive-status-change-events) let you check sooner but don’t cover every change, so keep the schedule.

| What you read | What to do |
| ----- | ----- |
| `programs.efs.status` (csharp, go: `Programs.Efs.Status`) is `rejected` | [Move the customer’s traffic off EFS](https://platform.claude.com/docs/en/manage-claude/enterprise-frontier-safeguards/platforms-offboard#move-off-efs). |
| `programs.efs` (csharp, go: `Programs.Efs`) is `null` (python, rust: `None`; ruby: `nil`; java: `Optional.empty()`) after you removed the [eligibility mark](https://platform.claude.com/docs/en/manage-claude/enterprise-frontier-safeguards/platforms-onboard#mark-eligible) | No action is needed. This is expected. |
| `programs.efs` (csharp, go: `Programs.Efs`) is `null` (python, rust: `None`; ruby: `nil`; java: `Optional.empty()`), and you didn’t remove the mark | Follow [A customer has no status](https://platform.claude.com/docs/en/manage-claude/enterprise-frontier-safeguards/platforms-troubleshooting#no-status). |
| A [feature you rely on](https://platform.claude.com/docs/en/manage-claude/enterprise-frontier-safeguards/platforms-status-fields-and-events#programs-field) is `inactive` | If you didn’t remove the mark, ask your Anthropic account team. |

For a customer who gets zero data retention (ZDR) instead of EFS, follow the [rules for stopping ZDR](https://platform.claude.com/docs/en/manage-claude/enterprise-frontier-safeguards/platforms-eligibility-rules#customers-with-zdr) in place of the `rejected` and `inactive` rows.
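The table and the ZDR exception can be sketched as one decision function. This minimal sketch assumes the user profile is already parsed from JSON into a dict, and that you track `removed_mark`, `gets_zdr`, and the states of the features you rely on yourself. The function name, its parameters, the returned labels, and the order in which the rows are checked are hypothetical.

```python
from typing import Any


def next_action(
    profile: dict[str, Any],
    removed_mark: bool,
    gets_zdr: bool,
    feature_states: list[str],
) -> str:
    """Map a retrieved user profile to a follow-up label (hypothetical helper).

    Assumption: removed_mark, gets_zdr, and feature_states come from your own
    records and parsing. The row precedence below is also an assumption.
    """
    efs = profile["programs"]["efs"]
    rejected = efs is not None and efs["status"] == "rejected"
    feature_inactive = "inactive" in feature_states

    # ZDR customers follow the ZDR rules instead of the rejected and inactive rows.
    if gets_zdr and (rejected or feature_inactive):
        return "follow_zdr_rules"
    # A missing status is expected only after you removed the eligibility mark.
    if efs is None:
        return "none" if removed_mark else "troubleshoot_no_status"
    if rejected:
        return "move_off_efs"
    if feature_inactive and not removed_mark:
        return "ask_account_team"
    return "none"
```

Because the function reads only its arguments, a scheduled check and an event handler can share it.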

### Receive status change events

Organization webhooks are available only on Claude Platform, and an organization approved to offer EFS usually doesn’t need to request access to them. These steps get you an event when a customer’s status might have changed:

<Steps>
  <Step title="Subscribe to the event">
    Subscribe an organization webhook endpoint to **Program status updated** in the Claude Console, or list `user_profile.program_status_updated` in `enabled_events` (java, php: `enabledEvents`; csharp, go: `EnabledEvents`) with the API. For registering an endpoint, verifying signatures, and handling duplicate events, follow [Organization webhooks](https://platform.claude.com/docs/en/manage-claude/organization-webhooks).
  </Step>

  <Step title="Handle each event">
    On each event, retrieve the user profile that `data.user_profile_id` names, and act on its `programs.efs` (csharp, go: `Programs.Efs`) as in [Track approval status](https://platform.claude.com/docs/en/manage-claude/enterprise-frontier-safeguards/platforms-manage-customers#respond-to-status-changes). The status you retrieve can be newer than the event. A 404 error on the retrieve request means the user profile was deleted.
  </Step>
</Steps>
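The event handling step can be sketched as follows. This minimal sketch assumes you have already verified the signature, dropped duplicates, and parsed the event into a dict. `retrieve_profile`, `ProfileNotFoundError`, and the returned labels are hypothetical stand-ins for your own client code, not SDK names.

```python
from typing import Any, Callable, Optional


class ProfileNotFoundError(Exception):
    """Hypothetical error that your retrieve function raises on a 404."""


def handle_status_event(
    event: dict[str, Any],
    retrieve_profile: Callable[[str], dict[str, Any]],
) -> tuple[str, Optional[dict[str, Any]]]:
    """Return a label and the current programs.efs value (hypothetical helper).

    Assumption: the event is already verified and deduplicated.
    """
    profile_id = event["data"]["user_profile_id"]
    try:
        # Read the status from the profile, because it can be newer than the event.
        profile = retrieve_profile(profile_id)
    except ProfileNotFoundError:
        # A 404 means the user profile was deleted.
        return ("deleted", None)
    return ("found", profile["programs"]["efs"])
```

The label keeps a deleted profile distinct from a profile whose `programs.efs` is `None`, since the two call for different follow-up.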

The [status change event reference](https://platform.claude.com/docs/en/manage-claude/enterprise-frontier-safeguards/platforms-status-fields-and-events#status-change-events) lists the event’s fields and the changes it doesn’t report. If registering an endpoint returns a 403 or 404 error, follow the [webhook registration fixes](https://platform.claude.com/docs/en/manage-claude/enterprise-frontier-safeguards/platforms-troubleshooting#webhook-errors).

## Use the newest eligibility list

[Check for a new version](https://platform.claude.com/docs/en/manage-claude/user-profiles/check-eligibility#when-theres-a-new-version) of the [eligibility list](https://platform.claude.com/docs/en/manage-claude/enterprise-frontier-safeguards/platforms-onboard#check-eligibility), and use it for customers you haven’t marked yet.

A customer who was eligible when you first served them with EFS stays eligible even if a later version of the list drops them, unless Anthropic tells you otherwise.
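One way to apply these rules is sketched here. It assumes you have reduced the newest list to a set of keys that match your own customer records, and it checks every customer you haven’t marked yet against that set. The `Customer` fields and `is_eligible` are hypothetical names, and the list’s real format may differ.

```python
from dataclasses import dataclass


@dataclass(frozen=True)
class Customer:
    """Hypothetical record from your own system."""

    list_key: str  # Assumption: a key you can match against the list.
    eligible_when_first_served: bool
    told_ineligible_by_anthropic: bool = False


def is_eligible(customer: Customer, newest_list: set[str]) -> bool:
    """Apply the eligibility rules to one customer (hypothetical helper)."""
    # A notice from Anthropic overrides earlier eligibility.
    if customer.told_ineligible_by_anthropic:
        return False
    # Eligibility at first service carries over, even off the newest list.
    if customer.eligible_when_first_served:
        return True
    # Customers you haven't marked yet are checked against the newest list.
    return customer.list_key in newest_list
```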

## Review your customers’ Safety Cases

When you [hold a customer’s bucket](https://platform.claude.com/docs/en/manage-claude/enterprise-frontier-safeguards/platforms#choose-who-holds-keys-and-buckets), your team follows [Review Safety Cases](https://platform.claude.com/docs/en/manage-claude/enterprise-frontier-safeguards/flagged-cases). To narrow your [poll for Safety Cases](https://platform.claude.com/docs/en/manage-claude/enterprise-frontier-safeguards/safety-cases-api#poll) to that customer, add their user profile ID as the `user_profile_id` (java: `userProfileId`; php: `userProfileID`; csharp, go: `UserProfileID`) query parameter. The filter can miss a Safety Case. To check for a missed one, list Safety Cases without the filter and match `transcripts[].user_profile_id` (java: `transcripts[].userProfileId`; php: `transcripts[].userProfileID`; csharp, go: `Transcripts[].UserProfileID`) against the customer’s user profile ID.
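That check compares two result sets. This minimal sketch assumes you have already fetched every page of the filtered and unfiltered lists as dicts. `missed_cases` is a hypothetical name for illustration.

```python
from typing import Any


def missed_cases(
    filtered: list[dict[str, Any]],
    unfiltered: list[dict[str, Any]],
    user_profile_id: str,
) -> list[dict[str, Any]]:
    """Return the customer's cases that the filter missed (hypothetical helper)."""
    return [
        case
        for case in unfiltered
        if case not in filtered
        # Keep a case when any of its transcripts names the customer's profile.
        and any(
            transcript.get("user_profile_id") == user_profile_id
            for transcript in case.get("transcripts") or []
        )
    ]
```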

To find a message’s customer, look up the message ID in your [log of message IDs](https://platform.claude.com/docs/en/manage-claude/enterprise-frontier-safeguards/platforms-onboard#name-the-customer).

<Warning>
  A Safety Case that names one customer’s user profile can list other customers’ messages too. Before you show it to that customer, keep only the messages you sent with their user profile.
</Warning>
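Your log of message IDs can drive that filtering. This minimal sketch assumes you have already collected the message IDs that the Safety Case lists, and that your log maps each message ID to the user profile ID you sent it with. The function name and the log’s shape are hypothetical.

```python
from collections.abc import Iterable, Mapping


def messages_for_customer(
    case_message_ids: Iterable[str],
    message_log: Mapping[str, str],
    user_profile_id: str,
) -> list[str]:
    """Keep only the message IDs sent with this profile (hypothetical helper).

    Assumption: message_log maps a message ID to its user profile ID.
    """
    return [
        message_id
        for message_id in case_message_ids
        # An ID missing from the log yields None, so it is left out.
        if message_log.get(message_id) == user_profile_id
    ]
```

Dropping unknown IDs means a gap in your log hides a message from the customer rather than exposing another customer’s message.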

A customer who holds their own bucket reviews their own Safety Cases, and you can’t respond to those cases. You’re still your customers’ contact for Safety Cases. The [Enterprise Frontier Safeguards FAQ](https://platform.claude.com/docs/en/manage-claude/enterprise-frontier-safeguards/faq) doesn’t cover a company that gets EFS through you.

## Trace an Access Transparency record to a customer

Access Transparency records go to your [Compliance API Activity Feed](https://platform.claude.com/docs/en/manage-claude/compliance-activity-feed), not directly to your customers. [Check Access Transparency](https://platform.claude.com/docs/en/manage-claude/enterprise-frontier-safeguards/human-review-and-access-transparency#check-access-transparency) there.

To find a record’s customer, read its `user_profile_id`. If the record has none, match its `resource_details.id`, which is the message ID, against your log of message IDs. A record with neither field doesn’t name a customer.
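That lookup order can be sketched as follows. The sketch assumes the record is parsed into a dict and that your log maps each message ID to a user profile ID. `customer_for_record` and the log’s shape are hypothetical.

```python
from collections.abc import Mapping
from typing import Any, Optional


def customer_for_record(
    record: dict[str, Any],
    message_log: Mapping[str, str],
) -> Optional[str]:
    """Return the record's user profile ID, or None (hypothetical helper).

    Assumption: message_log maps a message ID to its user profile ID.
    """
    # Prefer the profile ID on the record itself.
    profile_id = record.get("user_profile_id")
    if profile_id:
        return profile_id
    # Fall back to the message ID, which may be absent from your log.
    message_id = (record.get("resource_details") or {}).get("id")
    if message_id:
        return message_log.get(message_id)
    # With neither field, the record doesn't name a customer.
    return None
```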

On Claude Platform, there is currently no [Access Transparency](https://platform.claude.com/docs/en/manage-claude/access-transparency) record for safety data in a bucket, so your customers’ [Sealed Safety Data](https://platform.claude.com/docs/en/manage-claude/enterprise-frontier-safeguards/customer-owned-storage#what-is-stored) has none.

## Tell a customer when their key or bucket fails

When a key is revoked or disabled, or a bucket fails its [daily check](https://platform.claude.com/docs/en/manage-claude/enterprise-frontier-safeguards/external-storage-manage#bucket-health), Anthropic usually emails your organization, not your customer. If a customer holds that key or bucket, tell them so they can fix the failure in their cloud account. Don’t rely on the email alone: ask customers who hold their own bucket to check that new objects keep arriving.
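A customer could run a freshness check like this minimal sketch. It assumes they list the bucket with their cloud provider’s tools and pass in each object’s last-modified time as a timezone-aware `datetime`. `bucket_looks_stale` and `max_gap` are hypothetical, and the customer picks the gap based on their own traffic.

```python
from collections.abc import Iterable
from datetime import datetime, timedelta, timezone
from typing import Optional


def bucket_looks_stale(
    modified_times: Iterable[datetime],
    max_gap: timedelta,
    now: Optional[datetime] = None,
) -> bool:
    """Return True when no object arrived within max_gap (hypothetical helper).

    Assumption: all datetimes are timezone-aware.
    """
    if now is None:
        now = datetime.now(timezone.utc)
    newest = max(modified_times, default=None)
    # An empty bucket counts as stale.
    return newest is None or now - newest > max_gap
```

A stale result is a prompt to investigate, not proof of a failure.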

On Claude Platform, you can also subscribe to [encryption key events](https://platform.claude.com/docs/en/manage-claude/organization-webhooks#encryption-key-events) and [customer-owned storage events](https://platform.claude.com/docs/en/manage-claude/organization-webhooks#customer-owned-storage-events). Recovery works the same as for any other [failed key](https://platform.claude.com/docs/en/manage-claude/enterprise-frontier-safeguards/customer-managed-keys#if-your-key-stops-working) or [failed bucket](https://platform.claude.com/docs/en/manage-claude/enterprise-frontier-safeguards/external-storage-manage#if-your-bucket-stops-working).

## Reference

<CardGroup cols={2}>
  <Card title="Status fields and events" icon="book" href="https://platform.claude.com/docs/en/manage-claude/enterprise-frontier-safeguards/platforms-status-fields-and-events">
    Status values, features, and the change event.
  </Card>

  <Card title="Bucket lookup and setup files" icon="file" href="https://platform.claude.com/docs/en/manage-claude/enterprise-frontier-safeguards/platforms-customer-bucket-setup-files">
    Find buckets, reuse a linked workspace, and review the files.
  </Card>
</CardGroup>

## Related topics

<CardGroup cols={2}>
  <Card title="End EFS for a customer" icon="lock" href="https://platform.claude.com/docs/en/manage-claude/enterprise-frontier-safeguards/platforms-offboard">
    Move traffic, remove the mark, or delete the user profile.
  </Card>

  <Card title="Troubleshooting" icon="wrench" href="https://platform.claude.com/docs/en/manage-claude/enterprise-frontier-safeguards/platforms-troubleshooting">
    Refused changes, missing controls, and error codes.
  </Card>
</CardGroup>