---
title: Offer Enterprise Frontier Safeguards on Amazon Bedrock
url: https://platform.claude.com/docs/en/manage-claude/enterprise-frontier-safeguards/platforms-amazon-bedrock
description: Become an Enterprise Frontier Safeguards platform on Amazon Bedrock, onboard each end customer, send their requests, and review Safety Cases.
---

[Enterprise Frontier Safeguards (EFS)](https://www.anthropic.com/news/enterprise-frontier-safeguards) keeps retained prompts and responses in storage that the customer controls. This guide is for platforms: companies that serve Claude to their own customers (“end customers”) through Amazon Bedrock. The steps apply to [the models that EFS covers](https://platform.claude.com/docs/en/manage-claude/enterprise-frontier-safeguards/platforms#availability). For background, see [Offer Enterprise Frontier Safeguards to your customers](https://platform.claude.com/docs/en/manage-claude/enterprise-frontier-safeguards/platforms) and [what differs on Amazon Bedrock](https://platform.claude.com/docs/en/manage-claude/enterprise-frontier-safeguards/platforms-amazon-bedrock#differences).

Each end customer who uses EFS is isolated in their own Bedrock project in your AWS account. You link that project to a user profile, which identifies the end customer to Anthropic. That way, Anthropic can keep an issue with one end customer separate from the others.

<Frame>
  ![Two end customers, each with their own user profile linked to their own Bedrock project in your AWS account](https://platform.claude.com/docs/images/efs-for-your-customers-amazon-bedrock.svg)

  Two end customers, A and B, are side by side. Each has their own user profile in your Anthropic organization, linked to their own Bedrock project in your AWS account. Enterprise Frontier Safeguards (EFS) is on for each project and off for the account.
</Frame>

## Prerequisites

You need the following:

* An AWS account for your customers’ traffic
* An AWS role whose permissions include `sts:GetWebIdentityToken` and `sts:TagGetWebIdentityToken`
* AWS CLI 2.42.0 or later
* An Anthropic organization, with the [`ant` CLI signed in](https://platform.claude.com/docs/en/cli-sdks-libraries/cli/authentication) as an Organization Admin
* Permission to apply as a platform, from your Anthropic and AWS account teams
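
As a minimal sketch, the two STS permissions could be written as an identity policy for the role. The statement ID is hypothetical, and `"Resource": "*"` is an assumption that you might narrow to match your own policies. The sketch covers only these two actions, not the IAM and Bedrock permissions that the other commands on this page need.

```python
import json

role_policy = {
    "Version": "2012-10-17",
    "Statement": [
        {
            "Sid": "AllowOutboundWebIdentityTokens",  # Hypothetical statement ID.
            "Effect": "Allow",
            # The two actions named in the prerequisites.
            "Action": [
                "sts:GetWebIdentityToken",
                "sts:TagGetWebIdentityToken",
            ],
            "Resource": "*",  # Assumption: narrow this if your policies require it.
        }
    ],
}

# Print the policy document so that it can be attached to the role.
print(json.dumps(role_policy, indent=2))
```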

Don’t use EFS for traffic that includes protected health information (PHI), even if you have a Business Associate Agreement (BAA) with your cloud provider. If your company has a BAA with Anthropic, EFS isn’t currently available for your organization on Amazon Bedrock.

<Warning>
  Don’t use an AWS account that already has EFS turned on for your own traffic, or one that has zero data retention. These steps turn off EFS and Enterprise Data Controls for the whole account, which could also end its zero data retention.
</Warning>

## 1. Become an EFS platform

### Apply

Turn on outbound identity federation in your AWS account, which lets AWS confirm to Anthropic that the account is yours:

```bash
aws iam enable-outbound-web-identity-federation
```

Then, start the application:

```bash
aws bedrock start-trusted-access-program-account-application \
  --program-identifier anthropic-efs-platform \
  --region us-east-1
```

Within an hour, open this link, replacing `<application token>` with the `applicationToken` from the response. Treat the link as a secret, because it contains the token.

```text wrap
https://portal.anthropic.com/partner-login/aws#applicationToken=<application token>
```
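
If you script this step, a small helper can build the link from the CLI’s JSON output. This sketch assumes that `applicationToken` is a top-level field and needs no URL encoding. The function name and the token value are hypothetical.

```python
import json

PORTAL_URL = "https://portal.anthropic.com/partner-login/aws"


def portal_link(response_json: str) -> str:
    """Hypothetical helper: build the portal link from the CLI's JSON output."""
    # Assumption: applicationToken is top-level and safe to use without encoding.
    token = json.loads(response_json)["applicationToken"]
    return f"{PORTAL_URL}#applicationToken={token}"


# Placeholder token for illustration only.
link = portal_link('{"applicationToken": "example-token"}')
```

Passing the result to `webbrowser.open` instead of printing it helps keep the token out of terminal output and logs.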

The link opens the Verification Portal. After you link an AWS account to an Anthropic organization there, you can’t unlink it yourself. In the portal:

1. Sign in to the Anthropic organization that will hold your user profiles.
2. Link your AWS account and apply to be a platform.
3. [Accept the EFS terms](https://platform.claude.com/docs/en/manage-claude/enterprise-frontier-safeguards/platforms-set-up#sign-the-terms) for customer use, then return to this page.

### Wait for approval

Anthropic reviews your application. You’re approved when this command returns the status `eligible`:

```bash
aws bedrock get-trusted-access-program \
  --program-identifier anthropic-efs-platform \
  --region us-east-1
```

### Turn off EFS and Enterprise Data Controls for the account

EFS should be on only for the projects of eligible end customers. Each end customer must be isolated in their own project, and you attest to each one’s eligibility separately. Turning on EFS for your whole account or AWS Organization defeats that isolation. It can also make requests that don’t name a linked project fail with a 400 error.

Turn off both EFS and [Enterprise Data Controls](https://platform.claude.com/docs/en/manage-claude/enterprise-frontier-safeguards/overview#enterprise-data-controls) so that your account doesn’t inherit them if your AWS Organization enrolls:

```bash
aws bedrock put-trusted-access-program-account-enrollment \
  --program-identifier anthropic-efs \
  --opt-in disabled \
  --region us-east-1

aws bedrock put-trusted-access-program-account-enrollment \
  --program-identifier anthropic-edc \
  --opt-in disabled \
  --region us-east-1
```

### Enroll as a platform

Enroll your AWS account in the platform program:

```bash
aws bedrock put-trusted-access-program-account-enrollment \
  --program-identifier anthropic-efs-platform \
  --opt-in enabled \
  --region us-east-1
```

## 2. Set up a bucket and key

For each [eligible end customer](https://platform.claude.com/docs/en/manage-claude/enterprise-frontier-safeguards/platforms-amazon-bedrock#check-eligibility), decide who holds the S3 bucket and KMS key. Whoever holds them also [reviews Safety Cases](https://platform.claude.com/docs/en/manage-claude/enterprise-frontier-safeguards/platforms-amazon-bedrock#review-safety-cases).

| End customer | Where their data is stored | Who reviews Safety Cases |
| ----- | ----- | ----- |
| Eligible, you hold the bucket and key | Your bucket | You |
| Eligible, they hold the bucket and key | Their bucket | The end customer |
| [Not eligible](https://platform.claude.com/docs/en/manage-claude/enterprise-frontier-safeguards/platforms-amazon-bedrock#without-efs) | Amazon’s storage | Amazon |

### Create the bucket and key

Whoever holds the bucket and key follows [AWS’s bucket and key instructions](https://docs.aws.amazon.com/bedrock/latest/userguide/anthropic-efs-enterprise-data-controls.html#efs-edc-setup) with these settings:

* **Account:** If you hold the bucket, use the AWS account that makes the requests. In any other account, your transcripts can leave out your system prompt and tool definitions.
* **Region:** Use the Region where you’ll create the end customer’s project.
* **Policies:** Set `aws:SourceAccount` in the bucket and key policies to your platform’s AWS account ID, not the end customer’s.
* **Notifications:** Set up S3 event notifications for `review-cases/` and `review-notices/` so that no Safety Case goes unnoticed.
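
One way to cover both prefixes is an S3 notification configuration with a rule for each. This sketch assumes an SQS queue as the destination and that the two prefixes sit at the root of the bucket. The function name and queue ARN are hypothetical.

```python
import json

# Assumption: both prefixes are at the root of the bucket.
REVIEW_PREFIXES = ("review-cases/", "review-notices/")


def review_notifications(queue_arn: str) -> dict:
    """Hypothetical helper: one object-created rule per review prefix."""
    return {
        "QueueConfigurations": [
            {
                "Id": prefix.rstrip("/"),
                "QueueArn": queue_arn,
                "Events": ["s3:ObjectCreated:*"],
                "Filter": {"Key": {"FilterRules": [{"Name": "prefix", "Value": prefix}]}},
            }
            for prefix in REVIEW_PREFIXES
        ]
    }


# Hypothetical queue ARN; SQS as the destination is an assumption.
config = review_notifications("arn:aws:sqs:us-east-1:111122223333:efs-review-events")
print(json.dumps(config, indent=2))
```

You can apply the output with `aws s3api put-bucket-notification-configuration`. That call replaces the bucket’s existing notification configuration, and the queue’s policy must allow S3 to send messages to it.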

Don’t set either of the following. AWS accepts a bucket that has them, but deliveries to it fail.

* An Object Lock default retention
* A bucket policy that denies uploads without an encryption header
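
Because these settings fail only at delivery time, a preflight check can catch them earlier. This sketch takes the parsed output of `aws s3api get-object-lock-configuration` and the parsed bucket policy. The function name is hypothetical, and the policy check is a heuristic: it assumes that any `Deny` statement conditioned on an encryption header is worth a manual look.

```python
from typing import List, Optional


def find_delivery_blockers(lock_config: Optional[dict], bucket_policy: Optional[dict]) -> List[str]:
    """Hypothetical helper: list settings that could make deliveries fail."""
    problems = []

    # Pass None if the bucket has no Object Lock configuration.
    rule = (lock_config or {}).get("ObjectLockConfiguration", {}).get("Rule", {})
    if "DefaultRetention" in rule:
        problems.append("Object Lock default retention is set")

    # A policy's Statement can be a single object or a list.
    statements = (bucket_policy or {}).get("Statement", [])
    if isinstance(statements, dict):
        statements = [statements]

    for statement in statements:
        if statement.get("Effect") != "Deny":
            continue
        # Condition maps each operator to a dict of condition keys.
        keys = [
            key.lower()
            for clause in statement.get("Condition", {}).values()
            for key in clause
        ]
        # Assumption: flag any Deny tied to an encryption header for review.
        if any(key.startswith("s3:x-amz-server-side-encryption") for key in keys):
            problems.append("Deny statement depends on an encryption header")

    return problems
```

`aws s3api get-bucket-policy` returns the policy as a JSON string in its `Policy` field, so parse that string before you pass it in.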

### If the end customer holds the bucket and key

The end customer grants your AWS role the following permissions so that you can [save the bucket on their project](https://platform.claude.com/docs/en/manage-claude/enterprise-frontier-safeguards/platforms-amazon-bedrock#save-bucket-and-key):

* `s3:GetObject` and `s3:PutObject`, only on `amazon-bedrock-retention-storage-validation/*`
* `kms:GenerateDataKey` and `kms:Decrypt` on the key
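
As a minimal sketch, the end customer could grant these permissions with one statement in the bucket policy and one in the key policy. The function name, statement IDs, and role ARN are hypothetical.

```python
import json


def platform_access_statements(role_arn: str, bucket_name: str) -> tuple:
    """Hypothetical helper: return (bucket policy statement, key policy statement)."""
    bucket_statement = {
        "Sid": "AllowPlatformStorageValidation",  # Hypothetical statement ID.
        "Effect": "Allow",
        "Principal": {"AWS": role_arn},
        "Action": ["s3:GetObject", "s3:PutObject"],
        # Limit access to the validation prefix only.
        "Resource": f"arn:aws:s3:::{bucket_name}/amazon-bedrock-retention-storage-validation/*",
    }
    key_statement = {
        "Sid": "AllowPlatformKeyUse",  # Hypothetical statement ID.
        "Effect": "Allow",
        "Principal": {"AWS": role_arn},
        "Action": ["kms:GenerateDataKey", "kms:Decrypt"],
        # In a key policy, "*" refers to the key that the policy is attached to.
        "Resource": "*",
    }
    return bucket_statement, key_statement


# Hypothetical role ARN in the platform's account.
bucket_statement, key_statement = platform_access_statements(
    "arn:aws:iam::123456789012:role/efs-platform", "amzn-s3-demo-bucket"
)
print(json.dumps([bucket_statement, key_statement], indent=2))
```

When the bucket and key are in another account, your role’s own IAM policy also has to allow the same actions on them.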

The transcripts that the end customer receives leave out your system prompt and tool definitions. Don’t put their users’ content in the system prompt, because their reviewers won’t see it. For more, read [What your customer can see](https://platform.claude.com/docs/en/manage-claude/enterprise-frontier-safeguards/platforms-customer-bucket#what-your-customer-can-see).

## 3. Onboard an end customer

Repeat this step for each end customer who uses EFS, after you’ve chosen or [set up their bucket and key](https://platform.claude.com/docs/en/manage-claude/enterprise-frontier-safeguards/platforms-amazon-bedrock#bucket-and-key). If they already have a user profile, buy API access from you, or serve Claude to their own customers, first read [Other kinds of end customer](https://platform.claude.com/docs/en/manage-claude/enterprise-frontier-safeguards/platforms-amazon-bedrock#other-end-customers).

### Check that they’re eligible

The [eligibility check](https://platform.claude.com/docs/en/manage-claude/enterprise-frontier-safeguards/platforms-onboard#check-eligibility) is the same as on Claude Platform. Get the ID of Anthropic’s newest eligibility list, which starts with `elst_`:

<CodeGroup>
  <CodeGroupItem>
    The cURL samples that call the Claude API get an access token from [CLI sign-in](https://platform.claude.com/docs/en/cli-sdks-libraries/cli/authentication). A workload, such as a server, sends its [federation token](https://platform.claude.com/docs/en/manage-claude/workload-identity-federation#authenticate-from-your-workload) in the `Authorization` header instead.

    ```bash cURL
    curl "https://api.anthropic.com/v1/user_profiles/eligibility_lists?policy=efs_edc_20261119&limit=1" \
      -H "Authorization: Bearer $(ant auth print-credentials --access-token)" \
      -H "anthropic-version: 2026-10-21" \
      -H "anthropic-beta: platform-efs-attestation-2026-11-05"
    ```
  </CodeGroupItem>

  ```bash CLI
  ant beta:user-profiles:eligibility-lists list \
    --policy efs_edc_20261119 \
    --limit 1 \
    --max-items 1
  ```

  ```python Python
  import anthropic

  client = anthropic.Anthropic()

  page = client.beta.user_profiles.eligibility_lists.list(
      policy="efs_edc_20261119",
      limit=1,
  )

  for version in page.data:
      print(version.id, version.file.size_bytes, version.file.sha256)
  ```

  ```typescript TypeScript
  import Anthropic from "@anthropic-ai/sdk";

  const client = new Anthropic();

  const page = await client.beta.userProfiles.eligibilityLists.list({
    policy: "efs_edc_20261119",
    limit: 1
  });

  for (const version of page.data) {
    console.log(version.id, version.file.size_bytes, version.file.sha256);
  }
  ```

  ```csharp C#
  using Anthropic;

  AnthropicClient client = new();

  var page = await client.Beta.UserProfiles.EligibilityLists.List(
      new() { Policy = "efs_edc_20261119", Limit = 1 }
  );

  foreach (var version in page.Items)
  {
      Console.WriteLine($"{version.ID} {version.File.SizeBytes} {version.File.Sha256}");
  }
  ```

  ```go Go
  package main

  import (
  	"context"
  	"fmt"
  	"log"

  	"github.com/anthropics/anthropic-sdk-go/v2"
  )

  func main() {
  	client := anthropic.NewClient()

  	page, err := client.Beta.UserProfiles.EligibilityLists.List(
  		context.Background(),
  		anthropic.BetaUserProfileEligibilityListListParams{
  			Policy: "efs_edc_20261119",
  			Limit:  anthropic.Int(1),
  		},
  	)
  	if err != nil {
  		log.Fatal(err)
  	}

  	for _, version := range page.Data {
  		fmt.Println(version.ID, version.File.SizeBytes, version.File.Sha256)
  	}
  }
  ```

  ```java Java
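  import com.anthropic.client.AnthropicClient;
  import com.anthropic.client.okhttp.AnthropicOkHttpClient;
  import com.anthropic.models.beta.userprofiles.eligibilitylists.EligibilityListListParams;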

  void main() {
      AnthropicClient client = AnthropicOkHttpClient.fromEnv();

      var params = EligibilityListListParams.builder()
          .policy("efs_edc_20261119")
          .limit(1)
          .build();
      var page = client.beta().userProfiles().eligibilityLists().list(params);

      for (var version : page.data()) {
          IO.println(version.id() + " " + version.file().sizeBytes() + " " + version.file().sha256());
      }
  }
  ```

  ```php PHP
  use Anthropic\Client;

  $client = new Client();

  $page = $client->beta->userProfiles->eligibilityLists->list(
      policy: 'efs_edc_20261119',
      limit: 1,
  );

  foreach ($page->getItems() as $version) {
      echo "{$version->id} {$version->file->sizeBytes} {$version->file->sha256}\n";
  }
  ```

  ```ruby Ruby
  require "anthropic"

  client = Anthropic::Client.new

  page = client.beta.user_profiles.eligibility_lists.list(
    policy: "efs_edc_20261119",
    limit: 1
  )

  page.data.each do |version|
    puts "#{version.id} #{version.file.size_bytes} #{version.file.sha256}"
  end
  ```

  ```rust Rust
  let client = Client::from_env()?;

  let params = EligibilityListListParams::new("efs_edc_20261119").limit(1);
  let lists = client.beta().user_profiles().eligibility_lists();
  let page = lists.list(params).await?;

  for version in page.data {
      let file = version.file;
      println!("{} {} {}", version.id, file.size_bytes, file.sha256);
  }
  ```
</CodeGroup>

[Download the list](https://platform.claude.com/docs/en/api/beta/user_profiles/eligibility_lists/download) to your own systems and [look for the end customer in it](https://platform.claude.com/docs/en/manage-claude/user-profiles/check-eligibility#match-your-end-customers). Your Anthropic account team has a script for this. If the end customer isn’t on the list, ask your account team.
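
The list’s metadata includes the file’s size and SHA-256 hash, which you could use to confirm that the download is complete before you search it. This sketch assumes that `sha256` is a hex-encoded digest. The function name is hypothetical.

```python
import hashlib


def matches_metadata(path: str, size_bytes: int, sha256: str) -> bool:
    """Hypothetical helper: compare a downloaded list with its reported size and hash."""
    digest = hashlib.sha256()
    size = 0
    with open(path, "rb") as file:
        # Read in 1 MiB chunks so that a large file isn't loaded into memory at once.
        for chunk in iter(lambda: file.read(1 << 20), b""):
            digest.update(chunk)
            size += len(chunk)
    # Assumption: the API reports the hash as a hex string.
    return size == size_bytes and digest.hexdigest() == sha256.lower()
```

Pass in `version.file.size_bytes` and `version.file.sha256` from the list response, and download the file again if the check fails.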

### Create their user profile

Create the profile and attest that the end customer is on the list. Use the list ID from the previous step:

<CodeGroup>
  ```bash cURL
  curl https://api.anthropic.com/v1/user_profiles \
    -H "Authorization: Bearer $(ant auth print-credentials --access-token)" \
    -H "anthropic-version: 2026-10-21" \
    -H "anthropic-beta: platform-efs-attestation-2026-11-05" \
    -H "content-type: application/json" \
    -d '{
      "name": "Example Co",
      "policy_attestations": {
        "efs_edc_20261119": {
          "type": "list",
          "eligibility_list_id": "elst_011CZkZEw1jJdr7oATSiWoB2"
        }
      }
    }'
  ```

  ```bash CLI
  ant beta:user-profiles create \
    --name "Example Co" \
    --beta platform-efs-attestation-2026-11-05 <<YAML
  policy_attestations:
    efs_edc_20261119:
      type: list
      eligibility_list_id: elst_011CZkZEw1jJdr7oATSiWoB2
  YAML
  ```

  ```python Python
  import anthropic

  client = anthropic.Anthropic()

  profile = client.beta.user_profiles.create(
      name="Example Co",
      policy_attestations={
          "efs_edc_20261119": {
              "type": "list",
              "eligibility_list_id": "elst_011CZkZEw1jJdr7oATSiWoB2",
          },
      },
      betas=["platform-efs-attestation-2026-11-05"],
  )

  print(profile.id)
  ```

  ```typescript TypeScript
  import Anthropic from "@anthropic-ai/sdk";

  const client = new Anthropic();

  const profile = await client.beta.userProfiles.create({
    name: "Example Co",
    policy_attestations: {
      efs_edc_20261119: {
        type: "list",
        eligibility_list_id: "elst_011CZkZEw1jJdr7oATSiWoB2"
      }
    },
    betas: ["platform-efs-attestation-2026-11-05"]
  });

  console.log(profile.id);
  ```

  ```csharp C#
  using Anthropic;
  using Anthropic.Models.Beta.UserProfiles;

  AnthropicClient client = new();

  var profile = await client.Beta.UserProfiles.Create(
      new()
      {
          Name = "Example Co",
          PolicyAttestations = new Dictionary<string, BetaUserProfilePolicyAttestationParams?>
          {
              ["efs_edc_20261119"] = new BetaUserProfilePolicyAttestationListMatch(
                  "elst_011CZkZEw1jJdr7oATSiWoB2"
              ),
          },
          Betas = ["platform-efs-attestation-2026-11-05"],
      }
  );

  Console.WriteLine(profile.ID);
  ```

  ```go Go
  package main

  import (
  	"context"
  	"fmt"
  	"log"

  	"github.com/anthropics/anthropic-sdk-go/v2"
  )

  func main() {
  	client := anthropic.NewClient()

  	profile, err := client.Beta.UserProfiles.New(
  		context.Background(),
  		anthropic.BetaUserProfileNewParams{
  			Name: anthropic.String("Example Co"),
  			PolicyAttestations: map[string]anthropic.BetaUserProfilePolicyAttestationParamsUnion{
  				"efs_edc_20261119": anthropic.BetaUserProfilePolicyAttestationParamsOfList(
  					"elst_011CZkZEw1jJdr7oATSiWoB2",
  				),
  			},
  			Betas: []anthropic.AnthropicBeta{"platform-efs-attestation-2026-11-05"},
  		},
  	)
  	if err != nil {
  		log.Fatal(err)
  	}

  	fmt.Println(profile.ID)
  }
  ```

  ```java Java
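  import com.anthropic.client.AnthropicClient;
  import com.anthropic.client.okhttp.AnthropicOkHttpClient;
  import com.anthropic.core.JsonValue;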
  import com.anthropic.models.beta.userprofiles.UserProfileCreateParams;

  void main() {
      AnthropicClient client = AnthropicOkHttpClient.fromEnv();

      var attestations = UserProfileCreateParams.PolicyAttestations.builder()
          .putAdditionalProperty("efs_edc_20261119", JsonValue.from(Map.of(
              "type", "list",
              "eligibility_list_id", "elst_011CZkZEw1jJdr7oATSiWoB2")))
          .build();
      var params = UserProfileCreateParams.builder()
          .name("Example Co")
          .policyAttestations(attestations)
          .addBeta("platform-efs-attestation-2026-11-05")
          .build();
      var profile = client.beta().userProfiles().create(params);

      IO.println(profile.id());
  }
  ```

  ```php PHP
  use Anthropic\Beta\UserProfiles\BetaUserProfilePolicyAttestationListMatch;
  use Anthropic\Client;

  $client = new Client();

  $profile = $client->beta->userProfiles->create(
      name: 'Example Co',
      policyAttestations: [
          'efs_edc_20261119' => BetaUserProfilePolicyAttestationListMatch::with(
              eligibilityListID: 'elst_011CZkZEw1jJdr7oATSiWoB2',
          ),
      ],
      betas: ['platform-efs-attestation-2026-11-05'],
  );

  echo $profile->id, PHP_EOL;
  ```

  ```ruby Ruby
  require "anthropic"

  client = Anthropic::Client.new

  profile = client.beta.user_profiles.create(
    name: "Example Co",
    policy_attestations: {
      efs_edc_20261119: {
        type: :list,
        eligibility_list_id: "elst_011CZkZEw1jJdr7oATSiWoB2"
      }
    },
    betas: ["platform-efs-attestation-2026-11-05"]
  )

  puts profile.id
  ```

  ```rust Rust
  use anthropic::{
      Client,
      types::beta::{
          AnthropicBeta,
          user_profiles::{BetaUserProfilePolicyAttestationParams, UserProfileCreateParams},
      },
  };

  #[tokio::main]
  async fn main() -> anthropic::Result<()> {
      let client = Client::from_env()?;

      let attestation = BetaUserProfilePolicyAttestationParams::list("elst_011CZkZEw1jJdr7oATSiWoB2");
      let params = UserProfileCreateParams::new()
          .name("Example Co")
          .policy_attestations([("efs_edc_20261119", attestation)])
          .add_beta(AnthropicBeta::PlatformEfsAttestation2026_11_05);
      let profile = client.beta().user_profiles().create(params).await?;

      println!("{}", profile.id);
      Ok(())
  }
  ```
</CodeGroup>

Store the profile’s ID, which starts with `uprof_`, in the `PROFILE_ID` environment variable. Before you go on, [wait for Anthropic to approve the profile](https://platform.claude.com/docs/en/manage-claude/enterprise-frontier-safeguards/platforms-onboard#check-status). Retrieve it and check that `programs.efs.status` (`Programs.Efs.Status` in C# and Go) is `active`:

<CodeGroup>
  ```bash cURL
  curl "https://api.anthropic.com/v1/user_profiles/$PROFILE_ID" \
    -H "Authorization: Bearer $(ant auth print-credentials --access-token)" \
    -H "anthropic-version: 2026-10-21"
  ```

  ```bash CLI
  ant user-profiles retrieve --user-profile-id "$PROFILE_ID"
  ```

  ```python Python
  client = anthropic.Anthropic()

  profile = client.user_profiles.retrieve(profile_id)

  print(profile.programs)
  ```

  ```typescript TypeScript
  const client = new Anthropic();

  const profile = await client.userProfiles.retrieve(profileId);

  console.log(profile.programs);
  ```

  ```csharp C#
  using Anthropic;

  AnthropicClient client = new();
  var profileId = Environment.GetEnvironmentVariable("PROFILE_ID")!;

  var profile = await client.UserProfiles.Retrieve(profileId);

  Console.WriteLine(profile.Programs);
  ```

  ```go Go
  client := anthropic.NewClient()

  profile, err := client.UserProfiles.Get(
  	context.Background(),
  	profileID,
  	anthropic.UserProfileGetParams{},
  )
  if err != nil {
  	log.Fatal(err)
  }

  fmt.Println(profile.Programs.RawJSON())
  ```

  ```java Java
  AnthropicClient client = AnthropicOkHttpClient.fromEnv();

  var profile = client.userProfiles().retrieve(profileId);

  IO.println(profile.programs());
  ```

  ```php PHP
  use Anthropic\Client;

  $client = new Client();
  $profileId = getenv('PROFILE_ID');

  $profile = $client->userProfiles->retrieve($profileId);

  echo json_encode($profile->programs, JSON_PRETTY_PRINT), PHP_EOL;
  ```

  ```ruby Ruby
  require "anthropic"

  client = Anthropic::Client.new
  profile_id = ENV.fetch("PROFILE_ID")

  profile = client.user_profiles.retrieve(profile_id)

  puts profile.programs
  ```

  ```rust Rust
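  use anthropic::Client;

  #[tokio::main]
  async fn main() -> anthropic::Result<()> {
      let client = Client::from_env()?;
      let profile_id = std::env::var("PROFILE_ID").expect("PROFILE_ID must be set");
      let profile = client.user_profiles().retrieve(&profile_id).await?;
      println!("{:#?}", profile.programs);
      Ok(())
  }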
  ```
</CodeGroup>
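
In an automated onboarding flow, you could stop here unless the profile is approved. This sketch takes the parsed JSON response. The function name is hypothetical.

```python
def require_active_efs(profile: dict) -> None:
    """Hypothetical helper: raise unless programs.efs.status is "active"."""
    programs = profile.get("programs") or {}
    status = (programs.get("efs") or {}).get("status")
    if status != "active":
        raise RuntimeError(f"EFS is not active for {profile.get('id')}: status is {status!r}")


# Passes without an error, so onboarding can continue.
require_active_efs(
    {"id": "uprof_011CZkZCu8hGbp5mYRQgUmz9", "programs": {"efs": {"status": "active"}}}
)
```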

### Create their project

Create a Bedrock project for this end customer alone:

```bash
aws bedrock create-project \
  --name example-co \
  --data-retention mode=aws_review \
  --region us-east-1
```

From the response, store the project’s ID in the `PROJECT_ID` environment variable, and keep the project’s ARN for the next step.

Never reuse a project or user profile for another end customer.
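
One way to enforce this rule is to let your database reject duplicates. This sketch uses SQLite uniqueness constraints and assumes one project and one profile per end customer. The table, columns, function name, and customer ID are hypothetical.

```python
import sqlite3

db = sqlite3.connect(":memory:")  # In-memory database for illustration only.

# Hypothetical schema. Assumption: one project and one profile per end customer.
db.execute(
    """
    CREATE TABLE efs_customers (
        customer_id TEXT NOT NULL PRIMARY KEY,
        profile_id  TEXT NOT NULL UNIQUE,
        project_id  TEXT NOT NULL UNIQUE,
        project_arn TEXT NOT NULL UNIQUE
    )
    """
)


def register(customer_id: str, profile_id: str, project_id: str, project_arn: str) -> None:
    """Raise sqlite3.IntegrityError if any of the values is already in use."""
    with db:  # Commit on success, roll back on error.
        db.execute(
            "INSERT INTO efs_customers VALUES (?, ?, ?, ?)",
            (customer_id, profile_id, project_id, project_arn),
        )


register(
    "example-co",
    "uprof_011CZkZCu8hGbp5mYRQgUmz9",
    "proj_abc123def456",
    "arn:aws:bedrock:us-east-1:123456789012:project/proj_abc123def456",
)
```

To keep the constraint effective after an end customer leaves, keep their row instead of deleting it.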

### Link the project to the profile

Get a new application token for the project. The token lasts about an hour.

```bash
aws bedrock start-trusted-access-program-project-application \
  --program-identifier anthropic-efs \
  --project-identifier "$PROJECT_ID" \
  --region us-east-1
```

Store the response’s `applicationToken` in the `APPLICATION_TOKEN` environment variable.
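
If you run this step from Python, you could extract the token with the AWS CLI’s `--query` option so that it’s never printed. This sketch assumes that `applicationToken` is a top-level field, and the function name is hypothetical.

```python
import os
import subprocess


def store_application_token(project_id: str, run=subprocess.run) -> None:
    """Hypothetical helper: request a token and set APPLICATION_TOKEN for this process."""
    result = run(
        [
            "aws", "bedrock", "start-trusted-access-program-project-application",
            "--program-identifier", "anthropic-efs",
            "--project-identifier", project_id,
            "--region", "us-east-1",
            # Assumption: applicationToken is a top-level field in the response.
            "--query", "applicationToken",
            "--output", "text",
        ],
        check=True, capture_output=True, text=True,
    )
    # Strip the trailing newline that the CLI adds to text output.
    os.environ["APPLICATION_TOKEN"] = result.stdout.strip()
```

The variable is visible only to this process and its children, so send the link request from the same script.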

Then, link the project and the profile with a credential that belongs to an Organization Admin. The SDK has no method for this endpoint, so send a custom request. Put the profile’s ID in the path, and set `workspace_arn` to the project’s ARN, exactly as AWS returned it:

<CodeGroup exclude="shell:CLI">
  ```bash cURL
  curl "https://api.anthropic.com/v1/user_profiles/$PROFILE_ID/providers/aws/bedrock_workspaces" \
    -H "Authorization: Bearer $(ant auth print-credentials --access-token)" \
    -H "anthropic-version: 2026-10-21" \
    -H "anthropic-beta: user-profiles-bedrock-workspaces-2026-10-21" \
    -H "content-type: application/json" \
    -d @- <<JSON
  {
    "workspace_arn": "arn:aws:bedrock:us-east-1:123456789012:project/proj_abc123def456",
    "application_token": "$APPLICATION_TOKEN"
  }
  JSON
  ```

  <CodeGroupItem language="CLI">
    The `ant` CLI has no command for this request. Use cURL, which works with your CLI sign-in.
  </CodeGroupItem>

  ```python Python
  import os

  import anthropic

  client = anthropic.Anthropic()

  profile_id = "uprof_011CZkZCu8hGbp5mYRQgUmz9"

  link = client.post(
      f"/v1/user_profiles/{profile_id}/providers/aws/bedrock_workspaces",
      cast_to=object,
      body={
          "workspace_arn": "arn:aws:bedrock:us-east-1:123456789012:project/proj_abc123def456",
          "application_token": os.environ["APPLICATION_TOKEN"],
      },
      options={
          "headers": {"anthropic-beta": "user-profiles-bedrock-workspaces-2026-10-21"},
      },
  )

  print(link)
  ```

  ```typescript TypeScript
  import Anthropic from "@anthropic-ai/sdk";

  const client = new Anthropic();

  const profileId = "uprof_011CZkZCu8hGbp5mYRQgUmz9";

  const response = await client.post(
    `/v1/user_profiles/${profileId}/providers/aws/bedrock_workspaces`,
    {
      headers: { "anthropic-beta": "user-profiles-bedrock-workspaces-2026-10-21" },
      body: {
        workspace_arn: "arn:aws:bedrock:us-east-1:123456789012:project/proj_abc123def456",
        application_token: process.env.APPLICATION_TOKEN
      }
    }
  );

  console.log(response);
  ```

  ```csharp C#
  using System.Text;
  using System.Text.Json.Nodes;

  var profileId = "uprof_011CZkZCu8hGbp5mYRQgUmz9";
  // Set ANTHROPIC_AUTH_TOKEN to the output of `ant auth print-credentials --access-token`
  var authToken = Environment.GetEnvironmentVariable("ANTHROPIC_AUTH_TOKEN");

  using HttpClient http = new();
  http.DefaultRequestHeaders.Authorization = new("Bearer", authToken);
  http.DefaultRequestHeaders.Add("anthropic-version", "2026-10-21");
  http.DefaultRequestHeaders.Add("anthropic-beta", "user-profiles-bedrock-workspaces-2026-10-21");

  JsonObject body = new()
  {
      ["workspace_arn"] = "arn:aws:bedrock:us-east-1:123456789012:project/proj_abc123def456",
      ["application_token"] = Environment.GetEnvironmentVariable("APPLICATION_TOKEN"),
  };

  using var response = await http.PostAsync(
      $"https://api.anthropic.com/v1/user_profiles/{profileId}/providers/aws/bedrock_workspaces",
      new StringContent(body.ToJsonString(), Encoding.UTF8, "application/json")
  );

  Console.WriteLine(await response.Content.ReadAsStringAsync());
  ```

  ```go Go
  package main

  import (
  	"context"
  	"fmt"
  	"log"
  	"os"

  	"github.com/anthropics/anthropic-sdk-go/v2"
  	"github.com/anthropics/anthropic-sdk-go/v2/option"
  )

  func main() {
  	client := anthropic.NewClient()

  	var response []byte
  	err := client.Post(
  		context.Background(),
  		"/v1/user_profiles/uprof_011CZkZCu8hGbp5mYRQgUmz9/providers/aws/bedrock_workspaces",
  		map[string]string{
  			"workspace_arn":     "arn:aws:bedrock:us-east-1:123456789012:project/proj_abc123def456",
  			"application_token": os.Getenv("APPLICATION_TOKEN"),
  		},
  		&response,
  		option.WithHeader("anthropic-beta", "user-profiles-bedrock-workspaces-2026-10-21"),
  	)
  	if err != nil {
  		log.Fatal(err)
  	}

  	fmt.Println(string(response))
  }
  ```

  ```java Java
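  import com.anthropic.client.AnthropicClient;
  import com.anthropic.client.okhttp.AnthropicOkHttpClient;
  import com.anthropic.core.http.HttpMethod;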
  import com.anthropic.core.http.HttpRequest;
  import com.anthropic.core.http.HttpRequestBody;

  void main() throws IOException {
      AnthropicClient client = AnthropicOkHttpClient.fromEnv();
      var options = client.options();

      var request = HttpRequest.builder()
          .method(HttpMethod.POST)
          .baseUrl(options.baseUrl())
          .addPathSegments("v1", "user_profiles", "uprof_011CZkZCu8hGbp5mYRQgUmz9")
          .addPathSegments("providers", "aws", "bedrock_workspaces")
          .headers(options.headers())
          .putHeader("anthropic-version", "2026-10-21")
          .putHeader("anthropic-beta", "user-profiles-bedrock-workspaces-2026-10-21")
          .body(HttpRequestBody.ofJson(Map.of(
              "workspace_arn", "arn:aws:bedrock:us-east-1:123456789012:project/proj_abc123def456",
              "application_token", System.getenv("APPLICATION_TOKEN"))))
          .build();

      try (var response = options.httpClient().execute(request)) {
          IO.println(new String(response.body().readAllBytes()));
      }
  }
  ```

  ```php PHP
  use Anthropic\Client;

  $client = new Client();

  $response = $client->request(
      method: 'post',
      path: '/v1/user_profiles/uprof_011CZkZCu8hGbp5mYRQgUmz9/providers/aws/bedrock_workspaces',
      headers: ['anthropic-beta' => 'user-profiles-bedrock-workspaces-2026-10-21'],
      body: [
          'workspace_arn' => 'arn:aws:bedrock:us-east-1:123456789012:project/proj_abc123def456',
          'application_token' => getenv('APPLICATION_TOKEN'),
      ],
  );

  echo $response->getBody(), PHP_EOL;
  ```

  ```ruby Ruby
  require "anthropic"

  client = Anthropic::Client.new
  profile_id = "uprof_011CZkZCu8hGbp5mYRQgUmz9"

  response = client.request(
    method: :post,
    path: "/v1/user_profiles/#{profile_id}/providers/aws/bedrock_workspaces",
    headers: { "anthropic-beta" => "user-profiles-bedrock-workspaces-2026-10-21" },
    body: {
      workspace_arn: "arn:aws:bedrock:us-east-1:123456789012:project/proj_abc123def456",
      application_token: ENV.fetch("APPLICATION_TOKEN")
    }
  )

  puts response
  ```

  ```rust Rust
  use anthropic::Client;
  use serde_json::{Value, json};

  #[tokio::main]
  async fn main() -> anthropic::Result<()> {
      let client = Client::from_env()?;

      let profile_id = "uprof_011CZkZCu8hGbp5mYRQgUmz9";
      let token = std::env::var("APPLICATION_TOKEN").expect("APPLICATION_TOKEN must be set");

      let path = format!("/v1/user_profiles/{profile_id}/providers/aws/bedrock_workspaces");
      let beta = "user-profiles-bedrock-workspaces-2026-10-21";
      let response: Value = client
          .post(path)
          .header("anthropic-beta", beta)
          .json_body(&json!({
              "workspace_arn": "arn:aws:bedrock:us-east-1:123456789012:project/proj_abc123def456",
              "application_token": token,
          }))
          .await?;

      println!("{response:#}");
      Ok(())
  }
  ```
</CodeGroup>

A successful response has an ID that starts with `bewo_`.

### Save the bucket and key on the project

Save the bucket and key on each project, not on your account. Use the key’s ARN, the bucket’s ARN, and the ID of the account that owns the bucket:

```bash
aws bedrock put-project-data-retention-storage \
  --project-identifier "$PROJECT_ID" \
  --model-provider anthropic \
  --storage-destination customer_managed \
  --storage-configuration "kmsKeyArn=arn:aws:kms:us-east-1:111122223333:key/1234abcd-12ab-34cd-56ef-1234567890ab,s3BucketArn=arn:aws:s3:::amzn-s3-demo-bucket,s3BucketOwner=111122223333" \
  --region us-east-1
```

If AWS returns a `ConflictException`, Anthropic’s approval hasn’t reached AWS yet. Try again in a few minutes.
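
In a script, you could retry only on that error and stop on any other. This sketch assumes that the AWS CLI includes the exception name in its error output. The function name, the delay, and the number of attempts are hypothetical.

```python
import subprocess
import time


def run_with_conflict_retry(command, attempts=5, delay_s=120, run=subprocess.run, sleep=time.sleep):
    """Hypothetical helper: retry an AWS CLI command while it returns ConflictException."""
    for attempt in range(1, attempts + 1):
        result = run(command, capture_output=True, text=True)
        if result.returncode == 0:
            return result.stdout
        # Assumption: the exception name appears in the CLI's stderr.
        if "ConflictException" not in result.stderr or attempt == attempts:
            raise RuntimeError(result.stderr.strip())
        sleep(delay_s)  # Give the approval time to reach AWS.
```

Pass the `put-project-data-retention-storage` command as a list of arguments.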

### Turn on EFS for the project

Enroll the project in EFS:

```bash
aws bedrock put-trusted-access-program-project-enrollment \
  --program-identifier anthropic-efs \
  --project-identifier "$PROJECT_ID" \
  --opt-in enabled \
  --region us-east-1
```

## 4. Send requests

Send every EFS request to the `bedrock-runtime` endpoint in the project’s Region, and name both the project and its linked user profile. If the profile is missing or isn’t the one linked to the project, the request fails with a 400 error. A request that names no project can be served without EFS and without an error.
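
Because a missing project might not raise an error, it can help to check both IDs in your own code before each request. This sketch builds the two EFS arguments that the Python sample on this page passes to `messages.create`. The function name is hypothetical.

```python
from typing import Optional


def efs_request_args(project_id: Optional[str], profile_id: Optional[str]) -> dict:
    """Hypothetical helper: refuse to build a request that lacks either ID."""
    if not project_id:
        raise ValueError("An EFS request must name a Bedrock project")
    if not (profile_id or "").startswith("uprof_"):
        raise ValueError("An EFS request must name the linked user profile")
    return {
        "user_profile_id": profile_id,
        "extra_headers": {"X-Amzn-Bedrock-ProjectIdentifier": project_id},
    }


args = efs_request_args("proj_abc123def456", "uprof_011CZkZCu8hGbp5mYRQgUmz9")
```

Unpack the result into the call with `**args`. Look up both IDs from the same end-customer record so that they always match.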

With the Anthropic SDK, [install the latest version and its Bedrock package](https://platform.claude.com/docs/en/build-with-claude/claude-in-amazon-bedrock#install-an-sdk). Its `bedrock-runtime` client calls `InvokeModel`, so send the project ID in the `X-Amzn-Bedrock-ProjectIdentifier` header. The SDK’s workspace ID argument doesn’t name the project. The cURL sample calls the `/anthropic/v1/messages` path instead, and sends the project ID in the `anthropic-workspace-id` header.

<CodeGroup exclude="shell:CLI">
  ```bash cURL
  curl https://bedrock-runtime.us-east-1.amazonaws.com/anthropic/v1/messages \
    --aws-sigv4 "aws:amz:us-east-1:bedrock" \
    -u "$AWS_ACCESS_KEY_ID:$AWS_SECRET_ACCESS_KEY" \
    -H "x-amz-security-token: $AWS_SESSION_TOKEN" \
    -H "content-type: application/json" \
    -H "anthropic-version: 2023-06-01" \
    -H "anthropic-workspace-id: proj_abc123def456" \
    -d '{
      "model": "us.anthropic.claude-fable-5-2",
      "max_tokens": 128,
      "messages": [{"role": "user", "content": "Hello"}],
      "user_profile_id": "uprof_011CZkZCu8hGbp5mYRQgUmz9"
    }'
  ```

  <CodeGroupItem language="CLI">
    The `ant` CLI can’t name a Bedrock project on this request. Use cURL or the SDK.
  </CodeGroupItem>

  ```python Python
  from anthropic import AnthropicBedrock

  client = AnthropicBedrock(aws_region="us-east-1")

  message = client.messages.create(
      model="us.anthropic.claude-fable-5-2",
      max_tokens=128,
      messages=[{"role": "user", "content": "Hello"}],
      user_profile_id="uprof_011CZkZCu8hGbp5mYRQgUmz9",
      extra_headers={"X-Amzn-Bedrock-ProjectIdentifier": "proj_abc123def456"},
  )

  print(message.content)
  ```

  ```typescript TypeScript
  import { AnthropicBedrock } from "@anthropic-ai/bedrock-sdk";

  const client = new AnthropicBedrock({ awsRegion: "us-east-1" });

  const message = await client.messages.create(
    {
      model: "us.anthropic.claude-fable-5-2",
      max_tokens: 128,
      messages: [{ role: "user", content: "Hello" }],
      user_profile_id: "uprof_011CZkZCu8hGbp5mYRQgUmz9"
    },
    { headers: { "X-Amzn-Bedrock-ProjectIdentifier": "proj_abc123def456" } }
  );

  console.log(message);
  ```

  ```csharp C#
  using Anthropic.Bedrock;
  using Anthropic.Models.Messages;

  // Set AWS_REGION to us-east-1
  AnthropicBedrockClient client = new(
      await AnthropicBedrockCredentialsHelper.FromEnv()
          ?? throw new InvalidOperationException("AWS credentials not configured.")
  );

  var message = await client
      .WithOptions(options =>
          options with
          {
              ExtraHeaders = new Dictionary<string, string>
              {
                  ["X-Amzn-Bedrock-ProjectIdentifier"] = "proj_abc123def456",
              },
          }
      )
      .Messages.Create(
          new()
          {
              Model = "us.anthropic.claude-fable-5-2",
              MaxTokens = 128,
              Messages = [new UserMessageParam { Content = "Hello" }],
              UserProfileID = "uprof_011CZkZCu8hGbp5mYRQgUmz9",
          }
      );

  Console.WriteLine(message);
  ```

  ```go Go
  package main

  import (
  	"context"
  	"fmt"
  	"log"

  	"github.com/anthropics/anthropic-sdk-go/v2"
  	"github.com/anthropics/anthropic-sdk-go/v2/bedrock"
  	"github.com/anthropics/anthropic-sdk-go/v2/option"
  	"github.com/aws/aws-sdk-go-v2/config"
  )

  func main() {
  	ctx := context.Background()
  	client := anthropic.NewClient(
  		bedrock.WithLoadDefaultConfig(ctx, config.WithRegion("us-east-1")),
  	)

  	message, err := client.Messages.New(
  		ctx,
  		anthropic.MessageNewParams{
  			Model:     "us.anthropic.claude-fable-5-2",
  			MaxTokens: 128,
  			Messages: []anthropic.MessageParam{
  				anthropic.NewUserMessage(anthropic.NewTextBlock("Hello")),
  			},
  			UserProfileID: anthropic.String("uprof_011CZkZCu8hGbp5mYRQgUmz9"),
  		},
  		option.WithHeader("X-Amzn-Bedrock-ProjectIdentifier", "proj_abc123def456"),
  	)
  	if err != nil {
  		log.Fatal(err)
  	}

  	fmt.Println(message.RawJSON())
  }
  ```

  ```java Java
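  import com.anthropic.bedrock.backends.BedrockBackend;
  import com.anthropic.client.AnthropicClient;
  import com.anthropic.client.okhttp.AnthropicOkHttpClient;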
  import com.anthropic.models.messages.MessageCreateParams;
  import software.amazon.awssdk.auth.credentials.DefaultCredentialsProvider;
  import software.amazon.awssdk.regions.Region;

  void main() {
      AnthropicClient client = AnthropicOkHttpClient.builder()
          .backend(BedrockBackend.builder()
              .awsCredentialsProvider(DefaultCredentialsProvider.builder().build())
              .region(Region.US_EAST_1)
              .build())
          .build();

      var params = MessageCreateParams.builder()
          .model("us.anthropic.claude-fable-5-2")
          .maxTokens(128L)
          .addUserMessage("Hello")
          .userProfileId("uprof_011CZkZCu8hGbp5mYRQgUmz9")
          .putAdditionalHeader("X-Amzn-Bedrock-ProjectIdentifier", "proj_abc123def456")
          .build();
      var message = client.messages().create(params);

      IO.println(message.content());
  }
  ```

  ```php PHP
  <?php

  // Assumes the SDK was installed with Composer
  require __DIR__ . '/vendor/autoload.php';

  use Anthropic\Bedrock\Client as BedrockClient;

  $client = BedrockClient::fromEnvironment(region: 'us-east-1');

  $message = $client->messages->create(
      maxTokens: 128,
      messages: [['role' => 'user', 'content' => 'Hello']],
      model: 'us.anthropic.claude-fable-5-2',
      userProfileID: 'uprof_011CZkZCu8hGbp5mYRQgUmz9',
      requestOptions: [
          'extraHeaders' => [
              'X-Amzn-Bedrock-ProjectIdentifier' => 'proj_abc123def456',
          ],
      ],
  );

  echo json_encode($message, JSON_PRETTY_PRINT), PHP_EOL;
  ```

  ```ruby Ruby
  # Requires the aws-sdk-bedrockruntime gem
  require "anthropic"

  client = Anthropic::BedrockClient.new(aws_region: "us-east-1")

  message = client.messages.create(
    model: "us.anthropic.claude-fable-5-2",
    max_tokens: 128,
    messages: [{ role: "user", content: "Hello" }],
    user_profile_id: "uprof_011CZkZCu8hGbp5mYRQgUmz9",
    request_options: {
      extra_headers: { "X-Amzn-Bedrock-ProjectIdentifier" => "proj_abc123def456" }
    }
  )

  puts message
  ```

  ```rust Rust
  // cargo add anthropic --features bedrock
  // cargo add tokio --features macros,rt-multi-thread
  use anthropic::{
      platforms::bedrock,
      types::messages::{MessageCreateParams, MessageParam},
  };

  #[tokio::main]
  async fn main() -> anthropic::Result<()> {
      let client = bedrock::ClientBuilder::from_env()
          .region("us-east-1")
          .build()?;

      let model = "us.anthropic.claude-fable-5-2";
      let params = MessageCreateParams::builder()
          .model(model)
          .max_tokens(128)
          .messages([MessageParam::user("Hello")])
          .user_profile_id("uprof_011CZkZCu8hGbp5mYRQgUmz9")
          .build();
      let message = client
          .messages()
          .create(params)
          .header("X-Amzn-Bedrock-ProjectIdentifier", "proj_abc123def456")
          .await?;

      println!("{}", message.text());
      Ok(())
  }
  ```
</CodeGroup>

Each API takes the project ID and the user profile ID in its own way. The streaming version of an API takes them the same way as the non-streaming version:

| API | Where the project ID goes | Where `user_profile_id` goes |
| ----- | ----- | ----- |
| Messages | `anthropic-workspace-id` header | Body |
| `InvokeModel` | `X-Amzn-Bedrock-ProjectIdentifier` header | Body |
| `Converse` | `projectIdentifier` in the body | `additionalModelRequestFields` |

In an AWS SDK, pass the project ID as `projectIdentifier`. A request that names an end customer’s project can’t use an application inference profile.
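
As a rough sketch of how the two IDs land in an AWS SDK call, the following Python builds the arguments for `InvokeModel` and `Converse`. The helper names are hypothetical, and the `anthropic_version` value is an assumption based on the usual Bedrock request format for Claude.

```python
import json


def invoke_model_args(model_id, project_id, user_profile_id, prompt):
    """Hypothetical helper: build keyword arguments for InvokeModel."""
    body = {
        # Assumption: the usual Bedrock version string for Claude requests
        "anthropic_version": "bedrock-2023-05-31",
        "max_tokens": 128,
        "messages": [{"role": "user", "content": prompt}],
        # InvokeModel takes the user profile ID in the request body
        "user_profile_id": user_profile_id,
    }
    return {
        "modelId": model_id,
        "projectIdentifier": project_id,
        "body": json.dumps(body),
    }


def converse_args(model_id, project_id, user_profile_id, prompt):
    """Hypothetical helper: build keyword arguments for Converse."""
    return {
        "modelId": model_id,
        "projectIdentifier": project_id,
        "messages": [{"role": "user", "content": [{"text": prompt}]}],
        "inferenceConfig": {"maxTokens": 128},
        # Converse takes the user profile ID as an additional model field
        "additionalModelRequestFields": {"user_profile_id": user_profile_id},
    }
```

With boto3, you would pass the result to a `bedrock-runtime` client, for example `client.converse(**converse_args(...))`, assuming your boto3 version accepts `projectIdentifier`.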

## Review Safety Cases

When automated review finds possible misuse, a Case file appears in the bucket under `review-cases/`. It lists the flagged transcripts. Whoever holds the bucket should:

1. Read the transcripts and [investigate the Safety Case](https://platform.claude.com/docs/en/manage-claude/enterprise-frontier-safeguards/flagged-cases#investigate).
2. Within 7 calendar days of the Case’s arrival, save a response as `review-responses/CASE_ID.json`, with the Case’s ID as `CASE_ID`. Use only the following fields, because a response with other fields is dropped.

```json
{
  "schema_version": 1,
  "case_id": "<id from the Case file>",
  "submitted_at": "2026-12-17T19:12:40Z",
  "determination": "no_violation",
  "policy_categories": [],
  "verdicts": []
}
```

For a violation, set `determination` to `violation`, and copy up to four of the Case’s `policy_categories` that you confirmed. If none of them fits, use the category `other`.
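
These rules can be applied in code before you save the file. The following is a minimal sketch: the `build_response` name is hypothetical, and it assumes `verdicts` can stay empty, as in the sample response.

```python
import json
from datetime import datetime, timezone

MAX_CATEGORIES = 4


def build_response(case_id, violation, confirmed_categories=()):
    """Hypothetical helper: return the object key and JSON body of a response."""
    categories = []
    if violation:
        # Fall back to "other" when no category from the Case fits
        categories = list(confirmed_categories) or ["other"]
        if len(categories) > MAX_CATEGORIES:
            raise ValueError("A response can list up to four categories.")

    # Include only the allowed fields, because extra fields drop the response
    response = {
        "schema_version": 1,
        "case_id": case_id,
        "submitted_at": datetime.now(timezone.utc).strftime("%Y-%m-%dT%H:%M:%SZ"),
        "determination": "violation" if violation else "no_violation",
        "policy_categories": categories,
        # Assumption: left empty, as in the sample response
        "verdicts": [],
    }
    return f"review-responses/{case_id}.json", json.dumps(response, indent=2)
```

The sketch raises an error on a fifth category instead of trimming the list, so the reviewer decides which four to keep.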

If an end customer’s Safety Cases go unanswered and Anthropic can’t reach you, that end customer might lose access to [the models that EFS covers](https://platform.claude.com/docs/en/manage-claude/enterprise-frontier-safeguards/platforms#availability). To request that access be restored, contact your Anthropic account team.
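
One way to keep Cases from going unanswered is to compare the Cases you received with the keys under `review-responses/`. This sketch uses a hypothetical helper. It assumes you already know each Case’s ID and arrival time, and it sets the deadline 7 days after arrival.

```python
from datetime import datetime, timedelta

# Respond within 7 calendar days of the Case's arrival
RESPONSE_WINDOW = timedelta(days=7)


def unanswered_cases(
    arrivals: dict[str, datetime], response_keys: list[str]
) -> list[tuple[datetime, str]]:
    """Hypothetical helper: list (deadline, case ID) pairs, earliest first."""
    answered = set(response_keys)
    return sorted(
        (arrived + RESPONSE_WINDOW, case_id)
        for case_id, arrived in arrivals.items()
        # Checks only that a response file exists; a response with other fields is dropped
        if f"review-responses/{case_id}.json" not in answered
    )
```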

## Keep access working

[Track each end customer’s approval status](https://platform.claude.com/docs/en/manage-claude/enterprise-frontier-safeguards/platforms-manage-customers#respond-to-status-changes), and [use the newest eligibility list](https://platform.claude.com/docs/en/manage-claude/enterprise-frontier-safeguards/platforms-manage-customers#check-for-new-versions) for new end customers.

If a key or bucket becomes unavailable, restore access within 24 hours. After that, the end customers who use that bucket and key can lose access to [the models that EFS covers](https://platform.claude.com/docs/en/manage-claude/enterprise-frontier-safeguards/platforms#availability).
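
A scheduled check can help you notice a problem well inside the 24-hour window. The following sketch assumes the key is an AWS KMS key and that `s3` and `kms` are boto3 clients. The function name is hypothetical.

```python
def storage_problems(s3, kms, bucket, key_id):
    """Hypothetical helper: return a list of problems, empty if none were found."""
    problems = []

    try:
        # Fails if the bucket is missing or the caller can't access it
        s3.head_bucket(Bucket=bucket)
    except s3.exceptions.ClientError as error:
        problems.append(f"Bucket {bucket} is unavailable: {error}")

    try:
        # Assumption: the key is an AWS KMS key
        state = kms.describe_key(KeyId=key_id)["KeyMetadata"]["KeyState"]
        if state != "Enabled":
            problems.append(f"Key {key_id} is in state {state}")
    except kms.exceptions.ClientError as error:
        problems.append(f"Key {key_id} is unavailable: {error}")

    return problems
```

The check runs with the caller’s credentials, so it doesn’t catch a bucket policy or key policy change that blocks only other principals.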

## Turn off EFS for an end customer

Without EFS, Amazon stores and reviews an end customer’s retained requests. When an end customer leaves EFS or loses approval, do the following:

1. [Send their requests without a project](https://platform.claude.com/docs/en/manage-claude/enterprise-frontier-safeguards/platforms-amazon-bedrock#without-efs).
2. Repeat [Turn on EFS for the project](https://platform.claude.com/docs/en/manage-claude/enterprise-frontier-safeguards/platforms-amazon-bedrock#turn-on-efs) with `--opt-in disabled`.

Follow the steps in this order: after EFS is off, requests that still name the project can fail with a 400 error.
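
Step 1 is simpler if one place in your code decides whether a request names a project. This is a minimal sketch for the Anthropic Python SDK’s Bedrock client. The `EndCustomer` record, its fields, and the helper are hypothetical stand-ins for your own customer data.

```python
from dataclasses import dataclass
from typing import Optional


@dataclass
class EndCustomer:
    """Hypothetical record of one end customer."""

    user_profile_id: str
    project_id: Optional[str] = None
    efs_active: bool = False


def attribution_args(customer: EndCustomer) -> dict:
    """Hypothetical helper: extra arguments for client.messages.create."""
    # The user profile ID is sent with or without EFS
    args = {"user_profile_id": customer.user_profile_id}
    # Name the project only while EFS is active for this end customer
    if customer.efs_active and customer.project_id:
        args["extra_headers"] = {
            "X-Amzn-Bedrock-ProjectIdentifier": customer.project_id
        }
    return args
```

With this design, you set `efs_active` to `False` first, and then run the command with `--opt-in disabled`.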

## Other kinds of end customer

Some end customers need a different user profile setup:

| The end customer | What to do |
| ----- | ----- |
| Has a user profile and keeps it | [Mark that profile as eligible](https://platform.claude.com/docs/en/manage-claude/enterprise-frontier-safeguards/platforms-onboard#mark-eligible) instead of creating one. |
| Needs a different user profile | Avoid changing the profile. If you must, change it no more than once in any 30-day period.<br />A linked project can’t move to another profile, so repeat [Onboard an end customer](https://platform.claude.com/docs/en/manage-claude/enterprise-frontier-safeguards/platforms-amazon-bedrock#onboard) with a new profile and a new project. |
| Buys API access from you | [Set the profile’s access type](https://platform.claude.com/docs/en/manage-claude/user-profiles/attribute-requests#decide-who-gets-a-profile) to `passthrough`. |
| Serves Claude to their own customers | [Use two user profiles](https://platform.claude.com/docs/en/manage-claude/enterprise-frontier-safeguards/platforms-eligibility-rules#customers-who-serve-claude), because only their internal use gets EFS. |
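
The 30-day limit on profile changes can be enforced with a small guard in your onboarding code. This sketch uses a hypothetical helper and assumes you record the date of each end customer’s last profile change.

```python
from datetime import date, timedelta
from typing import Optional

CHANGE_INTERVAL = timedelta(days=30)


def can_change_profile(last_change: Optional[date], today: date) -> bool:
    """Hypothetical helper: allow at most one change in any 30-day period."""
    # Assumption: None means the profile has never been changed
    if last_change is None:
        return True
    return today - last_change >= CHANGE_INTERVAL
```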

### If an end customer doesn’t use EFS

End customers without EFS don’t need a project. [Create their user profile](https://platform.claude.com/docs/en/manage-claude/user-profiles/attribute-requests#send-the-create-request) without the attestation, and send only their [user profile ID](https://platform.claude.com/docs/en/manage-claude/user-profiles/platforms#amazon-bedrock-models). If their requests are retained, Amazon stores and reviews them.

To serve them Claude Fable models or Claude Opus 5.6, set your account’s retention mode to `aws_review` in each Region that you use:

```bash
aws bedrock put-account-data-retention --mode aws_review --region us-east-1
```
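
If you use several Regions, you could repeat the command from a script. This sketch assumes the AWS CLI is on your `PATH` and has credentials for the account. The function names are hypothetical.

```python
import subprocess


def retention_command(region):
    """Hypothetical helper: build the AWS CLI command for one Region."""
    return [
        "aws", "bedrock", "put-account-data-retention",
        "--mode", "aws_review",
        "--region", region,
    ]


def set_retention(regions):
    """Hypothetical helper: run the command once for each Region."""
    for region in regions:
        # Assumption: the AWS CLI is installed and configured.
        # check=True stops at the first Region where the command fails.
        subprocess.run(retention_command(region), check=True)
```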

## What differs on Amazon Bedrock

This page links to EFS pages that describe Claude Platform. On Amazon Bedrock, read them with these changes:

| Where a page describes | On Amazon Bedrock |
| ----- | ----- |
| A workspace with EFS on | Use the end customer’s project. |
| A workspace without EFS | [Send requests without a project](https://platform.claude.com/docs/en/manage-claude/enterprise-frontier-safeguards/platforms-amazon-bedrock#without-efs). |
| Setting up storage | [Set it up through AWS](https://platform.claude.com/docs/en/manage-claude/enterprise-frontier-safeguards/platforms-amazon-bedrock#bucket-and-key). |
| Getting Safety Cases | They come [only as files](https://platform.claude.com/docs/en/manage-claude/enterprise-frontier-safeguards/platforms-amazon-bedrock#review-safety-cases). |
| Alerts for new Safety Cases | Use [S3 event notifications](https://platform.claude.com/docs/en/manage-claude/enterprise-frontier-safeguards/platforms-amazon-bedrock#create-bucket-and-key). |
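
For alerts, the code that receives the S3 event notification has to pick out new Case files. The following sketch assumes the standard S3 event message format, delivered as a parsed JSON object. The function name is hypothetical.

```python
from urllib.parse import unquote_plus


def new_case_files(event):
    """Hypothetical helper: list (bucket, key) pairs for new Case files."""
    cases = []
    # Assumption: the standard S3 event message format
    for record in event.get("Records", []):
        if not record["eventName"].startswith("ObjectCreated:"):
            continue
        # S3 URL-encodes object keys in event messages
        key = unquote_plus(record["s3"]["object"]["key"])
        if key.startswith("review-cases/"):
            cases.append((record["s3"]["bucket"]["name"], key))
    return cases
```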

## More on EFS for your customers

<CardGroup cols={1}>
  <Card title="Offer EFS to your customers" icon="shield" href="https://platform.claude.com/docs/en/manage-claude/enterprise-frontier-safeguards/platforms">
    How it works, and which path fits.
  </Card>
</CardGroup>