---
title: Offer Enterprise Frontier Safeguards on Claude Models on Google Cloud (Google managed)
url: https://platform.claude.com/docs/en/manage-claude/enterprise-frontier-safeguards/platforms-claude-on-google-cloud
description: Set up your Google Cloud project as an Enterprise Frontier Safeguards platform, onboard each end customer, and send their requests.
---

This guide is for platforms: companies that serve Claude to their own customers (“end customers”) from a Google Cloud project. With [Enterprise Frontier Safeguards (EFS)](https://platform.claude.com/docs/en/manage-claude/enterprise-frontier-safeguards/overview), retained prompts and responses are stored in a Cloud Storage bucket in your own project. EFS is in beta, which Google Cloud calls Preview. For background, see [Offer Enterprise Frontier Safeguards to your customers](https://platform.claude.com/docs/en/manage-claude/enterprise-frontier-safeguards/platforms).

Each end customer has their own [user profile](https://platform.claude.com/docs/en/manage-claude/user-profiles), and you send its ID on every request you make for them. That way, an issue with one end customer can be isolated from the others.

<Frame>
  ![Two end customers, each with their own user profile, whose requests go through your Google Cloud project](https://platform.claude.com/docs/images/efs-for-your-customers-claude-on-google-cloud.svg)

  Two end customers, A and B, are side by side. Each has their own user profile in your Anthropic organization. Requests for both go through your Google Cloud project, which has Enterprise Frontier Safeguards (EFS) on and stores retained data in your bucket.
</Frame>

Complete steps 1 to 3 once, and repeat step 4 for each end customer.

## Prerequisites

You need four things:

* **Anthropic organization:** An organization on the [Claude Console](https://platform.claude.com), created as a company and not through Google Cloud Marketplace.
* **Google Cloud project:** A project where you have the Owner role, that serves no production traffic yet, and that you use only for end customers with EFS.
* **Role:** Organization Admin in that Anthropic organization.
* **Tools:** The gcloud CLI (signed in with `gcloud auth login`), the [`ant` CLI](https://platform.claude.com/docs/en/cli-sdks-libraries/cli/quickstart#installation), `jq`, and Terraform 1.9 or later.
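
To catch a missing tool before you start, you can run a quick local check. This is a minimal sketch, assuming the tools are on your `PATH` and that `terraform version -json` reports a `terraform_version` field. The helper names are hypothetical, and the check doesn’t confirm that you’re signed in to gcloud.

```python
import json
import shutil
import subprocess

REQUIRED_TOOLS = ("gcloud", "ant", "jq", "terraform")
MIN_TERRAFORM = (1, 9)


def missing_tools(which=shutil.which):
    """Hypothetical helper: return the required tools that aren't on PATH."""
    return [tool for tool in REQUIRED_TOOLS if which(tool) is None]


def terraform_is_recent(version):
    """Compare major and minor as integers, so 1.10 counts as newer than 1.9."""
    major, minor = (int(part) for part in version.split(".")[:2])
    return (major, minor) >= MIN_TERRAFORM


def installed_terraform_version():
    # Assumption: the JSON output includes a "terraform_version" field.
    result = subprocess.run(
        ["terraform", "version", "-json"], capture_output=True, text=True, check=True
    )
    return json.loads(result.stdout)["terraform_version"]


missing = missing_tools()
if missing:
    print("Install these tools first:", ", ".join(missing))
elif not terraform_is_recent(installed_terraform_version()):
    print("Upgrade Terraform to 1.9 or later.")
else:
    print("All tools found.")
```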

If you use [domain-restricted sharing or VPC Service Controls](https://platform.claude.com/docs/en/manage-claude/enterprise-frontier-safeguards/platforms-claude-on-google-cloud#google-cloud-restrictions), talk to your Anthropic account team first.

Do not use EFS for traffic that includes protected health information (PHI), even if you have a Business Associate Agreement (BAA) with your cloud provider. If your company has a BAA with Anthropic, EFS is not currently available for your organization on this platform.

## 1. Get access

Link your projects first, and then ask for Anthropic’s approval.

### Link your Google Cloud projects

<Warning>
  You can’t unlink a project yourself, so check which Anthropic organization you’re signed in to on the Verification Portal.
</Warning>

Don’t use a project that already serves production traffic, because its requests can be refused during setup. If another of your Anthropic organizations uses the project, ask your account team first.

Your buckets and encryption key can be in the project that calls Claude or in another one. Link each project you’ll use:

1. In the [Verification Portal](https://portal.anthropic.com), open **Linked accounts** and click **Link account**.
2. Select **Google Cloud** and enter your project ID.
3. Run the gcloud commands that the portal shows and click **I’ve granted access**.
4. Select **Customer use** and click **Verify**.

### Get approved

Ask your Anthropic account team to approve your organization as an EFS platform. Tell them your organization’s name, whether you’ll use your own encryption key, and the project number (not the project ID) of each project that will call Claude with EFS. This command prints a project’s number:

```bash
gcloud projects describe PROJECT_ID --format='value(projectNumber)'
```
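
If several projects will call Claude, a short script can run that command for each one. This is a minimal sketch that assumes gcloud is signed in. The `project_numbers` helper is hypothetical.

```python
import subprocess


def project_numbers(project_ids, run=subprocess.run):
    """Hypothetical helper: map each project ID to its project number."""
    numbers = {}
    for project_id in project_ids:
        # No shell is involved, so the --format value needs no extra quoting.
        result = run(
            ["gcloud", "projects", "describe", project_id, "--format=value(projectNumber)"],
            capture_output=True,
            text=True,
            check=True,
        )
        numbers[project_id] = result.stdout.strip()
    return numbers
```

Call `project_numbers` with your project IDs and send the resulting numbers to your account team.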

When they ask, [accept the EFS terms](https://platform.claude.com/docs/en/manage-claude/enterprise-frontier-safeguards/platforms-set-up#sign-the-terms) for customer use.

Once you’re approved, they send you the Terraform module for your buckets. Unpack it, and check the files as `module/cms-setup/README.md` describes:

```bash
mkdir module && tar -xf download.tar -C module
```

## 2. Set up storage

You create the buckets and an optional key in Google Cloud, and then tell Anthropic to use them.

### Choose your regions

In this guide, a region is a group of endpoints. Each region you use needs its own bucket in the location shown:

| Region | Endpoints it covers | Bucket location |
| ----- | ----- | ----- |
| `us` | US multi-region | `us-west3` |
| `eu` | EU multi-region | `europe-west4` |
| `global` | Global | `us-east4` |

To use a regional endpoint, ask your account team first. EFS doesn’t cover batch prediction, and the [other EFS limits](https://platform.claude.com/docs/en/manage-claude/enterprise-frontier-safeguards/setup-google-cloud-agent-platform) also apply. Google lists the [models that EFS covers](https://docs.cloud.google.com/gemini/platform/models/partner-models/claude/enterprise-frontier-safeguards).

### Create your buckets

<Note>
  A bucket’s name must be globally unique, and you can’t change its name or location later.
</Note>

Turn on these services in each project that will hold a bucket or key:

```bash
gcloud services enable \
  storage.googleapis.com cloudkms.googleapis.com iam.googleapis.com \
  --project=BUCKET_PROJECT_ID
```

Save this as `main.tf` next to the `module` folder, with a bucket for [each region you chose](https://platform.claude.com/docs/en/manage-claude/enterprise-frontier-safeguards/platforms-claude-on-google-cloud#choose-regions). Your organization ID is in the Console’s [organization settings](https://platform.claude.com/settings/organization).

<File filename="main.tf">
  ```hcl
  module "anthropic_cms" {
    source           = "./module/cms-setup"
    project_id       = "BUCKET_PROJECT_ID"
    anthropic_org_id = "YOUR_ANTHROPIC_ORGANIZATION_ID"
    contents         = "records_transcripts_cases"

    buckets = {
      us = {
        name           = "YOUR_BUCKET_US"
        location       = "us-west3"
        endpoint_group = "us"
      }
    }
  }

  output "anthropic_enrollment" { value = module.anthropic_cms.enrollment }
  ```
</File>

Keep the `contents` line so that you can [review possible misuse](https://platform.claude.com/docs/en/manage-claude/enterprise-frontier-safeguards/platforms-claude-on-google-cloud#review-safety-cases). Your bucket then holds records (encrypted copies of prompts and responses), Safety Cases, and readable text copies of flagged prompts and responses.
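
If you chose more than one region, the `buckets` map needs one entry per region. This sketch generates that map from the region table so that each bucket gets the matching location. The helper name and `YOUR_BUCKET_EU` are placeholders.

```python
# Locations copied from the region table.
BUCKET_LOCATIONS = {"us": "us-west3", "eu": "europe-west4", "global": "us-east4"}


def buckets_block(bucket_names):
    """Hypothetical helper: render the HCL `buckets` map for main.tf."""
    lines = ["buckets = {"]
    for region, name in bucket_names.items():
        lines += [
            f"  {region} = {{",
            f'    name           = "{name}"',
            # An unknown region raises KeyError instead of guessing a location.
            f'    location       = "{BUCKET_LOCATIONS[region]}"',
            f'    endpoint_group = "{region}"',
            "  }",
        ]
    lines.append("}")
    return "\n".join(lines)


print(buckets_block({"us": "YOUR_BUCKET_US", "eu": "YOUR_BUCKET_EU"}))
```

Paste the output over the `buckets` map in `main.tf`. Deriving the location from the region helps because you can’t move a bucket later.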

Create the buckets:

```bash
gcloud auth application-default login
terraform init
terraform plan -out=efs.plan
terraform apply efs.plan
```

### Set up bucket notifications

Set up [Pub/Sub notifications](https://cloud.google.com/storage/docs/pubsub-notifications) on each bucket so that you don’t miss a [Safety Case to review](https://platform.claude.com/docs/en/manage-claude/enterprise-frontier-safeguards/platforms-claude-on-google-cloud#review-safety-cases) or a [Safety Notice](https://platform.claude.com/docs/en/manage-claude/enterprise-frontier-safeguards/safety-case-files#notice):

```bash
gcloud services enable pubsub.googleapis.com --project=BUCKET_PROJECT_ID

gcloud storage buckets notifications create gs://YOUR_BUCKET \
  --topic=efs-cases --event-types=OBJECT_FINALIZE \
  --object-prefix=review-cases/ --project=BUCKET_PROJECT_ID

gcloud storage buckets notifications create gs://YOUR_BUCKET \
  --topic=efs-cases --event-types=OBJECT_FINALIZE \
  --object-prefix=review-notices/ --project=BUCKET_PROJECT_ID
```
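
Each bucket needs both notifications, so it’s easy to miss one when you have several regions. This minimal sketch prints the two commands for every bucket so that you can review them before you run them. It assumes that all buckets are in one project, and the helper name and bucket names are placeholders.

```python
import shlex

PREFIXES = ("review-cases/", "review-notices/")


def notification_commands(buckets, project_id, topic="efs-cases"):
    """Hypothetical helper: build one command per bucket and prefix."""
    return [
        [
            "gcloud", "storage", "buckets", "notifications", "create", f"gs://{bucket}",
            f"--topic={topic}",
            "--event-types=OBJECT_FINALIZE",
            f"--object-prefix={prefix}",
            f"--project={project_id}",  # Assumption: one project holds every bucket.
        ]
        for bucket in buckets
        for prefix in PREFIXES
    ]


# Print the commands for review. Nothing is run here.
for command in notification_commands(["YOUR_BUCKET_US", "YOUR_BUCKET_EU"], "BUCKET_PROJECT_ID"):
    print(shlex.join(command))
```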

Each new or overwritten file under `review-cases/` or `review-notices/` now sends a message to the `efs-cases` topic. To get alerts, [create a subscription](https://cloud.google.com/pubsub/docs/create-subscription) for your ticketing or on-call tool.
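
Both kinds of file arrive on the same topic, so your subscriber has to tell them apart. This sketch does so with the `eventType`, `bucketId`, `objectId`, and `objectGeneration` attributes that Cloud Storage puts on its notifications. The alert fields, the `kind` values, and the sample object name are hypothetical, so adapt them to your tool.

```python
# The kind labels are hypothetical names for your own tooling.
PREFIX_KINDS = {"review-cases/": "safety_case", "review-notices/": "safety_notice"}


def to_alert(attributes):
    """Hypothetical helper: turn message attributes into an alert, or None to skip."""
    if attributes.get("eventType") != "OBJECT_FINALIZE":
        return None
    object_id = attributes["objectId"]
    for prefix, kind in PREFIX_KINDS.items():
        if object_id.startswith(prefix):
            uri = f"gs://{attributes['bucketId']}/{object_id}"
            return {
                "kind": kind,
                "uri": uri,
                # The generation changes on overwrite but not on redelivery.
                "dedupe_key": f"{uri}#{attributes['objectGeneration']}",
            }
    return None


print(to_alert({
    "eventType": "OBJECT_FINALIZE",
    "bucketId": "YOUR_BUCKET_US",
    "objectId": "review-cases/example",  # Hypothetical object name.
    "objectGeneration": "1",
}))
```

Pub/Sub can deliver a message more than once, so the deduplication key lets your tool open one ticket per file version.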

### Sign in as an admin

The rest of this step calls the Admin API. A Console Admin API key can’t save buckets or keys, so sign in with [admin access](https://platform.claude.com/docs/en/cli-sdks-libraries/cli/authentication#admin-access):

```bash
unset ANTHROPIC_API_KEY
ant auth login --profile admin --admin
export ANTHROPIC_AUTH_TOKEN=$(ant auth print-credentials \
  --profile admin --access-token)
```

The token is short-lived. If a call returns a 401 error, run the `export` command again.
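
In a script, you can refresh the token automatically. This minimal sketch retries a call once after a 401 error, using the same `ant auth print-credentials` command. The helper names are hypothetical, and it assumes that your `send` function raises `urllib.error.HTTPError` on an error status, as `urllib.request.urlopen` does.

```python
import subprocess
import urllib.error


def fetch_admin_token():
    """Get a fresh access token for the admin profile."""
    result = subprocess.run(
        ["ant", "auth", "print-credentials", "--profile", "admin", "--access-token"],
        capture_output=True,
        text=True,
        check=True,
    )
    return result.stdout.strip()


def call_with_refresh(send, token, fetch_token=fetch_admin_token):
    """Hypothetical helper: call send(token) and retry once after a 401.

    Returns the result and the token that worked, so the caller can reuse it.
    """
    try:
        return send(token), token
    except urllib.error.HTTPError as error:
        if error.code != 401:
            raise  # Only an expired or invalid token is worth retrying here.
    token = fetch_token()
    return send(token), token  # A second 401 propagates to the caller.
```

Retrying only once keeps a revoked sign-in from turning into an endless loop.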

### Optional: Create your own encryption key

With your own key, you can cut off access to the encrypted records by disabling it, which also [stops end customers’ requests](https://platform.claude.com/docs/en/manage-claude/enterprise-frontier-safeguards/platforms-claude-on-google-cloud#keep-access-working). The key doesn’t protect the readable text copies and Safety Cases, which use the bucket’s own encryption.

One key can serve several regions. Create a key ring and key in a `LOCATION` that fits your data residency rules:

```bash
gcloud kms keyrings create KEY_RING \
  --project=KEY_PROJECT_ID --location=LOCATION

gcloud kms keys create KEY \
  --project=KEY_PROJECT_ID --keyring=KEY_RING --location=LOCATION \
  --purpose=encryption --protection-level=hsm
```

Give the EFS key service access to the key. Run these commands for each region that the key serves, using `ar-us`, `ar-eu`, or `ar-global` in the service account address:

```bash
gcloud kms keys add-iam-policy-binding KEY \
  --project=KEY_PROJECT_ID --keyring=KEY_RING --location=LOCATION \
  --member=serviceAccount:cmek-service@pinnacle-antfort-ar-us.iam.gserviceaccount.com \
  --role=roles/cloudkms.cryptoKeyEncrypterDecrypter

gcloud kms keys add-iam-policy-binding KEY \
  --project=KEY_PROJECT_ID --keyring=KEY_RING --location=LOCATION \
  --member=serviceAccount:cmek-service@pinnacle-antfort-ar-us.iam.gserviceaccount.com \
  --role=roles/cloudkms.viewer
```
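
A key that serves several regions needs both roles for each region’s service account. This sketch prints every binding so that you can review the list before you run it. The helper name is hypothetical, and the address pattern comes from the preceding commands.

```python
import shlex

ROLES = ("roles/cloudkms.cryptoKeyEncrypterDecrypter", "roles/cloudkms.viewer")


def key_binding_commands(key, key_ring, project_id, location, regions):
    """Hypothetical helper: build two IAM bindings for each region."""
    commands = []
    for region in regions:
        # region is "us", "eu", or "global".
        member = (
            f"serviceAccount:cmek-service@pinnacle-antfort-ar-{region}"
            ".iam.gserviceaccount.com"
        )
        for role in ROLES:
            commands.append([
                "gcloud", "kms", "keys", "add-iam-policy-binding", key,
                f"--project={project_id}",
                f"--keyring={key_ring}",
                f"--location={location}",
                f"--member={member}",
                f"--role={role}",
            ])
    return commands


# Print the commands for review. Nothing is run here.
for command in key_binding_commands("KEY", "KEY_RING", "KEY_PROJECT_ID", "LOCATION", ["us", "eu"]):
    print(shlex.join(command))
```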

Then, register the key with Anthropic and save the key ID from the response. The ID starts with `ekey_`:

<CodeGroup>
  ```bash cURL
  curl https://api.anthropic.com/v1/organizations/external_keys \
    -H "Authorization: Bearer $ANTHROPIC_AUTH_TOKEN" \
    -H "anthropic-version: 2026-10-21" \
    -H "content-type: application/json" \
    -d '{
      "display_name": "efs-google-cloud-us",
      "provider_config": {
        "type": "gcp",
        "key_name": "projects/KEY_PROJECT_ID/locations/LOCATION/keyRings/KEY_RING/cryptoKeys/KEY"
      }
    }'
  ```

  ```bash CLI
  ant organization:external-keys create <<'YAML'
  display_name: efs-google-cloud-us
  provider_config:
    type: gcp
    key_name: projects/KEY_PROJECT_ID/locations/LOCATION/keyRings/KEY_RING/cryptoKeys/KEY
  YAML
  ```

  ```python Python
  import anthropic

  client = anthropic.Anthropic()

  external_key = client.organization.external_keys.create(
      display_name="efs-google-cloud-us",
      provider_config={
          "type": "gcp",
          "key_name": "projects/KEY_PROJECT_ID/locations/LOCATION/keyRings/KEY_RING/cryptoKeys/KEY",
      },
  )

  print(external_key.id)
  ```

  ```typescript TypeScript
  import Anthropic from "@anthropic-ai/sdk";

  const client = new Anthropic();

  const externalKey = await client.organization.externalKeys.create({
    display_name: "efs-google-cloud-us",
    provider_config: {
      type: "gcp",
      key_name: "projects/KEY_PROJECT_ID/locations/LOCATION/keyRings/KEY_RING/cryptoKeys/KEY"
    }
  });

  console.log(externalKey.id);
  ```

  ```csharp C#
  using Anthropic;
  using Anthropic.Models.Organization.ExternalKeys;

  AnthropicClient client = new();

  var externalKey = await client.Organization.ExternalKeys.Create(new()
  {
      DisplayName = "efs-google-cloud-us",
      ProviderConfig = new GcpExternalKeyConfig
      {
          KeyName = "projects/KEY_PROJECT_ID/locations/LOCATION/keyRings/KEY_RING/cryptoKeys/KEY",
      },
  });

  Console.WriteLine(externalKey.ID);
  ```

  ```go Go
  package main

  import (
  	"context"
  	"fmt"
  	"log"

  	"github.com/anthropics/anthropic-sdk-go/v2"
  )

  func main() {
  	client := anthropic.NewClient()

  	externalKey, err := client.Organization.ExternalKeys.New(
  		context.Background(),
  		anthropic.OrganizationExternalKeyNewParams{
  			DisplayName: anthropic.String("efs-google-cloud-us"),
  			ProviderConfig: anthropic.OrganizationExternalKeyNewParamsProviderConfigUnion{
  				OfGCP: &anthropic.GCPExternalKeyConfigParam{
  					KeyName: "projects/KEY_PROJECT_ID/locations/LOCATION/keyRings/KEY_RING/cryptoKeys/KEY",
  				},
  			},
  		},
  	)
  	if err != nil {
  		log.Fatal(err)
  	}

  	fmt.Println(externalKey.ID)
  }
  ```

  ```java Java
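  import com.anthropic.client.AnthropicClient;
  import com.anthropic.client.okhttp.AnthropicOkHttpClient;
  import com.anthropic.models.organization.externalkeys.ExternalKeyCreateParams;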
  import com.anthropic.models.organization.externalkeys.GcpExternalKeyConfig;

  void main() {
      AnthropicClient client = AnthropicOkHttpClient.fromEnv();

      var params = ExternalKeyCreateParams.builder()
          .displayName("efs-google-cloud-us")
          .providerConfig(GcpExternalKeyConfig.builder()
              .keyName("projects/KEY_PROJECT_ID/locations/LOCATION/keyRings/KEY_RING/cryptoKeys/KEY")
              .build())
          .build();
      var externalKey = client.organization().externalKeys().create(params);

      IO.println(externalKey.id());
  }
  ```

  ```php PHP
  <?php

  require_once __DIR__ . '/vendor/autoload.php';

  use Anthropic\Client;
  use Anthropic\Organization\ExternalKeys\GCPExternalKeyConfig;

  $client = new Client();

  $externalKey = $client->organization->externalKeys->create(
      displayName: 'efs-google-cloud-us',
      providerConfig: GCPExternalKeyConfig::with(
          keyName: 'projects/KEY_PROJECT_ID/locations/LOCATION/keyRings/KEY_RING/cryptoKeys/KEY',
      ),
  );

  echo $externalKey->id, PHP_EOL;
  ```

  ```ruby Ruby
  require "anthropic"

  client = Anthropic::Client.new

  external_key = client.organization.external_keys.create(
    display_name: "efs-google-cloud-us",
    provider_config: {
      type: :gcp,
      key_name: "projects/KEY_PROJECT_ID/locations/LOCATION/keyRings/KEY_RING/cryptoKeys/KEY"
    }
  )

  puts external_key.id
  ```

  ```rust Rust
  // cargo add anthropic --features admin
  use anthropic::{
      Client,
      types::organization::external_keys::{ExternalKeyCreateParams, GcpExternalKeyConfig},
  };

  #[tokio::main]
  async fn main() -> anthropic::Result<()> {
      let client = Client::from_env()?;

      let key_name = "projects/KEY_PROJECT_ID/locations/LOCATION/keyRings/KEY_RING/cryptoKeys/KEY";
      let params = ExternalKeyCreateParams::new(GcpExternalKeyConfig::new(key_name))
          .display_name("efs-google-cloud-us");
      let external_key = client.organization().external_keys().create(params).await?;

      println!("{}", external_key.id);
      Ok(())
  }
  ```
</CodeGroup>

### Save your buckets and keys

Tell Anthropic which buckets and keys to use with the [data controls API](https://platform.claude.com/docs/en/api/beta/organization/providers/google/projects/data_controls). The call takes three things:

* **Project:** The project number of the project that calls Claude (`123456789012` in these samples).
* **Buckets:** Each region’s bucket name and project number, from Terraform’s output.
* **Key:** Your key’s ID for each region. If you didn’t create one, leave out the customer-managed encryption key (CMEK) settings.

<CodeGroup>
  ```bash cURL
  curl "https://api.anthropic.com/v1/organizations/providers/google/projects/123456789012/data_controls" \
    -H "Authorization: Bearer $ANTHROPIC_AUTH_TOKEN" \
    -H "anthropic-version: 2026-10-21" \
    -H "anthropic-beta: google-managed-data-controls-2026-09-01" \
    -H "content-type: application/json" \
    -d '{
      "cmek": {
        "type": "enabled",
        "external_key_ids": {"us": "ekey_011CZkZFr7KpXc4nMgSvQh3w"}
      },
      "storage": {
        "type": "enabled",
        "buckets": {
          "us": {
            "project_number": "BUCKET_PROJECT_NUMBER",
            "bucket_name": "YOUR_BUCKET_US"
          }
        }
      }
    }'
  ```

  ```bash CLI
  ant beta:organization:providers:google:projects:data-controls update \
    --project-number 123456789012 <<YAML
  cmek:
    type: enabled
    external_key_ids:
      us: ekey_011CZkZFr7KpXc4nMgSvQh3w
  storage:
    type: enabled
    buckets:
      us:
        project_number: "BUCKET_PROJECT_NUMBER"
        bucket_name: YOUR_BUCKET_US
  YAML
  ```

  ```python Python
  import anthropic

  project_number = "123456789012"

  client = anthropic.Anthropic()

  controls = client.beta.organization.providers.google.projects.data_controls.update(
      project_number,
      cmek={
          "type": "enabled",
          "external_key_ids": {"us": "ekey_011CZkZFr7KpXc4nMgSvQh3w"},
      },
      storage={
          "type": "enabled",
          "buckets": {
              "us": {
                  "project_number": "BUCKET_PROJECT_NUMBER",
                  "bucket_name": "YOUR_BUCKET_US",
              },
          },
      },
  )

  print(controls)
  ```

  ```typescript TypeScript
  import Anthropic from "@anthropic-ai/sdk";

  const projectNumber = "123456789012";

  const client = new Anthropic();

  const controls = await client.beta.organization.providers.google.projects.dataControls.update(
    projectNumber,
    {
      cmek: { type: "enabled", external_key_ids: { us: "ekey_011CZkZFr7KpXc4nMgSvQh3w" } },
      storage: {
        type: "enabled",
        buckets: {
          us: { project_number: "BUCKET_PROJECT_NUMBER", bucket_name: "YOUR_BUCKET_US" }
        }
      }
    }
  );

  console.log(JSON.stringify(controls, null, 2));
  ```

  ```csharp C#
  using Anthropic;
  using Anthropic.Models.Beta.Organization.Providers.Google.Projects.DataControls;

  var projectNumber = "123456789012";

  AnthropicClient client = new();

  var controls = await client.Beta.Organization.Providers.Google.Projects.DataControls.Update(
      projectNumber,
      new()
      {
          Cmek = new BetaGoogleManagedProjectCmekEnabledParams
          {
              ExternalKeyIds = new Dictionary<string, string?> { ["us"] = "ekey_011CZkZFr7KpXc4nMgSvQh3w" },
          },
          Storage = new BetaGoogleManagedProjectStorageEnabledParams
          {
              Buckets = new Dictionary<string, BetaGoogleManagedProjectBucketReference?>
              {
                  ["us"] = new()
                  {
                      ProjectNumber = "BUCKET_PROJECT_NUMBER",
                      BucketName = "YOUR_BUCKET_US",
                  },
              },
          },
      }
  );

  Console.WriteLine(controls);
  ```

  ```go Go
  package main

  import (
  	"context"
  	"fmt"
  	"log"

  	"github.com/anthropics/anthropic-sdk-go/v2"
  )

  func main() {
  	projectNumber := "123456789012"

  	client := anthropic.NewClient()

  	controls, err := client.Beta.Organization.Providers.Google.Projects.DataControls.Update(
  		context.Background(),
  		projectNumber,
  		anthropic.BetaOrganizationProviderGoogleProjectDataControlUpdateParams{
  			CMEK: anthropic.BetaGoogleManagedProjectCMEKControlParamsUnion{
  				OfEnabled: &anthropic.BetaGoogleManagedProjectCMEKEnabledParams{
  					ExternalKeyIDs: map[string]string{"us": "ekey_011CZkZFr7KpXc4nMgSvQh3w"},
  				},
  			},
  			Storage: anthropic.BetaGoogleManagedProjectStorageControlParamsUnion{
  				OfEnabled: &anthropic.BetaGoogleManagedProjectStorageEnabledParams{
  					Buckets: map[string]anthropic.BetaGoogleManagedProjectBucketReferenceParam{
  						"us": {ProjectNumber: "BUCKET_PROJECT_NUMBER", BucketName: "YOUR_BUCKET_US"},
  					},
  				},
  			},
  		},
  	)
  	if err != nil {
  		log.Fatal(err)
  	}

  	fmt.Println(controls.RawJSON())
  }
  ```

  ```java Java
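  import com.anthropic.client.AnthropicClient;
  import com.anthropic.client.okhttp.AnthropicOkHttpClient;
  import com.anthropic.core.JsonValue;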
  import com.anthropic.models.beta.organization.providers.google.projects.datacontrols.BetaGoogleManagedProjectCmekEnabledParams;
  import com.anthropic.models.beta.organization.providers.google.projects.datacontrols.BetaGoogleManagedProjectStorageEnabledParams;
  import com.anthropic.models.beta.organization.providers.google.projects.datacontrols.DataControlUpdateParams;

  void main() {
      var projectNumber = "123456789012";

      AnthropicClient client = AnthropicOkHttpClient.fromEnv();

      var keys = BetaGoogleManagedProjectCmekEnabledParams.ExternalKeyIds.builder()
          .putAdditionalProperty("us", JsonValue.from("ekey_011CZkZFr7KpXc4nMgSvQh3w"))
          .build();
      var buckets = BetaGoogleManagedProjectStorageEnabledParams.Buckets.builder()
          .putAdditionalProperty("us", JsonValue.from(Map.of(
              "project_number", "BUCKET_PROJECT_NUMBER",
              "bucket_name", "YOUR_BUCKET_US")))
          .build();
      var params = DataControlUpdateParams.builder()
          .cmek(BetaGoogleManagedProjectCmekEnabledParams.builder()
              .externalKeyIds(keys)
              .build())
          .storage(BetaGoogleManagedProjectStorageEnabledParams.builder()
              .buckets(buckets)
              .build())
          .build();
      var controls = client.beta().organization().providers().google().projects()
          .dataControls().update(projectNumber, params);

      IO.println(controls);
  }
  ```

  ```php PHP
  <?php

  require_once __DIR__ . '/vendor/autoload.php';

  use Anthropic\Client;
  use Anthropic\Beta\Organization\Providers\Google\Projects\DataControls\BetaGoogleManagedProjectBucketReference;
  use Anthropic\Beta\Organization\Providers\Google\Projects\DataControls\BetaGoogleManagedProjectCMEKEnabledParams;
  use Anthropic\Beta\Organization\Providers\Google\Projects\DataControls\BetaGoogleManagedProjectStorageEnabledParams;

  $projectNumber = '123456789012';

  $client = new Client();

  $controls = $client->beta->organization->providers->google->projects->dataControls->update(
      $projectNumber,
      cmek: BetaGoogleManagedProjectCMEKEnabledParams::with(
          externalKeyIDs: ['us' => 'ekey_011CZkZFr7KpXc4nMgSvQh3w'],
      ),
      storage: BetaGoogleManagedProjectStorageEnabledParams::with(
          buckets: [
              'us' => BetaGoogleManagedProjectBucketReference::with(
                  projectNumber: 'BUCKET_PROJECT_NUMBER',
                  bucketName: 'YOUR_BUCKET_US',
              ),
          ],
      ),
  );

  echo json_encode($controls, JSON_PRETTY_PRINT), PHP_EOL;
  ```

  ```ruby Ruby
  require "anthropic"

  project_number = "123456789012"

  client = Anthropic::Client.new

  controls = client.beta.organization.providers.google.projects.data_controls.update(
    project_number,
    cmek: { type: :enabled, external_key_ids: { us: "ekey_011CZkZFr7KpXc4nMgSvQh3w" } },
    storage: {
      type: :enabled,
      buckets: {
        us: { project_number: "BUCKET_PROJECT_NUMBER", bucket_name: "YOUR_BUCKET_US" }
      }
    }
  )

  puts controls
  ```

  ```rust Rust
  // cargo add anthropic --features admin
  use anthropic::{
      Client,
      types::beta::organization::providers::google::projects::data_controls::{
          BetaGoogleManagedProjectBucketReference, BetaGoogleManagedProjectCmekEnabledParams,
          BetaGoogleManagedProjectStorageEnabledParams, DataControlUpdateParams,
      },
  };

  #[tokio::main]
  async fn main() -> anthropic::Result<()> {
      let project_number = "123456789012";

      let client = Client::from_env()?;

      let cmek = BetaGoogleManagedProjectCmekEnabledParams::new()
          .external_key_ids([("us", "ekey_011CZkZFr7KpXc4nMgSvQh3w")]);
      let bucket = BetaGoogleManagedProjectBucketReference::builder()
          .project_number("BUCKET_PROJECT_NUMBER")
          .bucket_name("YOUR_BUCKET_US")
          .build();
      let storage = BetaGoogleManagedProjectStorageEnabledParams::new().buckets([("us", bucket)]);
      let params = DataControlUpdateParams::new(project_number)
          .cmek(cmek)
          .storage(storage);

      let projects = client.beta().organization().providers().google().projects();
      let controls = projects.data_controls().update(params).await?;

      println!("{controls:#?}");
      Ok(())
  }
  ```
</CodeGroup>
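
The preceding samples cover one region with a key. This sketch builds the same request body for several regions and leaves out `cmek` when you have no key. The helper name is hypothetical, and the check that every region has a key ID is a local safeguard, not a documented API rule.

```python
import json


def data_controls_body(buckets, key_ids=None):
    """Hypothetical helper: build the data controls request body.

    buckets maps a region to (project_number, bucket_name).
    key_ids maps a region to an ekey_ ID, or is None if you have no key.
    """
    body = {
        "storage": {
            "type": "enabled",
            "buckets": {
                region: {"project_number": number, "bucket_name": name}
                for region, (number, name) in buckets.items()
            },
        }
    }
    if key_ids:
        # Local safeguard (an assumption): every bucket's region needs a key ID.
        missing = sorted(set(buckets) - set(key_ids))
        if missing:
            raise ValueError(f"No key ID for: {', '.join(missing)}")
        body["cmek"] = {"type": "enabled", "external_key_ids": dict(key_ids)}
    return body


# One key serving two regions. YOUR_BUCKET_EU is a placeholder.
key_id = "ekey_011CZkZFr7KpXc4nMgSvQh3w"
print(json.dumps(data_controls_body(
    {
        "us": ("BUCKET_PROJECT_NUMBER", "YOUR_BUCKET_US"),
        "eu": ("BUCKET_PROJECT_NUMBER", "YOUR_BUCKET_EU"),
    },
    {"us": key_id, "eu": key_id},
), indent=2))
```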

After you save the settings, Anthropic checks each bucket and key, which usually takes about half an hour. Retrieve the settings periodically until every bucket and key has the status `active`. If a check fails, fix the problem that the response names and save the settings again.

<CodeGroup>
  ```bash cURL
  curl "https://api.anthropic.com/v1/organizations/providers/google/projects/123456789012/data_controls" \
    -H "Authorization: Bearer $ANTHROPIC_AUTH_TOKEN" \
    -H "anthropic-version: 2026-10-21" \
    -H "anthropic-beta: google-managed-data-controls-2026-09-01"
  ```

  ```bash CLI
  ant beta:organization:providers:google:projects:data-controls retrieve \
    --project-number 123456789012
  ```

  ```python Python
  import anthropic

  project_number = "123456789012"

  client = anthropic.Anthropic()

  controls = client.beta.organization.providers.google.projects.data_controls.retrieve(
      project_number
  )

  print(controls)
  ```

  ```typescript TypeScript
  import Anthropic from "@anthropic-ai/sdk";

  const projectNumber = "123456789012";

  const client = new Anthropic();

  const controls =
    await client.beta.organization.providers.google.projects.dataControls.retrieve(
      projectNumber
    );

  console.log(JSON.stringify(controls, null, 2));
  ```

  ```csharp C#
  using Anthropic;

  var projectNumber = "123456789012";

  AnthropicClient client = new();

  var controls = await client.Beta.Organization.Providers.Google.Projects.DataControls.Retrieve(
      projectNumber
  );

  Console.WriteLine(controls);
  ```

  ```go Go
  package main

  import (
  	"context"
  	"fmt"
  	"log"

  	"github.com/anthropics/anthropic-sdk-go/v2"
  )

  func main() {
  	projectNumber := "123456789012"

  	client := anthropic.NewClient()

  	controls, err := client.Beta.Organization.Providers.Google.Projects.DataControls.Get(
  		context.Background(),
  		projectNumber,
  		anthropic.BetaOrganizationProviderGoogleProjectDataControlGetParams{},
  	)
  	if err != nil {
  		log.Fatal(err)
  	}

  	fmt.Println(controls.RawJSON())
  }
  ```

  ```java Java
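  import com.anthropic.client.AnthropicClient;
  import com.anthropic.client.okhttp.AnthropicOkHttpClient;

  void main() {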
      var projectNumber = "123456789012";

      AnthropicClient client = AnthropicOkHttpClient.fromEnv();

      var controls = client.beta().organization().providers().google().projects()
          .dataControls().retrieve(projectNumber);

      IO.println(controls);
  }
  ```

  ```php PHP
  <?php

  require_once __DIR__ . '/vendor/autoload.php';

  use Anthropic\Client;

  $projectNumber = '123456789012';

  $client = new Client();

  $controls = $client->beta->organization->providers->google->projects->dataControls->retrieve(
      $projectNumber,
  );

  echo json_encode($controls, JSON_PRETTY_PRINT), PHP_EOL;
  ```

  ```ruby Ruby
  require "anthropic"

  project_number = "123456789012"

  client = Anthropic::Client.new

  controls = client.beta.organization.providers.google.projects.data_controls.retrieve(
    project_number
  )

  puts controls
  ```

  ```rust Rust
  // cargo add anthropic --features admin
  use anthropic::Client;

  #[tokio::main]
  async fn main() -> anthropic::Result<()> {
      let project_number = "123456789012";

      let client = Client::from_env()?;

      let projects = client.beta().organization().providers().google().projects();
      let controls = projects.data_controls().retrieve(project_number).await?;

      println!("{controls:#?}");
      Ok(())
  }
  ```
</CodeGroup>

## 3. Turn on EFS

With your storage active, check two Google settings and enroll the project.

### Turn off Google’s data retention and sharing settings

<Warning>
  Google’s data retention and data sharing settings must be off for Claude models in every project you linked. Otherwise, Anthropic can retain that project’s requests outside your bucket.
</Warning>

If your projects are new, skip this section, because both settings are off by default.

If you use the [Cyber Verification Program](https://platform.claude.com/docs/en/manage-claude/enterprise-frontier-safeguards/cyber-verification-program#agent-platform), ask your account team before you change either setting.

This command turns both settings off for one model on one endpoint. Run it for each combination of project, model, and endpoint where either setting is on. Use that endpoint’s `HOST` and `LOCATION`, such as `aiplatform.us.rep.googleapis.com` and `us`:

```bash
curl "https://HOST/v1beta1/projects/PROJECT_ID/locations/LOCATION/publishers/anthropic/models/MODEL:setPublisherModelConfig" \
  -H "Authorization: Bearer $(gcloud auth print-access-token)" \
  -H "content-type: application/json" \
  -d '{
    "publisherModelConfig": {
      "claudeFeatureConfig": {"advancedAiEnabled": false},
      "dataSharingEnabledProvider": "MODEL_PROVIDER_UNSPECIFIED"
    },
    "updateMask": "claudeFeatureConfig.advancedAiEnabled,dataSharingEnabledProvider"
  }'
```
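
If you have many combinations to update, you can prepare the requests from a list. This sketch builds the same request as the cURL command for each target but doesn’t send anything. The helper name and the target values are placeholders, and it assumes that you pass a token from `gcloud auth print-access-token`.

```python
import json
import urllib.request

# Same body as the cURL command.
BODY = {
    "publisherModelConfig": {
        "claudeFeatureConfig": {"advancedAiEnabled": False},
        "dataSharingEnabledProvider": "MODEL_PROVIDER_UNSPECIFIED",
    },
    "updateMask": "claudeFeatureConfig.advancedAiEnabled,dataSharingEnabledProvider",
}


def config_requests(targets, token):
    """Hypothetical helper: build one POST per (project, model, host, location)."""
    return [
        urllib.request.Request(
            f"https://{host}/v1beta1/projects/{project}/locations/{location}"
            f"/publishers/anthropic/models/{model}:setPublisherModelConfig",
            data=json.dumps(BODY).encode(),
            headers={"Authorization": f"Bearer {token}", "Content-Type": "application/json"},
            method="POST",
        )
        for project, model, host, location in targets
    ]


# List only the combinations where either setting is on.
targets = [("PROJECT_ID", "MODEL", "aiplatform.us.rep.googleapis.com", "us")]
for request in config_requests(targets, token="ACCESS_TOKEN"):
    print(request.get_method(), request.full_url)
```

After you review the URLs, send each request with `urllib.request.urlopen`. An explicit list avoids changing projects or models that you meant to leave alone.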

### Enroll your project

For the project that calls Claude, turn on EFS with Anthropic and then with Google:

1. In the Verification Portal, open **Enterprise Frontier Safeguards** under **Programs**. Under **Google Cloud projects**, turn on your project. If it isn’t listed, ask your account team.
2. Ask your Anthropic account team to have Google enroll your project in EFS.
3. Once your account team confirms the enrollment, turn on the `aiplatform.googleapis.com` service and enable the models you’ll use in Model Garden.
4. Wait 15 minutes before you send requests.

## 4. Onboard an end customer

These steps are for a new end customer who uses your product and your bucket. For anyone else, read [Special cases](https://platform.claude.com/docs/en/manage-claude/enterprise-frontier-safeguards/platforms-claude-on-google-cloud#special-cases) first.

Before you onboard your first end customer, unset `ANTHROPIC_AUTH_TOKEN` and [leave the admin profile](https://platform.claude.com/docs/en/cli-sdks-libraries/cli/authentication#admin-access). Then, [sign in with the CLI](https://platform.claude.com/docs/en/cli-sdks-libraries/cli/authentication) to your default workspace or use another [credential for onboarding calls](https://platform.claude.com/docs/en/manage-claude/enterprise-frontier-safeguards/platforms-workspace-rules#credentials).

### Check that they’re eligible

[Download Anthropic’s eligibility list](https://platform.claude.com/docs/en/manage-claude/user-profiles/check-eligibility#download-with-the-api) and [match the end customer against it](https://platform.claude.com/docs/en/manage-claude/user-profiles/check-eligibility#match-your-end-customers). Keep the list’s ID, which starts with `elst_`. If they aren’t on the list, ask your account team.

Most linked pages are written for Claude Platform, where a workspace separates EFS traffic from other traffic. Here, your Google Cloud project separates them.

### Create their user profile

The following call creates the profile and marks it as eligible, as [Create and mark the user profile](https://platform.claude.com/docs/en/manage-claude/enterprise-frontier-safeguards/platforms-onboard#mark-eligible) describes. Pass the list’s ID and your [default workspace’s ID](https://platform.claude.com/docs/en/manage-claude/workspaces#how-workspaces-work).

<CodeGroup>
  <CodeGroupItem>
    This sample gets an access token from [CLI sign-in](https://platform.claude.com/docs/en/cli-sdks-libraries/cli/authentication). A workload sends its [federation token](https://platform.claude.com/docs/en/manage-claude/workload-identity-federation#authenticate-from-your-workload) instead.

    ```bash cURL
    curl https://api.anthropic.com/v1/user_profiles \
      -H "Authorization: Bearer $(ant auth print-credentials --access-token)" \
      -H "anthropic-version: 2026-10-21" \
      -H "anthropic-beta: platform-efs-attestation-2026-11-05" \
      -H "anthropic-workspace-id: wrkspc_01JwQvzr7rXLA5AGx3HKfFUJ" \
      -H "content-type: application/json" \
      -d '{
        "name": "Example Co",
        "policy_attestations": {
          "efs_edc_20261119": {"type": "list", "eligibility_list_id": "elst_011CZkZEw1jJdr7oATSiWoB2"}
        }
      }'
    ```
  </CodeGroupItem>

  ```bash CLI
  ant beta:user-profiles create \
    --name "Example Co" \
    --workspace-id wrkspc_01JwQvzr7rXLA5AGx3HKfFUJ \
    --beta platform-efs-attestation-2026-11-05 <<YAML
  policy_attestations:
    efs_edc_20261119:
      type: list
      eligibility_list_id: elst_011CZkZEw1jJdr7oATSiWoB2
  YAML
  ```

  ```python Python
  import anthropic

  workspace_id = "wrkspc_01JwQvzr7rXLA5AGx3HKfFUJ"

  client = anthropic.Anthropic()

  profile = client.beta.user_profiles.create(
      name="Example Co",
      policy_attestations={
          "efs_edc_20261119": {
              "type": "list",
              "eligibility_list_id": "elst_011CZkZEw1jJdr7oATSiWoB2",
          },
      },
      workspace_id=workspace_id,
      betas=["platform-efs-attestation-2026-11-05"],
  )

  print(profile.id)
  ```

  ```typescript TypeScript
  import Anthropic from "@anthropic-ai/sdk";

  const workspaceId = "wrkspc_01JwQvzr7rXLA5AGx3HKfFUJ";

  const client = new Anthropic();

  const profile = await client.beta.userProfiles.create({
    name: "Example Co",
    policy_attestations: {
      efs_edc_20261119: { type: "list", eligibility_list_id: "elst_011CZkZEw1jJdr7oATSiWoB2" }
    },
    workspace_id: workspaceId,
    betas: ["platform-efs-attestation-2026-11-05"]
  });

  console.log(profile.id);
  ```

  ```csharp C#
  using Anthropic;
  using Anthropic.Models.Beta.UserProfiles;

  var workspaceId = "wrkspc_01JwQvzr7rXLA5AGx3HKfFUJ";

  AnthropicClient client = new();

  var profile = await client.Beta.UserProfiles.Create(new()
  {
      Name = "Example Co",
      PolicyAttestations = new Dictionary<string, BetaUserProfilePolicyAttestationParams?>
      {
          ["efs_edc_20261119"] = new BetaUserProfilePolicyAttestationListMatch("elst_011CZkZEw1jJdr7oATSiWoB2"),
      },
      WorkspaceID = workspaceId,
      Betas = ["platform-efs-attestation-2026-11-05"],
  });

  Console.WriteLine(profile.ID);
  ```

  ```go Go
  package main

  import (
  	"context"
  	"fmt"
  	"log"

  	"github.com/anthropics/anthropic-sdk-go/v2"
  )

  func main() {
  	workspaceID := "wrkspc_01JwQvzr7rXLA5AGx3HKfFUJ"

  	client := anthropic.NewClient()

  	profile, err := client.Beta.UserProfiles.New(
  		context.Background(),
  		anthropic.BetaUserProfileNewParams{
  			Name: anthropic.String("Example Co"),
  			PolicyAttestations: map[string]anthropic.BetaUserProfilePolicyAttestationParamsUnion{
  				"efs_edc_20261119": anthropic.BetaUserProfilePolicyAttestationParamsOfList("elst_011CZkZEw1jJdr7oATSiWoB2"),
  			},
  			WorkspaceID: anthropic.String(workspaceID),
  			Betas:       []anthropic.AnthropicBeta{"platform-efs-attestation-2026-11-05"},
  		},
  	)
  	if err != nil {
  		log.Fatal(err)
  	}

  	fmt.Println(profile.ID)
  }
  ```

  ```java Java
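  import com.anthropic.client.AnthropicClient;
  import com.anthropic.client.okhttp.AnthropicOkHttpClient;
  import com.anthropic.core.JsonValue;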
  import com.anthropic.models.beta.userprofiles.UserProfileCreateParams;

  void main() {
      var workspaceId = "wrkspc_01JwQvzr7rXLA5AGx3HKfFUJ";

      AnthropicClient client = AnthropicOkHttpClient.fromEnv();

      var attestations = UserProfileCreateParams.PolicyAttestations.builder()
          .putAdditionalProperty("efs_edc_20261119", JsonValue.from(Map.of(
              "type", "list",
              "eligibility_list_id", "elst_011CZkZEw1jJdr7oATSiWoB2")))
          .build();
      var params = UserProfileCreateParams.builder()
          .name("Example Co")
          .policyAttestations(attestations)
          .workspaceId(workspaceId)
          .addBeta("platform-efs-attestation-2026-11-05")
          .build();
      var profile = client.beta().userProfiles().create(params);

      IO.println(profile.id());
  }
  ```

  ```php PHP
  use Anthropic\Beta\UserProfiles\BetaUserProfilePolicyAttestationListMatch;
  use Anthropic\Client;

  $workspaceId = 'wrkspc_01JwQvzr7rXLA5AGx3HKfFUJ';

  $client = new Client();

  $profile = $client->beta->userProfiles->create(
      name: 'Example Co',
      policyAttestations: [
          'efs_edc_20261119' => BetaUserProfilePolicyAttestationListMatch::with(
              eligibilityListID: 'elst_011CZkZEw1jJdr7oATSiWoB2',
          ),
      ],
      workspaceID: $workspaceId,
      betas: ['platform-efs-attestation-2026-11-05'],
  );

  echo $profile->id, PHP_EOL;
  ```

  ```ruby Ruby
  require "anthropic"

  workspace_id = "wrkspc_01JwQvzr7rXLA5AGx3HKfFUJ"

  client = Anthropic::Client.new

  profile = client.beta.user_profiles.create(
    name: "Example Co",
    policy_attestations: {
      efs_edc_20261119: { type: :list, eligibility_list_id: "elst_011CZkZEw1jJdr7oATSiWoB2" }
    },
    workspace_id: workspace_id,
    betas: ["platform-efs-attestation-2026-11-05"]
  )

  puts profile.id
  ```

  ```rust Rust
  use anthropic::{
      Client,
      types::beta::{
          AnthropicBeta,
          user_profiles::{BetaUserProfilePolicyAttestationParams, UserProfileCreateParams},
      },
  };

  #[tokio::main]
  async fn main() -> anthropic::Result<()> {
      let workspace_id = "wrkspc_01JwQvzr7rXLA5AGx3HKfFUJ";

      let client = Client::from_env()?;

      let attestation = BetaUserProfilePolicyAttestationParams::list("elst_011CZkZEw1jJdr7oATSiWoB2");
      let params = UserProfileCreateParams::new()
          .name("Example Co")
          .policy_attestations([("efs_edc_20261119", attestation)])
          .workspace_id(workspace_id)
          .add_beta(AnthropicBeta::PlatformEfsAttestation2026_11_05);
      let profile = client.beta().user_profiles().create(params).await?;

      println!("{}", profile.id);
      Ok(())
  }
  ```
</CodeGroup>

### Check their status

Store the profile’s ID, which starts with `uprof_`, as `PROFILE_ID`. Before you send requests, retrieve the profile and check that `programs.efs.status` (C#, Go: `Programs.Efs.Status`) is `active`:

<CodeGroup>
  ```bash cURL
  curl "https://api.anthropic.com/v1/user_profiles/$PROFILE_ID" \
    -H "Authorization: Bearer $(ant auth print-credentials --access-token)" \
    -H "anthropic-version: 2026-10-21"
  ```

  ```bash CLI
  ant user-profiles retrieve --user-profile-id "$PROFILE_ID"
  ```

  ```python Python
  import anthropic

  profile_id = "uprof_011CZkZCu8hGbp5mYRQgUmz9"

  client = anthropic.Anthropic()

  profile = client.user_profiles.retrieve(profile_id)

  print(profile.programs)
  ```

  ```typescript TypeScript
  import Anthropic from "@anthropic-ai/sdk";

  const profileId = "uprof_011CZkZCu8hGbp5mYRQgUmz9";

  const client = new Anthropic();

  const profile = await client.userProfiles.retrieve(profileId);

  console.log(profile.programs);
  ```

  ```csharp C#
  using Anthropic;

  var profileId = "uprof_011CZkZCu8hGbp5mYRQgUmz9";

  AnthropicClient client = new();

  var profile = await client.UserProfiles.Retrieve(profileId);

  Console.WriteLine(profile.Programs);
  ```

  ```go Go
  client := anthropic.NewClient()

  profile, err := client.UserProfiles.Get(
  	context.Background(),
  	profileID,
  	anthropic.UserProfileGetParams{},
  )
  if err != nil {
  	log.Fatal(err)
  }

  fmt.Println(profile.Programs.RawJSON())
  ```

  ```java Java
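  import com.anthropic.client.AnthropicClient;
  import com.anthropic.client.okhttp.AnthropicOkHttpClient;

  void main() {
      var profileId = "uprof_011CZkZCu8hGbp5mYRQgUmz9";
      AnthropicClient client = AnthropicOkHttpClient.fromEnv();
      var profile = client.userProfiles().retrieve(profileId);

      IO.println(profile.programs());
  }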
  ```

  ```php PHP
  use Anthropic\Client;

  $profileId = 'uprof_011CZkZCu8hGbp5mYRQgUmz9';

  $client = new Client();

  $profile = $client->userProfiles->retrieve($profileId);

  echo json_encode($profile->programs, JSON_PRETTY_PRINT), PHP_EOL;
  ```

  ```ruby Ruby
  require "anthropic"

  profile_id = "uprof_011CZkZCu8hGbp5mYRQgUmz9"

  client = Anthropic::Client.new

  profile = client.user_profiles.retrieve(profile_id)

  puts profile.programs
  ```

  ```rust Rust
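  use anthropic::Client;

  #[tokio::main]
  async fn main() -> anthropic::Result<()> {
      let profile_id = String::from("uprof_011CZkZCu8hGbp5mYRQgUmz9");
      let client = Client::from_env()?;
      let profile = client.user_profiles().retrieve(&profile_id).await?;
      println!("{:#?}", profile.programs);
      Ok(())
  }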
  ```
</CodeGroup>

If the status is `pending`, check again later. If it’s `rejected`, that end customer can’t use EFS. For each status, see [Wait for Anthropic’s approval](https://platform.claude.com/docs/en/manage-claude/enterprise-frontier-safeguards/platforms-onboard#check-status).
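One way to automate this check is to poll until the status leaves `pending`. This is a minimal sketch: the `wait_until_active` helper, the attempt count, and the delay are hypothetical choices, and it treats any status other than `active` or `pending` as a reason to stop.

```python
import time
from typing import Callable


# Hypothetical helper. The attempt count and delay are assumptions.
def wait_until_active(
    get_status: Callable[[], str],
    attempts: int = 10,
    delay_seconds: float = 60.0,
    sleep: Callable[[float], None] = time.sleep,
) -> bool:
    """Return True once the status is active, or False if it's still pending."""
    for attempt in range(attempts):
        status = get_status()
        if status == "active":
            return True
        if status != "pending":
            # Assumption: "rejected" and any other status need a person to look.
            raise RuntimeError(f"Profile can't send EFS requests: {status}")
        if attempt < attempts - 1:
            sleep(delay_seconds)
    return False
```

With the Python SDK, you might call it as `wait_until_active(lambda: client.user_profiles.retrieve(profile_id).programs.efs.status)`. If it returns `False`, hold that end customer’s traffic and check again later.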

### Send their requests

Send the profile’s ID in the `anthropic-user-profile-id` header, which the SDK sets from a parameter. If you forward end customers’ headers, overwrite this one so that an end customer can’t choose which profile their request uses.
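HTTP header names are case-insensitive, so a safe overwrite drops every spelling of the header before it sets your value. This is a minimal sketch, assuming your proxy holds headers in a dictionary. The `upstream_headers` helper is hypothetical, and it handles only this one header.

```python
PROFILE_HEADER = "anthropic-user-profile-id"


# Hypothetical helper. Assumes headers are a plain dict of strings.
def upstream_headers(incoming: dict[str, str], profile_id: str) -> dict[str, str]:
    """Copy forwarded headers, replacing any profile ID the caller sent."""
    # Drop the header in any letter case so that only one value remains.
    headers = {
        name: value
        for name, value in incoming.items()
        if name.lower() != PROFILE_HEADER
    }
    headers[PROFILE_HEADER] = profile_id
    return headers
```

Look up `profile_id` in your own records for the authenticated end customer, not in anything the request contains.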

If you use the SDK, [install its Google Cloud support](https://platform.claude.com/docs/en/build-with-claude/claude-models-on-google-cloud/google-managed#install-an-sdk-for-accessing-vertex-ai) first. Use your project ID and an endpoint in a region where you saved a bucket, such as `us`. Make the first request a test, and [check that it reaches your bucket](https://platform.claude.com/docs/en/manage-claude/enterprise-frontier-safeguards/platforms-claude-on-google-cloud#verify) before you send real traffic.

<CodeGroup exclude="shell:CLI">
  ```bash cURL
  curl "https://aiplatform.us.rep.googleapis.com/v1/projects/my-project/locations/us/publishers/anthropic/models/claude-fable-5-2:rawPredict" \
    -H "Authorization: Bearer $(gcloud auth print-access-token)" \
    -H "anthropic-user-profile-id: uprof_011CZkZCu8hGbp5mYRQgUmz9" \
    -H "content-type: application/json" \
    -d '{
      "anthropic_version": "2026-10-21",
      "max_tokens": 256,
      "messages": [{"role": "user", "content": "Hello"}]
    }'
  ```

  <CodeGroupItem language="CLI">
    The `ant` CLI doesn’t support Claude Models on Google Cloud (Google managed).
  </CodeGroupItem>

  ```python Python
  from anthropic import AnthropicVertex

  project_id = "my-project"
  profile_id = "uprof_011CZkZCu8hGbp5mYRQgUmz9"

  client = AnthropicVertex(project_id=project_id, region="us")

  message = client.messages.create(
      model="claude-fable-5-2",
      max_tokens=256,
      messages=[{"role": "user", "content": "Hello"}],
      user_profile_id=profile_id,
  )

  print(message)
  ```

  ```typescript TypeScript
  import { AnthropicVertex } from "@anthropic-ai/vertex-sdk";

  const projectId = "my-project";
  const profileId = "uprof_011CZkZCu8hGbp5mYRQgUmz9";

  const client = new AnthropicVertex({ projectId, region: "us" });

  const message = await client.messages.create({
    model: "claude-fable-5-2",
    max_tokens: 256,
    messages: [{ role: "user", content: "Hello" }],
    user_profile_id: profileId
  });

  console.log(message);
  ```

  ```csharp C#
  using Anthropic.Models.Messages;
  using Anthropic.Vertex;

  var projectId = "my-project";
  var profileId = "uprof_011CZkZCu8hGbp5mYRQgUmz9";

  AnthropicVertexClient client = new(new AnthropicVertexCredentials("us", projectId));

  var message = await client.Messages.Create(new()
  {
      Model = Model.ClaudeFable5_2,
      MaxTokens = 256,
      Messages = [new UserMessageParam { Content = "Hello" }],
      UserProfileID = profileId,
  });

  Console.WriteLine(message);
  ```

  ```go Go
  package main

  import (
  	"context"
  	"fmt"
  	"log"

  	"github.com/anthropics/anthropic-sdk-go/v2"
  	"github.com/anthropics/anthropic-sdk-go/v2/vertex"
  )

  func main() {
  	projectID := "my-project"
  	profileID := "uprof_011CZkZCu8hGbp5mYRQgUmz9"

  	client := anthropic.NewClient(
  		vertex.WithGoogleAuth(context.Background(), "us", projectID),
  	)

  	message, err := client.Messages.New(context.Background(), anthropic.MessageNewParams{
  		Model:     anthropic.ModelClaudeFable5_2,
  		MaxTokens: 256,
  		Messages: []anthropic.MessageParam{
  			anthropic.NewUserMessage(anthropic.NewTextBlock("Hello")),
  		},
  		UserProfileID: anthropic.String(profileID),
  	})
  	if err != nil {
  		log.Fatal(err)
  	}

  	fmt.Println(message.RawJSON())
  }
  ```

  ```java Java
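  import com.anthropic.client.AnthropicClient;
  import com.anthropic.client.okhttp.AnthropicOkHttpClient;
  import com.anthropic.models.messages.MessageCreateParams;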
  import com.anthropic.models.messages.Model;
  import com.anthropic.vertex.backends.VertexBackend;
  import com.google.auth.oauth2.GoogleCredentials;

  void main() throws IOException {
      var projectId = "my-project";
      var profileId = "uprof_011CZkZCu8hGbp5mYRQgUmz9";

      AnthropicClient client = AnthropicOkHttpClient.builder()
          .backend(VertexBackend.builder()
              .googleCredentials(GoogleCredentials.getApplicationDefault()
                  .createScoped("https://www.googleapis.com/auth/cloud-platform"))
              .region("us")
              .project(projectId)
              .build())
          .build();

      var params = MessageCreateParams.builder()
          .model(Model.CLAUDE_FABLE_5_2)
          .maxTokens(256)
          .addUserMessage("Hello")
          .userProfileId(profileId)
          .build();
      var message = client.messages().create(params);

      IO.println(message);
  }
  ```

  ```php PHP
  use Anthropic\Messages\Model;
  use Anthropic\Vertex\Client;

  $projectId = 'my-project';
  $profileId = 'uprof_011CZkZCu8hGbp5mYRQgUmz9';

  $client = Client::fromEnvironment(region: 'us', projectId: $projectId);

  $message = $client->messages->create(
      model: Model::CLAUDE_FABLE_5_2,
      maxTokens: 256,
      messages: [['role' => 'user', 'content' => 'Hello']],
      userProfileID: $profileId,
  );

  echo json_encode($message, JSON_PRETTY_PRINT), PHP_EOL;
  ```

  ```ruby Ruby
  require "anthropic"

  project_id = "my-project"
  profile_id = "uprof_011CZkZCu8hGbp5mYRQgUmz9"

  client = Anthropic::VertexClient.new(region: "us", project_id: project_id)

  message = client.messages.create(
    model: Anthropic::Model::CLAUDE_FABLE_5_2,
    max_tokens: 256,
    messages: [{ role: :user, content: "Hello" }],
    user_profile_id: profile_id
  )

  puts message
  ```

  ```rust Rust
  // cargo add anthropic --features vertex
  use anthropic::{
      platforms::vertex,
      types::messages::{MessageCreateParams, MessageParam, Model},
  };

  #[tokio::main]
  async fn main() -> anthropic::Result<()> {
      let project_id = "my-project";
      let profile_id = "uprof_011CZkZCu8hGbp5mYRQgUmz9";

      let client = vertex::ClientBuilder::from_env()
          .region("us")
          .project(project_id)
          .build()?;

      let messages = [MessageParam::user("Hello")];
      let params = MessageCreateParams::builder()
          .model(Model::ClaudeFable5_2)
          .max_tokens(256)
          .messages(messages)
          .user_profile_id(profile_id)
          .build();
      let message = client.messages().create(params).await?;

      println!("{message:#?}");
      Ok(())
  }
  ```
</CodeGroup>

## Verify

Within a few minutes of your test request, a new file should appear in the bucket for the region you called. To check, list the bucket’s `slab/` path:

```bash
gcloud storage ls --long --recursive gs://YOUR_BUCKET_US/slab/
```
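If the bucket already holds files, you can filter for the ones created after your test request. This is a minimal sketch: the `files_since` helper is hypothetical, and it assumes each object has a `name` and a timezone-aware `time_created`, as blobs from the Cloud Storage Python client do.

```python
from datetime import datetime
from typing import Any, Iterable


# Hypothetical helper. Assumes each object has .name and .time_created.
def files_since(objects: Iterable[Any], sent_at: datetime) -> list[str]:
    """Return sorted names of objects under slab/ created at or after sent_at."""
    return sorted(
        obj.name
        for obj in objects
        if obj.name.startswith("slab/") and obj.time_created >= sent_at
    )
```

Record `sent_at = datetime.now(timezone.utc)` just before the test request. Then pass in `storage.Client().list_blobs("YOUR_BUCKET_US", prefix="slab/")` from the `google-cloud-storage` package.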

### If the request fails

Check the error:

* **`storage_bucket_required`:** Check that the region’s bucket is active and that you [turned on EFS for the project](https://platform.claude.com/docs/en/manage-claude/enterprise-frontier-safeguards/platforms-claude-on-google-cloud#turn-on-efs).
* **`storage_not_approved`:** Check that the request names an active profile. A new profile can take a minute or more to reach Google Cloud.
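Because a new profile can take time to reach Google Cloud, `storage_not_approved` may clear on its own, while `storage_bucket_required` points to a setup problem. This is a minimal sketch of that distinction. The `RequestRefused` exception, the `send_with_retry` helper, and the timings are hypothetical, and it assumes your code can read the error name from the response.

```python
import time
from typing import Callable, TypeVar

T = TypeVar("T")


class RequestRefused(Exception):
    """Hypothetical exception that carries the error name from the response."""

    def __init__(self, code: str) -> None:
        super().__init__(code)
        self.code = code


# Hypothetical helper. The attempt count and delay are assumptions.
def send_with_retry(
    send: Callable[[], T],
    attempts: int = 5,
    delay_seconds: float = 30.0,
    sleep: Callable[[float], None] = time.sleep,
) -> T:
    """Retry only storage_not_approved, and re-raise everything else."""
    for attempt in range(attempts):
        try:
            return send()
        except RequestRefused as error:
            last_attempt = attempt == attempts - 1
            if error.code != "storage_not_approved" or last_attempt:
                raise
            sleep(delay_seconds)
    raise ValueError("attempts must be at least 1")
```

Retrying helps only when the profile is already active, so confirm its status first.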

## Review Safety Cases

When automated review finds possible misuse, a [Safety Case](https://platform.claude.com/docs/en/manage-claude/enterprise-frontier-safeguards/flagged-cases) appears in `gs://YOUR_BUCKET/review-cases/`. Respond within 7 calendar days, or [Anthropic may take action](https://platform.claude.com/docs/en/manage-claude/enterprise-frontier-safeguards/flagged-cases#enforcement). To respond:

1. [Investigate the Safety Case](https://platform.claude.com/docs/en/manage-claude/enterprise-frontier-safeguards/flagged-cases#investigate).
2. Save a [response file](https://platform.claude.com/docs/en/manage-claude/enterprise-frontier-safeguards/safety-case-files#response-file) in the same bucket, at `gs://YOUR_BUCKET/review-responses/CASE_ID.json`, where `CASE_ID` is the Safety Case’s `id`.

Claude Models on Google Cloud (Google managed) differs from the linked pages in three ways:

* The paths are the ones shown here, with no organization ID.
* A Safety Case’s ID is a UUID that doesn’t start with `rvc_`.
* The Safety Cases API isn’t available.
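The response path and due date can be computed from a Safety Case’s `id` and the date it appeared. This is a minimal sketch: both helpers are hypothetical, and counting the 7 calendar days from the date the file appears in the bucket is an assumption.

```python
import uuid
from datetime import date, timedelta


# Hypothetical helper.
def response_uri(bucket: str, case_id: str) -> str:
    """Return where to save the response file for a Safety Case."""
    # Raises ValueError for anything that isn't a UUID, such as an rvc_ ID.
    uuid.UUID(case_id)
    return f"gs://{bucket}/review-responses/{case_id}.json"


# Hypothetical helper. Assumes the 7 days start on the date the case appears.
def respond_by(appeared_on: date) -> date:
    """Return the last date to respond."""
    return appeared_on + timedelta(days=7)
```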

## Keep access working

All end customers in your project share its bucket and key for each region. If either becomes unavailable, the outage affects every end customer who uses it, and no one else.

* **Bucket unavailable:** Restore access and tell your account team right away. After a grace period of up to 24 hours, those end customers’ requests to the [models that EFS covers](https://docs.cloud.google.com/gemini/platform/models/partner-models/claude/enterprise-frontier-safeguards) are refused. Records that can’t be written within 72 hours are lost.
* **Key unavailable:** Within about an hour, those end customers’ requests to any Claude model can be refused until the key works again.
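For alerting, these windows can be turned into timestamps. This is a minimal sketch: the `outage_timeline` helper and its key names are hypothetical, and it assumes each window starts when the outage starts. Refusals can begin earlier than the times it returns.

```python
from datetime import datetime, timedelta


# Hypothetical helper. Assumes every window starts when the outage starts.
def outage_timeline(resource: str, started_at: datetime) -> dict[str, datetime]:
    """Return approximate times by which an outage affects end customers."""
    if resource == "bucket":
        return {
            # The grace period lasts up to 24 hours.
            "refusals_by": started_at + timedelta(hours=24),
            # A record that first failed at started_at is lost after 72 hours.
            "first_loss_at": started_at + timedelta(hours=72),
        }
    if resource == "key":
        # Requests can be refused within about an hour.
        return {"refusals_by": started_at + timedelta(hours=1)}
    raise ValueError(f"Unknown resource: {resource}")
```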

### Replace a bucket or key

<Warning>
  After you replace a key or bucket, [keep the old one working](https://platform.claude.com/docs/en/manage-claude/enterprise-frontier-safeguards/setup-google-cloud-agent-platform#keep-an-old-key-or-bucket-working) until it expires. Anthropic still needs it for the data already stored.
</Warning>

To replace a bucket:

1. Respond to the old bucket’s open Safety Cases and wait until they close.
2. Add a second module block and output to `main.tf` under new names, and [run the Terraform commands again](https://platform.claude.com/docs/en/manage-claude/enterprise-frontier-safeguards/platforms-claude-on-google-cloud#create-buckets).
3. [Set up the new bucket’s notifications](https://platform.claude.com/docs/en/manage-claude/enterprise-frontier-safeguards/platforms-claude-on-google-cloud#set-up-notifications).
4. [Sign in as an admin](https://platform.claude.com/docs/en/manage-claude/enterprise-frontier-safeguards/platforms-claude-on-google-cloud#sign-in) and [save the new bucket](https://platform.claude.com/docs/en/manage-claude/enterprise-frontier-safeguards/platforms-claude-on-google-cloud#save-buckets-and-keys).

To replace a key, [create another key](https://platform.claude.com/docs/en/manage-claude/enterprise-frontier-safeguards/platforms-claude-on-google-cloud#create-key) and save it the same way.

## Special cases

Onboarding changes in these cases:

| Case | What to do |
| ----- | ----- |
| The end customer already has a user profile | [Mark it as eligible](https://platform.claude.com/docs/en/manage-claude/user-profiles/check-eligibility#mark-each-eligible-end-customer) instead of creating one. |
| They [buy API access from you](https://platform.claude.com/docs/en/manage-claude/user-profiles/attribute-requests#decide-who-gets-a-profile) | Create their profile with `access_type` (Java, PHP: `accessType`; C#, Go: `AccessType`) set to `passthrough`. |
| They serve Claude to their own customers | Follow the [customer eligibility rules](https://platform.claude.com/docs/en/manage-claude/enterprise-frontier-safeguards/platforms-eligibility-rules). |
| They need their own bucket | Follow [If an end customer holds the key and bucket](https://platform.claude.com/docs/en/manage-claude/enterprise-frontier-safeguards/platforms-claude-on-google-cloud#end-customer-keys-and-buckets). |
| The people who use your product can’t prompt the model | Follow the [rules for those products](https://platform.claude.com/docs/en/manage-claude/user-profiles/check-eligibility#if-your-end-users-cant-prompt-the-model). |
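For an end customer who buys API access from you, the create call gains one parameter. This is a minimal sketch that builds the arguments for the Python SDK. The `profile_params` helper and its `buys_api_access` flag are hypothetical, and the other values come from the create call on this page.

```python
from typing import Any


# Hypothetical helper that builds arguments for the create call.
def profile_params(
    name: str, list_id: str, workspace_id: str, buys_api_access: bool = False
) -> dict[str, Any]:
    """Return keyword arguments that create a profile and mark it as eligible."""
    params: dict[str, Any] = {
        "name": name,
        "policy_attestations": {
            "efs_edc_20261119": {"type": "list", "eligibility_list_id": list_id},
        },
        "workspace_id": workspace_id,
        "betas": ["platform-efs-attestation-2026-11-05"],
    }
    if buys_api_access:
        params["access_type"] = "passthrough"
    return params
```

Pass the result with `client.beta.user_profiles.create(**params)`.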

### If you use domain-restricted sharing or VPC Service Controls

Domain-restricted sharing and VPC Service Controls can block setup. If you use either, talk to your Anthropic account team first. Your Google Cloud account team can help too.

A VPC Service Controls perimeter must allow the EFS service accounts. They’re listed in `cms-setup/accounts.tf` in the [Terraform module](https://platform.claude.com/docs/en/manage-claude/enterprise-frontier-safeguards/platforms-claude-on-google-cloud#get-approved), and in the commands that [link a project](https://platform.claude.com/docs/en/manage-claude/enterprise-frontier-safeguards/platforms-claude-on-google-cloud#link-projects) and [give access to your key](https://platform.claude.com/docs/en/manage-claude/enterprise-frontier-safeguards/platforms-claude-on-google-cloud#create-key).

### If a request shouldn’t use EFS

On the [models that EFS covers](https://docs.cloud.google.com/gemini/platform/models/partner-models/claude/enterprise-frontier-safeguards), your EFS project refuses requests without an active profile. Use other projects for your own traffic and for end customers without EFS.
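A platform that serves both kinds of traffic can pick the project per request. This is a minimal sketch: the project IDs and the `choose_project` helper are hypothetical. Holding a request while an EFS profile isn’t active, instead of sending it without EFS, is a design assumption.

```python
from typing import Optional

# Hypothetical project IDs.
EFS_PROJECT = "my-efs-project"
STANDARD_PROJECT = "my-standard-project"


# Hypothetical helper.
def choose_project(uses_efs: bool, efs_status: Optional[str] = None) -> str:
    """Return the Google Cloud project to send a request through."""
    if not uses_efs:
        # Your own traffic and end customers without EFS.
        return STANDARD_PROJECT
    if efs_status == "active":
        return EFS_PROJECT
    # Assumption: stop here instead of falling back to a project without EFS.
    raise RuntimeError(f"EFS profile isn't active: {efs_status}")
```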

### If an end customer holds the key and bucket

Ask your account team for the full steps first. You set the key and bucket on the end customer’s user profile with the data controls API, which is in beta. Their Safety Cases go to their bucket.

These rules apply when an end customer holds their own key and bucket:

* **Before you set a key or bucket:** The end customer proves that they own the Google Cloud project that holds it, and Anthropic approves the end customer. Until then, setting it returns a 400 error.
* **Projects that send requests:** Don’t use the project where you saved your bucket. Ask your account team to set up the projects that send the end customer’s Messages API requests. Those projects must have no EFS bucket set, and no other organization can use them for EFS. Otherwise, the requests might fail, or the end customer’s data might never reach their bucket.
* **Project that holds the buckets:** A project can hold EFS buckets for only one organization, and buckets that you set on a profile count as yours. If another organization has had EFS buckets there in the last 33 days, have the end customer use a separate project. That organization might be the end customer’s own or another platform’s.
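The two project rules can be written as preflight checks. This is a minimal sketch: both helpers and their inputs are hypothetical, you supply the facts yourself, and treating day 33 as still inside the window is an assumption.

```python
from datetime import date
from typing import Optional


# Hypothetical check for a project that sends the end customer's requests.
def can_send_requests(has_efs_bucket: bool, other_org_uses_for_efs: bool) -> bool:
    """The project needs no EFS bucket set and no other organization using it."""
    return not has_efs_bucket and not other_org_uses_for_efs


# Hypothetical check for the project that holds the buckets.
def can_hold_buckets(other_org_last_had_bucket: Optional[date], today: date) -> bool:
    """No other organization can have had EFS buckets there in the last 33 days."""
    if other_org_last_had_bucket is None:
        return True
    # Assumption: day 33 still counts as inside the window.
    return (today - other_org_last_had_bucket).days > 33
```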

<Warning>
  After you replace, remove, or turn off a key or bucket through this API, its holder must keep it working in Google Cloud. Anthropic still needs it for the data already stored. [Keep an old key or bucket working](https://platform.claude.com/docs/en/manage-claude/enterprise-frontier-safeguards/setup-google-cloud-agent-platform#keep-an-old-key-or-bucket-working) says for how long.
</Warning>

To update the settings, use the access token of a user or service account that has the admin role in your Anthropic organization. The [API reference](https://platform.claude.com/docs/en/api/beta/user_profiles/providers/google/data_controls) has the calls. If they return a 404 error, ask your account team.

## More on EFS for your customers

<CardGroup cols={2}>
  <Card title="Offer EFS to your customers" icon="shield" href="https://platform.claude.com/docs/en/manage-claude/enterprise-frontier-safeguards/platforms">
    How EFS for your customers works.
  </Card>

  <Card title="Track approval status" icon="sliders" href="https://platform.claude.com/docs/en/manage-claude/enterprise-frontier-safeguards/platforms-manage-customers#respond-to-status-changes">
    Find out when an end customer’s approval changes.
  </Card>

  <Card title="Use the newest eligibility list" icon="list" href="https://platform.claude.com/docs/en/manage-claude/enterprise-frontier-safeguards/platforms-manage-customers#check-for-new-versions">
    What a new version means for your end customers.
  </Card>

  <Card title="End EFS for a customer" icon="lock" href="https://platform.claude.com/docs/en/manage-claude/enterprise-frontier-safeguards/platforms-offboard#remove-a-mark">
    Move their traffic and remove the eligibility mark.
  </Card>
</CardGroup>