---
title: Offer Enterprise Frontier Safeguards to your customers
url: https://platform.claude.com/docs/en/manage-claude/enterprise-frontier-safeguards/platforms
description: If you serve Claude to your own customers, choose how to set up Enterprise Frontier Safeguards for them.
featureMetadata:
  status: beta
  supportedModels:
    - claude-fable-5-2
    - claude-fable-5-1
    - claude-fable-5
    - claude-opus-5-6
    - claude-opus-5-5
    - claude-opus-5
    - claude-sonnet-5-6
    - claude-sonnet-5-5
    - claude-sonnet-5
    - claude-haiku-5-5
    - claude-haiku-4-5-20251001
    - claude-opus-4-8
    - claude-opus-4-7
    - claude-opus-4-6
    - claude-sonnet-4-6
    - claude-opus-4-5-20251101
  supportedPlatforms:
    Claude API: beta
    Amazon Bedrock (bedrock-runtime):
      availability: beta
      note: To start, follow the [setup steps for Amazon Bedrock](https://platform.claude.com/docs/en/manage-claude/enterprise-frontier-safeguards/platforms-amazon-bedrock).
    Claude Platform on AWS: beta
    Claude Models on Google Cloud (Anthropic managed): beta
    Claude Models on Google Cloud (Google managed):
      availability: beta
      note: To start, follow the [setup steps for this platform](https://platform.claude.com/docs/en/manage-claude/enterprise-frontier-safeguards/platforms-claude-on-google-cloud).
---

Imagine that a customer wants [Claude’s most capable models](https://platform.claude.com/docs/en/manage-claude/api-and-data-retention#model-specific-data-retention-requirements) in your product, but their security team asks where safety data is stored and who reviews it. [Enterprise Frontier Safeguards (EFS)](https://platform.claude.com/docs/en/manage-claude/enterprise-frontier-safeguards/overview) lets your eligible customers use [supported models](https://platform.claude.com/docs/en/manage-claude/enterprise-frontier-safeguards/platforms#feature-availability) while their safety data stays in a bucket that you or they hold. These pages supplement the EFS guide and cover what differs for your customers’ traffic.

<Warning>
  Offering Enterprise Frontier Safeguards to your customers is in beta. It’s available under your agreement with Anthropic, such as the [Commercial Terms of Service](https://www.anthropic.com/legal/commercial-terms) and the [Service Specific Terms](https://www.anthropic.com/legal/service-specific-terms).
</Warning>

## When to use EFS for your customers

Use EFS for your customers when you:

* Serve Claude to customers who want models that [require 30-day data retention](https://platform.claude.com/docs/en/manage-claude/api-and-data-retention#model-specific-data-retention-requirements)
* Serve customers who want to choose who holds their safety data
* Serve customers who want your team or theirs, not Anthropic’s, to review what safety monitoring finds

To use EFS for your own team’s work, [get EFS for your internal organization](https://platform.claude.com/docs/en/manage-claude/enterprise-frontier-safeguards/platforms-internal-organization). If you accepted only the zero data retention (ZDR) terms, not the EFS terms, follow [User profiles](https://platform.claude.com/docs/en/manage-claude/user-profiles) instead.

### Who can offer EFS

Your company needs Anthropic’s approval to offer EFS. To ask about approval, contact your Anthropic account team or, if you don’t have one, the [Anthropic sales team](https://claude.com/contact-sales). If your company isn’t approved to use EFS itself, [apply for EFS](https://platform.claude.com/docs/en/manage-claude/enterprise-frontier-safeguards/apply) first.

On Amazon Bedrock, follow [Offer Enterprise Frontier Safeguards on Amazon Bedrock](https://platform.claude.com/docs/en/manage-claude/enterprise-frontier-safeguards/platforms-amazon-bedrock) to apply and set up EFS.

On Claude Models on Google Cloud (Google managed), follow the [Google Cloud setup steps for platforms](https://platform.claude.com/docs/en/manage-claude/enterprise-frontier-safeguards/platforms-claude-on-google-cloud) instead of this guide’s other setup steps.

On Claude Platform, accepting the terms gives access to EFS only to organizations that [don’t process protected health information (PHI)](https://platform.claude.com/docs/en/manage-claude/enterprise-frontier-safeguards/setup-console#phi). A Business Associate Agreement (BAA) with Anthropic doesn’t change that. If you have a BAA, EFS isn’t currently available on Claude Models on Google Cloud (Google managed) or Amazon Bedrock.

If your company has both a BAA with Anthropic and Legacy ZDR, [use EFS in a new organization](https://platform.claude.com/docs/en/manage-claude/enterprise-frontier-safeguards/setup-console#baa). Don’t confirm that your current organization is free of PHI, either in the Verification Portal or through your account team.
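
Several of these conditions can apply at once, so it can help to list them as a pre-check. The following is a minimal sketch that covers only the approval, PHI, BAA, and Legacy ZDR conditions in this section. The `Organization` fields, platform strings, and issue labels are hypothetical and aren’t part of any Anthropic API.

```python
from dataclasses import dataclass


# Hypothetical names: this class, the platform strings, and the issue labels
# are illustrative only and aren't part of any Anthropic API.
@dataclass(frozen=True)
class Organization:
    approved_to_offer: bool  # Anthropic approved the company to offer EFS
    processes_phi: bool
    has_baa: bool
    has_legacy_zdr: bool


# Platforms where EFS isn't currently available if you have a BAA.
NO_EFS_WITH_BAA = {"amazon-bedrock", "google-cloud-google-managed"}


def open_issues(org: Organization, platform: str) -> list[str]:
    """Return every condition to resolve before offering EFS on a platform."""
    issues = []
    if not org.approved_to_offer:
        issues.append("needs-approval")
    # A BAA doesn't lift the PHI restriction, so has_baa isn't checked here.
    if platform == "claude-platform" and org.processes_phi:
        issues.append("processes-phi")
    if platform in NO_EFS_WITH_BAA and org.has_baa:
        issues.append("unavailable-with-baa")
    if org.has_baa and org.has_legacy_zdr:
        issues.append("use-new-organization")
    return issues


example = Organization(
    approved_to_offer=True, processes_phi=False, has_baa=True, has_legacy_zdr=True
)
print(open_issues(example, "claude-platform"))  # ['use-new-organization']
```

An empty list means only that none of these four conditions applies. Your agreement with Anthropic still decides whether you can offer EFS.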

## How EFS for your customers works

With EFS, a customer’s [Sealed Safety Data](https://platform.claude.com/docs/en/manage-claude/enterprise-frontier-safeguards/customer-owned-storage#what-is-stored) (encrypted copies of prompts and responses) and related metadata go to a bucket that you or the customer holds. Whoever holds the bucket reviews [Safety Cases](https://platform.claude.com/docs/en/manage-claude/enterprise-frontier-safeguards/flagged-cases), which Anthropic may open when automated safety monitoring finds a potential Usage Policy violation.

EFS applies to [every request in a workspace](https://platform.claude.com/docs/en/manage-claude/enterprise-frontier-safeguards/overview#workspace-scope) that has EFS on. An optional [customer-managed key](https://platform.claude.com/docs/en/manage-claude/enterprise-frontier-safeguards/customer-managed-keys) encrypts that workspace’s data. Because one workspace can carry many customers’ requests, each request includes the ID of a user profile. A user profile is an API record that lets Anthropic distinguish one customer’s or application’s requests from your own and from your other customers’.

<Frame>
  ![Requests go to a workspace with EFS on, safety data goes to a bucket, and the bucket holder's team reviews Safety Cases](https://platform.claude.com/docs/images/efs-for-your-customers.svg)

  Two rows show the same flow from left to right. When you hold the key and bucket, requests that each carry a user profile ID go to a workspace with Enterprise Frontier Safeguards (EFS) on, which uses your key if you have one. Sealed Safety Data and Safety Cases go to your bucket, and your team reviews the Safety Cases. When the customer holds the key and bucket, requests with that customer's user profile ID go to their linked workspace with EFS on, which uses their key if they have one. Sealed Safety Data and Safety Cases go to their bucket, and their team reviews the Safety Cases.
</Frame>
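
One way to keep both flows straight in your own code is a table that maps each customer to a workspace and a user profile ID. This is a minimal sketch of that bookkeeping, and it makes no API calls. All class, workspace, key, customer, and profile names are hypothetical. For how user profiles work in the API, see [User profiles](https://platform.claude.com/docs/en/manage-claude/user-profiles).

```python
from dataclasses import dataclass
from typing import Optional


# Hypothetical data model: none of these names come from the Claude API.
@dataclass(frozen=True)
class Workspace:
    name: str
    bucket_holder: str  # whoever holds the bucket reviews Safety Cases
    key: Optional[str] = None  # a customer-managed key is optional


@dataclass(frozen=True)
class Route:
    workspace: Workspace
    user_profile_id: str  # separates this customer's requests from the rest


# You hold the key and bucket: many customers share one workspace.
SHARED = Workspace("shared-efs", bucket_holder="you", key="your-key")
# The customer holds the bucket: their requests use their linked workspace.
LINKED = Workspace("customer-c-linked", bucket_holder="customer-c")

ROUTES = {
    "customer-a": Route(SHARED, "profile-a"),
    "customer-b": Route(SHARED, "profile-b"),
    "customer-c": Route(LINKED, "profile-c"),
}


def reviewer_for(customer: str) -> str:
    """Return who reviews this customer's Safety Cases (the bucket holder)."""
    return ROUTES[customer].workspace.bucket_holder


print(reviewer_for("customer-a"))  # you
print(reviewer_for("customer-c"))  # customer-c
```

The bucket and key belong to the workspace in this model, while the user profile ID belongs to the route. That is why `customer-a` and `customer-b` share a reviewer but remain distinguishable.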

<CardGroup cols={1}>
  <Card title="Set up your organization" icon="rocket" href="https://platform.claude.com/docs/en/manage-claude/enterprise-frontier-safeguards/platforms-set-up">
    Accept the terms, connect your bucket, and create your workspaces. You do this once.
  </Card>
</CardGroup>

## Choose your path

Every path starts with that one-time setup. Your answers to two questions determine the rest.

### Can end users send open-ended prompts and get open-ended output?

The answer affects which customers must be eligible for EFS. To answer, use the test in [Promptable and non-promptable offerings](https://platform.claude.com/docs/en/manage-claude/user-profiles/promptable-offerings#classify-an-offering). If the answer is yes, your offering is promptable.

Not every approved company can offer EFS for a promptable offering. If your offering is promptable and you aren’t sure whether your company can, ask Anthropic before you start the setup. [Who can offer EFS](https://platform.claude.com/docs/en/manage-claude/enterprise-frontier-safeguards/platforms#become-a-platform-provider) says whom to contact.

### Who holds the key and bucket?

Anthropic recommends that you hold them unless a customer needs [their own bucket and key](https://platform.claude.com/docs/en/manage-claude/enterprise-frontier-safeguards/platforms-customer-bucket). The choice also determines [whom a key or bucket failure affects](https://platform.claude.com/docs/en/manage-claude/enterprise-frontier-safeguards/platforms-customer-bucket#how-it-works) and whether a customer might [see parts of your prompts](https://platform.claude.com/docs/en/manage-claude/enterprise-frontier-safeguards/platforms-customer-bucket#what-your-customer-can-see).

When you hold the bucket, your team reviews Safety Cases as the EFS terms describe. If your team doesn’t respond to a customer’s Safety Cases, Anthropic may suspend that customer’s access or yours.

### Which customers can get EFS

Where customers must be eligible, you [check each customer’s eligibility](https://platform.claude.com/docs/en/manage-claude/enterprise-frontier-safeguards/platforms-onboard#check-eligibility) on your own systems and mark their user profile as eligible. Anthropic then approves or declines the user profile. The [customer eligibility rules](https://platform.claude.com/docs/en/manage-claude/enterprise-frontier-safeguards/platforms-eligibility-rules) cover the special cases.

If Anthropic told you that your customers apply directly, you don’t check their eligibility or mark their user profiles. Each customer holds their own bucket and key. For the steps, see [Onboard a customer who applies to Anthropic](https://platform.claude.com/docs/en/manage-claude/enterprise-frontier-safeguards/platforms-onboard#customers-who-apply).

Customers who aren’t eligible don’t get EFS through you. Their requests go through a [separate workspace](https://platform.claude.com/docs/en/manage-claude/enterprise-frontier-safeguards/platforms-eligibility-rules#customers-without-efs) with EFS off. If your customers serve Claude to customers of their own, those downstream customers can’t get EFS through you.
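
Because EFS applies to a whole workspace, eligibility becomes a routing decision in your application. The following is a minimal sketch, assuming that customers must be eligible, that you hold the key and bucket, and that a customer still waiting for Anthropic’s decision uses the workspace with EFS off. The review states and workspace names are hypothetical. For the real values, see [Status fields and events](https://platform.claude.com/docs/en/manage-claude/enterprise-frontier-safeguards/platforms-status-fields-and-events).

```python
from dataclasses import dataclass
from enum import Enum, auto


# Hypothetical states tracked on your side, not the API's status values.
class Review(Enum):
    NOT_MARKED = auto()  # you haven't marked the user profile as eligible
    PENDING = auto()  # marked, waiting for Anthropic's decision
    APPROVED = auto()
    DECLINED = auto()


@dataclass(frozen=True)
class Customer:
    review: Review
    is_downstream: bool = False  # a customer of one of your customers


# Hypothetical workspace names.
EFS_ON = "workspace-efs-on"
EFS_OFF = "workspace-efs-off"


def pick_workspace(customer: Customer) -> str:
    """Use the EFS workspace only for approved, direct customers."""
    if customer.is_downstream:
        return EFS_OFF  # downstream customers can't get EFS through you
    # Assumption: any state short of approval, including PENDING, stays off EFS.
    return EFS_ON if customer.review is Review.APPROVED else EFS_OFF


print(pick_workspace(Customer(Review.APPROVED)))  # workspace-efs-on
print(pick_workspace(Customer(Review.PENDING)))  # workspace-efs-off
```

Checking for approval, rather than for a list of rejected states, means that a state you add later defaults to the workspace with EFS off.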

### Your path

| Promptable offering? | Who holds the key and bucket? | Your path |
| ----- | ----- | ----- |
| Yes | You | Each customer must be eligible.<br />[Onboard a customer](https://platform.claude.com/docs/en/manage-claude/enterprise-frontier-safeguards/platforms-onboard). |
| No | You | On Claude Platform, there’s no eligibility check.<br />Use [one user profile for your whole application](https://platform.claude.com/docs/en/manage-claude/enterprise-frontier-safeguards/platforms-whole-application).<br />On a cloud platform, including Claude Platform on AWS, ask your account team first. |
| Either | The customer | That customer must be eligible.<br />[Onboard the customer](https://platform.claude.com/docs/en/manage-claude/enterprise-frontier-safeguards/platforms-onboard) up to Anthropic’s approval, then [set up the customer’s bucket and key](https://platform.claude.com/docs/en/manage-claude/enterprise-frontier-safeguards/platforms-customer-bucket-set-up). |
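
The table can also be read as a short decision function, which shows the order in which the answers matter. This is a minimal sketch: the function, type, and parameter names are hypothetical, and it assumes that `None` stands for the case where you need to ask your account team.

```python
from dataclasses import dataclass
from enum import Enum
from typing import Optional


# Hypothetical names used only to restate the table.
class Holder(Enum):
    YOU = "you"
    CUSTOMER = "customer"


@dataclass(frozen=True)
class Path:
    must_be_eligible: Optional[bool]  # None: ask your account team first
    steps: tuple[str, ...]


def choose_path(promptable: bool, holder: Holder, on_cloud_platform: bool) -> Path:
    """Map the two answers, plus the platform type, to a setup path."""
    # A customer-held key and bucket requires eligibility for either answer.
    if holder is Holder.CUSTOMER:
        return Path(True, (
            "onboard the customer up to Anthropic's approval",
            "set up the customer's bucket and key",
        ))
    if promptable:
        return Path(True, ("onboard each customer",))
    # Non-promptable, and you hold the key and bucket.
    if on_cloud_platform:  # includes Claude Platform on AWS
        return Path(None, ("ask your account team first",))
    return Path(False, ("use one user profile for the whole application",))


path = choose_path(promptable=False, holder=Holder.YOU, on_cloud_platform=False)
print(path.must_be_eligible)  # False
```

The holder check comes first because it overrides the answer to the promptable question.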

## More on EFS for your customers

<CardGroup cols={2}>
  <Card title="Set up your organization" icon="settings" href="https://platform.claude.com/docs/en/manage-claude/enterprise-frontier-safeguards/platforms-set-up">
    Terms, bucket, and workspaces, once.
  </Card>

  <Card title="Troubleshooting" icon="wrench" href="https://platform.claude.com/docs/en/manage-claude/enterprise-frontier-safeguards/platforms-troubleshooting">
    Refused changes, missing controls, and error codes.
  </Card>
</CardGroup>

## Reference

<CardGroup cols={2}>
  <Card title="Workspace and platform rules" icon="sitemap" href="https://platform.claude.com/docs/en/manage-claude/enterprise-frontier-safeguards/platforms-workspace-rules">
    Credentials, Access Transparency, and other platforms.
  </Card>

  <Card title="Status fields and events" icon="book" href="https://platform.claude.com/docs/en/manage-claude/enterprise-frontier-safeguards/platforms-status-fields-and-events">
    Status values, features, and the change event.
  </Card>
</CardGroup>

## Related topics

<CardGroup cols={2}>
  <Card title="Onboard a customer" icon="check" href="https://platform.claude.com/docs/en/manage-claude/enterprise-frontier-safeguards/platforms-onboard">
    Get a customer’s user profile approved.
  </Card>

  <Card title="Customer eligibility rules" icon="list" href="https://platform.claude.com/docs/en/manage-claude/enterprise-frontier-safeguards/platforms-eligibility-rules">
    Approved criteria, marks, and customers without EFS.
  </Card>

  <Card title="Use one user profile for your whole application" icon="fingerprint" href="https://platform.claude.com/docs/en/manage-claude/enterprise-frontier-safeguards/platforms-whole-application">
    For a path with no eligibility check.
  </Card>

  <Card title="Manage customers" icon="sliders" href="https://platform.claude.com/docs/en/manage-claude/enterprise-frontier-safeguards/platforms-manage-customers">
    Approvals, Safety Cases, and failures.
  </Card>

  <Card title="End EFS for a customer" icon="lock" href="https://platform.claude.com/docs/en/manage-claude/enterprise-frontier-safeguards/platforms-offboard">
    Move traffic, remove the mark, or delete the user profile.
  </Card>

  <Card title="Use a customer’s own bucket and key" icon="database" href="https://platform.claude.com/docs/en/manage-claude/enterprise-frontier-safeguards/platforms-customer-bucket">
    When it fits, and what your customer can see.
  </Card>
</CardGroup>

## Availability

Enterprise Frontier Safeguards for customer traffic is in beta on select models.

The main setup steps in this guide are for Claude Platform. For other platforms:

* On Amazon Bedrock, follow [Offer Enterprise Frontier Safeguards on Amazon Bedrock](https://platform.claude.com/docs/en/manage-claude/enterprise-frontier-safeguards/platforms-amazon-bedrock).
* On Claude Models on Google Cloud (Anthropic managed) and Claude Platform on AWS, follow [Setup on other platforms](https://platform.claude.com/docs/en/manage-claude/enterprise-frontier-safeguards/platforms-workspace-rules#other-surfaces).
* On Claude Models on Google Cloud (Google managed), follow the [Google Cloud setup steps for platforms](https://platform.claude.com/docs/en/manage-claude/enterprise-frontier-safeguards/platforms-claude-on-google-cloud).
* On any other platform where you can offer EFS, contact your cloud provider’s account team.

### API support

#### Claude API, [Claude Models on Google Cloud (Anthropic managed)](https://platform.claude.com/docs/en/build-with-claude/claude-models-on-google-cloud/anthropic-managed)

| API | Status | Models |
| ----- | ----- | ----- |
| [Messages API](https://platform.claude.com/docs/en/build-with-claude/working-with-messages) | Beta | [Claude Fable 5.2](https://platform.claude.com/docs/en/models/fable-5-2/overview), [Claude Fable 5.1](https://platform.claude.com/docs/en/models/fable-5-1/overview), [Claude Fable 5](https://platform.claude.com/docs/en/models/fable-5/overview), [Claude Opus 5.6](https://platform.claude.com/docs/en/models/opus-5-6/overview), [Claude Opus 5.5](https://platform.claude.com/docs/en/models/opus-5-5/overview), [Claude Opus 5](https://platform.claude.com/docs/en/models/opus-5/overview), [Claude Opus 4.8](https://platform.claude.com/docs/en/models/opus-4-8/overview), [Claude Opus 4.7](https://platform.claude.com/docs/en/models/opus-4-7/overview), [Claude Opus 4.6](https://platform.claude.com/docs/en/models/opus-4-6/overview), [Claude Opus 4.5](https://platform.claude.com/docs/en/models/opus-4-5/overview), [Claude Sonnet 5.6](https://platform.claude.com/docs/en/models/sonnet-5-6/overview), [Claude Sonnet 5.5](https://platform.claude.com/docs/en/models/sonnet-5-5/overview), [Claude Sonnet 5](https://platform.claude.com/docs/en/models/sonnet-5/overview), [Claude Sonnet 4.6](https://platform.claude.com/docs/en/models/sonnet-4-6/overview), [Claude Haiku 5.5](https://platform.claude.com/docs/en/models/haiku-5-5/overview), [Claude Haiku 4.5](https://platform.claude.com/docs/en/models/haiku-4-5/overview) |

#### [Amazon Bedrock (bedrock-runtime)](https://platform.claude.com/docs/en/build-with-claude/claude-on-amazon-bedrock-legacy)

| API | Status | Models |
| ----- | ----- | ----- |
| [Messages API](https://platform.claude.com/docs/en/build-with-claude/working-with-messages) | Beta<sup>1</sup> | Claude Fable 5.2, Claude Fable 5.1, Claude Fable 5 |

1. To start, follow the [setup steps for Amazon Bedrock](https://platform.claude.com/docs/en/manage-claude/enterprise-frontier-safeguards/platforms-amazon-bedrock).

#### [Claude Platform on AWS](https://platform.claude.com/docs/en/build-with-claude/claude-platform-on-aws)

| API | Status | Models |
| ----- | ----- | ----- |
| [Messages API](https://platform.claude.com/docs/en/build-with-claude/working-with-messages) | Beta | [All models](https://platform.claude.com/docs/en/models/overview) |

#### [Claude Models on Google Cloud (Google managed)](https://platform.claude.com/docs/en/build-with-claude/claude-models-on-google-cloud/google-managed)

| API | Status | Models |
| ----- | ----- | ----- |
| [Messages API](https://platform.claude.com/docs/en/build-with-claude/working-with-messages) | Beta<sup>1</sup> | Claude Fable 5.2, Claude Fable 5.1, Claude Fable 5 |

1. To start, follow the [setup steps for this platform](https://platform.claude.com/docs/en/manage-claude/enterprise-frontier-safeguards/platforms-claude-on-google-cloud).
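
If your product runs on more than one platform, you might check a platform and model pair against these tables before you route EFS traffic. This is a minimal sketch that copies the model display names from the tables. The platform keys and the function name are hypothetical, and the lists are a snapshot of a beta feature that can change.

```python
from typing import Optional

# Display names copied from the tables; these aren't API model IDs.
FABLE = frozenset({"Claude Fable 5.2", "Claude Fable 5.1", "Claude Fable 5"})
OPUS = frozenset(
    f"Claude Opus {v}" for v in ("5.6", "5.5", "5", "4.8", "4.7", "4.6", "4.5")
)
SONNET = frozenset(f"Claude Sonnet {v}" for v in ("5.6", "5.5", "5", "4.6"))
HAIKU = frozenset({"Claude Haiku 5.5", "Claude Haiku 4.5"})

# Hypothetical platform keys. None stands for "All models".
SUPPORTED: dict[str, Optional[frozenset[str]]] = {
    "claude-api": FABLE | OPUS | SONNET | HAIKU,
    "google-cloud-anthropic-managed": FABLE | OPUS | SONNET | HAIKU,
    "amazon-bedrock": FABLE,
    "claude-platform-on-aws": None,
    "google-cloud-google-managed": FABLE,
}


def supports_efs(platform: str, model: str) -> bool:
    """Return whether the tables list this model; unknown platforms raise KeyError."""
    models = SUPPORTED[platform]
    return models is None or model in models


print(supports_efs("amazon-bedrock", "Claude Opus 5"))  # False
print(supports_efs("claude-api", "Claude Opus 5"))  # True
```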