---
title: Onboard a customer to Enterprise Frontier Safeguards
url: https://platform.claude.com/docs/en/manage-claude/enterprise-frontier-safeguards/platforms-onboard
description: Check that a customer is eligible, create and mark their user profile, wait for approval, and send their requests.
---

Onboarding asks Anthropic to approve a customer’s [user profile](https://platform.claude.com/docs/en/manage-claude/enterprise-frontier-safeguards/platforms#how-it-works) for [Enterprise Frontier Safeguards (EFS)](https://platform.claude.com/docs/en/manage-claude/enterprise-frontier-safeguards/platforms). Until that approval, Anthropic can refuse the customer’s requests in a workspace with EFS on.

If Anthropic told you that your customers apply directly, you don’t need the eligibility list or the matching script. Follow [Onboard a customer who applies to Anthropic](https://platform.claude.com/docs/en/manage-claude/enterprise-frontier-safeguards/platforms-onboard#customers-who-apply) in place of steps 1–3.

## Prerequisites

You need four things:

* **Setup:** Your organization is [set up to offer EFS](https://platform.claude.com/docs/en/manage-claude/enterprise-frontier-safeguards/platforms-set-up).
* **Eligibility list:** The newest version of [Anthropic’s eligibility list](https://platform.claude.com/docs/en/manage-claude/user-profiles/check-eligibility#download-with-the-api). Download each version once and store its ID. The download requests are the same as for zero data retention (ZDR). You get access after Anthropic approves you and you accept the EFS terms.
* **Matching script:** The script and its instructions, from your Anthropic account team.
* **Credential:** A [credential for onboarding calls](https://platform.claude.com/docs/en/manage-claude/enterprise-frontier-safeguards/platforms-workspace-rules#credentials) from the organization that carries your customers’ traffic, with the [Developer role or higher](https://platform.claude.com/docs/en/manage-claude/user-profiles/attribute-requests#which-role-a-credential-needs).

## 1. Check that the customer is eligible

Only a customer who has a direct agreement with you can be eligible. Treat any other customer as a [customer without EFS](https://platform.claude.com/docs/en/manage-claude/enterprise-frontier-safeguards/platforms-eligibility-rules#customers-without-efs).

If you have [criteria that Anthropic approved in writing](https://platform.claude.com/docs/en/manage-claude/enterprise-frontier-safeguards/platforms-eligibility-rules#approved-criteria), apply them before the list.

Match the customer against the list on your own systems. Use the matching script, or apply the rules in its instructions with your own tools. The check doesn’t send Anthropic your customer list or any customer’s name.

For a customer with a direct agreement, the match has two outcomes:

* **On the list:** They’re eligible, so you can mark them. They have [nothing to complete with Anthropic](https://platform.claude.com/docs/en/manage-claude/enterprise-frontier-safeguards/platforms-eligibility-rules#verify-with-anthropic).
* **Not on the list:** Ask your account team. Until Anthropic approves them, treat them as a [customer without EFS](https://platform.claude.com/docs/en/manage-claude/enterprise-frontier-safeguards/platforms-eligibility-rules#customers-without-efs).

The list is confidential under your Agreement with Anthropic: use it only to check eligibility, and share it only with the people in your organization who need it for that work.
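
The decision in this step can be sketched as a small function. This is a minimal sketch that assumes you already ran the matching script and have a yes or no result. The names `Eligibility` and `check_eligibility` are hypothetical, and the sketch leaves out approved criteria because they depend on what Anthropic approved for you in writing.

```python
from enum import Enum


class Eligibility(Enum):
    """Hypothetical labels for the outcomes of the eligibility check."""

    MARK = "mark the user profile as eligible"
    ASK_ACCOUNT_TEAM = "ask your account team, and treat as without EFS until approved"
    WITHOUT_EFS = "treat as a customer without EFS"


def check_eligibility(has_direct_agreement: bool, on_list: bool) -> Eligibility:
    """Hypothetical helper. Approved criteria are not modeled here.

    Assumption: `on_list` is the result of a match you ran on your own systems.
    """
    # Without a direct agreement, the list result doesn't matter.
    if not has_direct_agreement:
        return Eligibility.WITHOUT_EFS
    return Eligibility.MARK if on_list else Eligibility.ASK_ACCOUNT_TEAM


print(check_eligibility(has_direct_agreement=True, on_list=False).value)
```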

## 2. Create and mark the user profile

Create a single user profile for each customer. Mark it as eligible, because being on the list doesn’t grant EFS approval by itself. If the customer serves Claude to their own customers, [use two user profiles](https://platform.claude.com/docs/en/manage-claude/enterprise-frontier-safeguards/platforms-eligibility-rules#customers-who-serve-claude) instead.

Your mark covers only that customer, so don’t reuse the user profile for another one. A customer’s user profile shouldn’t change. If you must change it, do so at most once in any 30-day period.
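
One way to respect the 30-day limit is to check it in your own system before each change. This sketch assumes you store the time of each customer’s last change. The `can_change_profile` helper is hypothetical, not part of the API.

```python
from datetime import datetime, timedelta, timezone
from typing import Optional

MIN_INTERVAL = timedelta(days=30)


def can_change_profile(last_changed: Optional[datetime], now: datetime) -> bool:
    """Hypothetical guard: allow a change only if none happened in the last 30 days.

    Assumption: you record `last_changed` yourself, and None means no change yet.
    """
    if last_changed is None:
        return True
    # The strict comparison also blocks a change at exactly 30 days.
    return now - last_changed > MIN_INTERVAL


last = datetime(2026, 1, 1, tzinfo=timezone.utc)
print(can_change_profile(last, datetime(2026, 1, 20, tzinfo=timezone.utc)))  # False
print(can_change_profile(last, datetime(2026, 2, 1, tzinfo=timezone.utc)))  # True
```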

By marking a customer, you tell Anthropic that you established their eligibility as the EFS terms require, and that you hold the required records. Anthropic might audit those records.

For a customer who [buys API access from you](https://platform.claude.com/docs/en/manage-claude/user-profiles/attribute-requests#decide-who-gets-a-profile), create the user profile with the API, because the Claude Console can’t set `access_type` (java, php: `accessType`; csharp, go: `AccessType`).

<Tabs>
  <Tab title="Claude Console">
    As an Organization Admin, follow **Add user profile** on the [User profiles](https://platform.claude.com/user-profiles) page, or open an existing user profile and turn on **EFS eligible**. If you matched an older list version, select it under **Eligibility list version**, because the newest is preselected.

    If a control doesn’t appear, follow the [fixes for missing controls](https://platform.claude.com/docs/en/manage-claude/enterprise-frontier-safeguards/platforms-troubleshooting#missing-controls).
  </Tab>

  <Tab title="API">
    If the customer doesn’t have a user profile yet, [create one](https://platform.claude.com/docs/en/manage-claude/user-profiles/attribute-requests#send-the-create-request). Then, [mark the user profile as eligible](https://platform.claude.com/docs/en/manage-claude/user-profiles/check-eligibility#mark-each-eligible-end-customer) with the same request as for ZDR.

    You can also [create and mark in one request](https://platform.claude.com/docs/en/manage-claude/enterprise-frontier-safeguards/platforms-eligibility-rules#create-and-mark).
  </Tab>
</Tabs>

Store the user profile ID with your customer record.
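
Database constraints can also stop you from reusing a user profile for another customer. This is a minimal sketch with SQLite. The table, its columns, the `purpose` values, and the IDs are hypothetical, and `purpose` is one assumed way to allow the two-profile case.

```python
import sqlite3

db = sqlite3.connect(":memory:")

# Hypothetical schema. The primary key ties each user profile to one row, and
# the UNIQUE constraint allows one user profile per customer and purpose.
db.execute(
    """
    CREATE TABLE user_profiles (
        profile_id      TEXT NOT NULL PRIMARY KEY,
        customer_id     TEXT NOT NULL,
        purpose         TEXT NOT NULL,
        list_version_id TEXT,
        UNIQUE (customer_id, purpose)
    )
    """
)


def save_profile(
    profile_id: str, customer_id: str, purpose: str, list_version_id: str
) -> None:
    """Store the mapping. Raises sqlite3.IntegrityError on reuse or a duplicate."""
    with db:  # Commits on success and rolls back on an error.
        db.execute(
            "INSERT INTO user_profiles VALUES (?, ?, ?, ?)",
            (profile_id, customer_id, purpose, list_version_id),
        )


# Placeholder IDs for a customer who serves Claude to their own customers.
save_profile("profile-a", "customer-1", "internal", "list-v1")
save_profile("profile-b", "customer-1", "end_customers", "list-v1")
```

Storing the list version next to the user profile ID keeps a record of which version you matched.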

## 3. Wait for Anthropic’s approval

Anthropic usually decides within seconds and can still decline a customer you marked. The Console shows **Pending** or **Rejected** but shows no status for an approval. To see an approval, retrieve the user profile with `GET /v1/user_profiles/{id}` and read `programs.efs` (csharp, go: `Programs.Efs`):

<CodeGroup>
  <CodeGroupItem>
    This sample gets an access token from [CLI sign-in](https://platform.claude.com/docs/en/cli-sdks-libraries/cli/authentication). A workload, such as a server, sends its [federation token](https://platform.claude.com/docs/en/manage-claude/workload-identity-federation#authenticate-from-your-workload) in the `Authorization` header instead.

    ```bash cURL
    curl "https://api.anthropic.com/v1/user_profiles/$PROFILE_ID" \
      -H "Authorization: Bearer $(ant auth print-credentials --access-token)" \
      -H "anthropic-version: 2026-10-21"
    ```
  </CodeGroupItem>

  ```bash CLI
  ant user-profiles retrieve --user-profile-id "$PROFILE_ID"
  ```

  ```python Python
  client = anthropic.Anthropic()

  profile = client.user_profiles.retrieve(profile_id)

  print(profile.programs)
  ```

  ```typescript TypeScript
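  import Anthropic from "@anthropic-ai/sdk";

  const client = new Anthropic();

  // Assumes the user profile ID is in the PROFILE_ID environment variable
  const profileId = process.env.PROFILE_ID!;
  const profile = await client.userProfiles.retrieve(profileId);

  console.log(profile.programs);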
  ```

  ```csharp C#
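  using System;
  using Anthropic;

  AnthropicClient client = new();

  // Assumes the user profile ID is in the PROFILE_ID environment variable
  var profileId = Environment.GetEnvironmentVariable("PROFILE_ID")!;
  var profile = await client.UserProfiles.Retrieve(profileId);

  Console.WriteLine(profile.Programs);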
  ```

  ```go Go
  client := anthropic.NewClient()

  profile, err := client.UserProfiles.Get(
  	context.Background(),
  	profileID,
  	anthropic.UserProfileGetParams{},
  )
  if err != nil {
  	log.Fatal(err)
  }

  fmt.Println(profile.Programs.RawJSON())
  ```

  ```java Java
  AnthropicClient client = AnthropicOkHttpClient.fromEnv();

  var profile = client.userProfiles().retrieve(profileId);

  IO.println(profile.programs());
  ```

  ```php PHP
  $client = new Client();

  $profile = $client->userProfiles->retrieve($profileId);

  echo json_encode($profile->programs, JSON_PRETTY_PRINT), PHP_EOL;
  ```

  ```ruby Ruby
  client = Anthropic::Client.new

  profile = client.user_profiles.retrieve(profile_id)

  puts profile.programs
  ```

  ```rust Rust
  let client = Client::from_env()?;

  let profile = client.user_profiles().retrieve(&profile_id).await?;

  println!("{:#?}", profile.programs);
  ```
</CodeGroup>

Then, act on `programs.efs.status` (csharp, go: `Programs.Efs.Status`):

| Status | What to do |
| ----- | ----- |
| `pending` | Not decided.<br />Keep the customer’s requests out of the workspace with EFS on.<br />Check again later. If it stays `pending`, see the [fix for a mark under the ZDR terms](https://platform.claude.com/docs/en/manage-claude/enterprise-frontier-safeguards/platforms-troubleshooting#feature-stays-inactive). |
| `active` | Approved.<br />Continue once the [`storage` and `human_review_exemption` features](https://platform.claude.com/docs/en/manage-claude/enterprise-frontier-safeguards/platforms-status-fields-and-events#programs-field) are `active`. |
| `rejected` | Declined or withdrawn.<br />Treat them as a [customer without EFS](https://platform.claude.com/docs/en/manage-claude/enterprise-frontier-safeguards/platforms-eligibility-rules#customers-without-efs).<br />Marking again doesn’t change this. |

If `programs.efs` (csharp, go: `Programs.Efs`) is `null` (python, rust: `None`; ruby: `nil`; java: `Optional.empty()`) or a feature stays `inactive`, follow the fixes for a [customer with no status](https://platform.claude.com/docs/en/manage-claude/enterprise-frontier-safeguards/platforms-troubleshooting#no-status) or a [feature that stays inactive](https://platform.claude.com/docs/en/manage-claude/enterprise-frontier-safeguards/platforms-troubleshooting#feature-stays-inactive).
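
The status table and the `null` case can be combined into one function. This sketch assumes you already read the status and built a mapping of feature name to feature status from the response. The `next_action` helper and the strings it returns are hypothetical.

```python
from typing import Mapping, Optional

REQUIRED_FEATURES = ("storage", "human_review_exemption")


def next_action(status: Optional[str], features: Mapping[str, str]) -> str:
    """Hypothetical helper that maps the EFS status to a next step.

    Assumptions: `status` is None when programs.efs is null, and `features`
    maps each feature name to its status.
    """
    if status is None:
        return "troubleshoot"
    if status == "rejected":
        return "treat_as_without_efs"
    if status == "active":
        # Approval alone isn't enough: both features must also be active.
        ready = all(features.get(name) == "active" for name in REQUIRED_FEATURES)
        return "continue" if ready else "wait_for_features"
    # Covers `pending` and any value this sketch doesn't recognize.
    return "check_later"


print(next_action("active", {"storage": "active"}))  # wait_for_features
```

Only `continue` moves the customer forward, so an unrecognized status keeps their requests out of the workspace with EFS on.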

If the customer holds their own key and bucket, [set up the customer’s bucket and key](https://platform.claude.com/docs/en/manage-claude/enterprise-frontier-safeguards/platforms-customer-bucket-set-up) next.

## 4. Add the user profile ID to every request

Never send [protected health information](https://platform.claude.com/docs/en/manage-claude/enterprise-frontier-safeguards/platforms-set-up#set-up-key-and-bucket) to a workspace with EFS on. For your first customer, [verify the setup](https://platform.claude.com/docs/en/manage-claude/enterprise-frontier-safeguards/platforms-onboard#test-your-setup) before you send real requests.

[Send the customer’s user profile ID](https://platform.claude.com/docs/en/manage-claude/user-profiles/attribute-requests#attribute-each-request) in the `anthropic-user-profile-id` header, through the [workspace for that request](https://platform.claude.com/docs/en/manage-claude/enterprise-frontier-safeguards/platforms-workspace-rules#choose-the-workspace):

| Request for | Send it through |
| ----- | ----- |
| A customer whose bucket you hold | The workspace with EFS on |
| A customer who holds their own bucket | The customer’s [linked workspace](https://platform.claude.com/docs/en/manage-claude/enterprise-frontier-safeguards/platforms-customer-bucket-set-up#link-a-workspace) |
| A [customer who gets ZDR instead of EFS](https://platform.claude.com/docs/en/manage-claude/enterprise-frontier-safeguards/platforms-eligibility-rules#customers-with-zdr) | The [workspace for ZDR traffic](https://platform.claude.com/docs/en/manage-claude/user-profiles/check-eligibility#separate-eligible-traffic) |
| A [customer with neither EFS nor ZDR](https://platform.claude.com/docs/en/manage-claude/enterprise-frontier-safeguards/platforms-eligibility-rules#customers-without-efs) | The workspace without EFS |
| Your own use | Your [internal organization](https://platform.claude.com/docs/en/manage-claude/enterprise-frontier-safeguards/platforms-internal-organization), with no user profile ID |
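
The routing table can be sketched as a function that returns a destination and the header to add. Only the `anthropic-user-profile-id` header name comes from this page. The `route` helper, the request kinds, and the destination labels are hypothetical, so map each label to the credential you use for that workspace or organization.

```python
from typing import Dict, Optional, Tuple

# Hypothetical labels for the destinations that don't vary by customer.
DESTINATIONS = {
    "you_hold_bucket": "efs-workspace",
    "zdr": "zdr-workspace",
    "neither": "non-efs-workspace",
    "own_use": "internal-organization",
}


def route(
    kind: str,
    profile_id: Optional[str] = None,
    linked_workspace: Optional[str] = None,
) -> Tuple[str, Dict[str, str]]:
    """Hypothetical helper: return the destination and the headers to add."""
    if kind == "own_use":
        # Your own use carries no user profile ID.
        return DESTINATIONS[kind], {}
    if not profile_id:
        raise ValueError("customer requests need a user profile ID")
    if kind == "customer_holds_bucket":
        if not linked_workspace:
            raise ValueError("this customer needs a linked workspace")
        destination = linked_workspace
    else:
        destination = DESTINATIONS[kind]  # Raises KeyError for an unknown kind.
    return destination, {"anthropic-user-profile-id": profile_id}


print(route("you_hold_bucket", profile_id="profile-a"))  # Placeholder ID
```

Raising an error on a missing ID stops a customer’s request from going out without attribution.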

For each response with a `msg_...` message ID, log that ID with the user profile ID. The log can help you trace [Safety Cases](https://platform.claude.com/docs/en/manage-claude/enterprise-frontier-safeguards/platforms-manage-customers#your-customers-safety-cases) and [Access Transparency records](https://platform.claude.com/docs/en/manage-claude/enterprise-frontier-safeguards/platforms-manage-customers#access-transparency) to a customer.
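
A minimal sketch of that log writes one JSON line per message. It assumes the parsed response body has the message ID in an `id` field. The `log_attribution` helper, the log field names, and the IDs are hypothetical.

```python
import json
import sys
from datetime import datetime, timezone
from typing import Any, Mapping, TextIO


def log_attribution(out: TextIO, response: Mapping[str, Any], profile_id: str) -> bool:
    """Hypothetical helper: write one JSON line, and return True if it did.

    Assumption: the message ID is in response["id"].
    """
    message_id = response.get("id")
    # Skip responses without a msg_ ID.
    if not isinstance(message_id, str) or not message_id.startswith("msg_"):
        return False
    entry = {
        "logged_at": datetime.now(timezone.utc).isoformat(),
        "message_id": message_id,
        "user_profile_id": profile_id,
    }
    out.write(json.dumps(entry) + "\n")
    return True


log_attribution(sys.stdout, {"id": "msg_example"}, "profile-a")  # Placeholder IDs
```

The entry holds only IDs and a timestamp, with no request or response content.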

## Verify

If you hold the bucket, send test requests with the customer’s user profile ID through the workspace with EFS on. Anthropic attributes them to that customer, so use harmless test content.

The setup works when new objects appear under `slab/` or `safeguards-data/slab/` in your bucket. Wait 10 minutes after the first new object before you send real traffic. If none appear, follow the checks for an [Amazon S3 bucket](https://platform.claude.com/docs/en/manage-claude/enterprise-frontier-safeguards/external-storage?cloud=claude#how-long-changes-take) or a [Cloud Storage bucket](https://platform.claude.com/docs/en/manage-claude/enterprise-frontier-safeguards/external-storage?cloud=claude&bucket=gcs#confirm-that-objects-arrive).
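
The prefix check and the 10-minute wait can be sketched as one function. It assumes you already listed the bucket with your cloud provider’s tools and have each object’s key and creation time, and that a new object is one created after your first test request. The `ready_for_real_traffic` helper and the object keys are hypothetical.

```python
from datetime import datetime, timedelta, timezone
from typing import Iterable, Tuple

PREFIXES = ("slab/", "safeguards-data/slab/")
WAIT = timedelta(minutes=10)


def ready_for_real_traffic(
    objects: Iterable[Tuple[str, datetime]], test_started: datetime, now: datetime
) -> bool:
    """Hypothetical helper. `objects` holds (key, creation time) pairs.

    Assumption: an object is new if it was created at or after `test_started`.
    """
    new_times = [
        created
        for key, created in objects
        if key.startswith(PREFIXES) and created >= test_started
    ]
    if not new_times:
        return False  # Nothing has arrived yet.
    # The wait starts at the first new object.
    return now - min(new_times) >= WAIT


start = datetime(2026, 1, 1, 12, 0, tzinfo=timezone.utc)
listing = [("slab/example-object", start + timedelta(minutes=2))]  # Placeholder key
print(ready_for_real_traffic(listing, start, start + timedelta(minutes=5)))  # False
print(ready_for_real_traffic(listing, start, start + timedelta(minutes=12)))  # True
```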

Two cases use a different check:

* **Another workspace already sends data to your bucket:** Follow the EFS setup guide’s [Check your setup](https://platform.claude.com/docs/en/manage-claude/enterprise-frontier-safeguards/setup-console#check-your-setup) section.
* **The customer holds their own bucket:** Use the [check for a linked workspace](https://platform.claude.com/docs/en/manage-claude/enterprise-frontier-safeguards/platforms-customer-bucket-set-up#check-the-result).

## Onboard a customer who applies to Anthropic

For [customers who apply to Anthropic](https://platform.claude.com/docs/en/manage-claude/enterprise-frontier-safeguards/platforms-eligibility-rules#customers-who-apply), these steps replace steps 1–3. When you [set up your organization](https://platform.claude.com/docs/en/manage-claude/enterprise-frontier-safeguards/platforms-set-up), accept the EFS terms, even if you accepted the ZDR terms.

For a [non-promptable offering](https://platform.claude.com/docs/en/manage-claude/user-profiles/promptable-offerings), check [which customers you can serve with EFS](https://platform.claude.com/docs/en/manage-claude/user-profiles/promptable-offerings/requirements#end-customers) before you send any links.

Until the last step, serve the customer as a [customer without EFS](https://platform.claude.com/docs/en/manage-claude/enterprise-frontier-safeguards/platforms-eligibility-rules#customers-without-efs). These steps onboard one customer:

1. If the customer doesn’t have a user profile yet, [create one](https://platform.claude.com/docs/en/manage-claude/user-profiles/attribute-requests#send-the-create-request) with `access_type` (java, php: `accessType`; csharp, go: `AccessType`; cli: `--access-type`) set to `application`. If they serve Claude to their own customers, [use two user profiles](https://platform.claude.com/docs/en/manage-claude/enterprise-frontier-safeguards/platforms-eligibility-rules#customers-who-serve-claude).
2. Send the customer the [Apply from a vendor’s link](https://platform.claude.com/docs/en/manage-claude/enterprise-frontier-safeguards/apply-from-a-link) page. Unless they tell you that they already linked the user profile for their internal use, [create an enrollment link](https://platform.claude.com/docs/en/manage-claude/user-profiles-verification-portal#create-the-link) for it when they’re ready.
3. On a schedule, [retrieve the user profile](https://platform.claude.com/docs/en/manage-claude/enterprise-frontier-safeguards/platforms-onboard#check-status) and check its `storage`, `cmek`, and `human_review_exemption` [feature statuses](https://platform.claude.com/docs/en/manage-claude/enterprise-frontier-safeguards/platforms-status-fields-and-events#programs-field). All three become `active` after Anthropic approves the customer and the customer accepts the EFS terms in the Verification Portal. The response might not show a decline, so ask the customer where their application stands.
4. [Set up the customer’s bucket and key](https://platform.claude.com/docs/en/manage-claude/enterprise-frontier-safeguards/platforms-customer-bucket-set-up).
5. Continue at [Add the user profile ID to every request](https://platform.claude.com/docs/en/manage-claude/enterprise-frontier-safeguards/platforms-onboard#name-the-customer).

Keep checking those three features. Use EFS for the customer only while all three stay `active`. To end EFS, [move the traffic](https://platform.claude.com/docs/en/manage-claude/enterprise-frontier-safeguards/platforms-offboard#move-off-efs).
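
A scheduled check could compare the feature statuses with how you currently serve the customer. This sketch assumes you built a mapping of feature name to feature status from the response and that you track whether the customer’s traffic uses EFS. The `review_customer` helper and the strings it returns are hypothetical.

```python
from typing import Mapping

REQUIRED_FEATURES = ("storage", "cmek", "human_review_exemption")


def review_customer(features: Mapping[str, str], using_efs: bool) -> str:
    """Hypothetical helper for one customer in a scheduled check.

    Assumptions: `features` maps each feature name to its status, and
    `using_efs` comes from your own records.

    A missing key doesn't mean that the feature is inactive, so the helper
    reports it separately.
    """
    if any(name not in features for name in REQUIRED_FEATURES):
        return "status_unknown"
    all_active = all(features[name] == "active" for name in REQUIRED_FEATURES)
    if using_efs:
        return "keep_using_efs" if all_active else "move_traffic_off_efs"
    # A decline might not show in the response, so ask the customer while waiting.
    return "continue_onboarding" if all_active else "keep_checking"


statuses = {"storage": "active", "cmek": "inactive", "human_review_exemption": "active"}
print(review_customer(statuses, using_efs=True))  # move_traffic_off_efs
```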

## Reference

<CardGroup cols={2}>
  <Card title="Workspace and platform rules" icon="sitemap" href="https://platform.claude.com/docs/en/manage-claude/enterprise-frontier-safeguards/platforms-workspace-rules">
    Credentials, Access Transparency, and other platforms.
  </Card>

  <Card title="Status fields and events" icon="book" href="https://platform.claude.com/docs/en/manage-claude/enterprise-frontier-safeguards/platforms-status-fields-and-events">
    Status values, features, and the change event.
  </Card>
</CardGroup>

## Related topics

<CardGroup cols={3}>
  <Card title="Customer eligibility rules" icon="list" href="https://platform.claude.com/docs/en/manage-claude/enterprise-frontier-safeguards/platforms-eligibility-rules">
    Approved criteria, marks, and customers without EFS.
  </Card>

  <Card title="Manage customers" icon="sliders" href="https://platform.claude.com/docs/en/manage-claude/enterprise-frontier-safeguards/platforms-manage-customers">
    Approvals, Safety Cases, and failures.
  </Card>

  <Card title="Use a customer’s own bucket and key" icon="database" href="https://platform.claude.com/docs/en/manage-claude/enterprise-frontier-safeguards/platforms-customer-bucket">
    When it fits, and what your customer can see.
  </Card>
</CardGroup>