---
title: Set up a customer's own bucket and key
url: https://platform.claude.com/docs/en/manage-claude/enterprise-frontier-safeguards/platforms-customer-bucket-set-up
description: Connect a bucket and key that your customer holds, and link a workspace with Enterprise Frontier Safeguards to that customer.
---

When a customer holds their own bucket with [Enterprise Frontier Safeguards (EFS)](https://platform.claude.com/docs/en/manage-claude/enterprise-frontier-safeguards/platforms), you register their <Where bucket="s3" label="Amazon S3">Amazon S3</Where> <Where bucket="gcs" label="Google Cloud Storage">Google Cloud Storage</Where> bucket, and they create the bucket and, optionally, an encryption key. Then, you link a workspace to the customer.

## Prerequisites

You need:

* **Platform:** Claude Platform. For other platforms, start from [EFS availability](https://platform.claude.com/docs/en/manage-claude/enterprise-frontier-safeguards/platforms#availability).
* **Approved user profile:** You [onboarded the customer](https://platform.claude.com/docs/en/manage-claude/enterprise-frontier-safeguards/platforms-onboard), and Anthropic approved their user profile.
* **Access:** You [checked your organization’s access](https://platform.claude.com/docs/en/manage-claude/enterprise-frontier-safeguards/platforms-set-up#anthropic-setup) to EFS and, if you register a customer’s key, to customer-managed keys.
* **Role:** Organization Admin.
* **Bucket details:** From your customer, a new bucket name, its region, and their <Where bucket="s3" label="Amazon S3">AWS account ID</Where> <Where bucket="gcs" label="Google Cloud Storage">Google Cloud project number and project ID</Where>.

<Where bucket="s3" label="Amazon S3">

Before your customer picks a region, send them the [supported AWS regions](https://platform.claude.com/docs/en/manage-claude/enterprise-frontier-safeguards/external-storage?cloud=claude#create-the-bucket) and the check for an [AWS organization policy that blocks Anthropic](https://platform.claude.com/docs/en/manage-claude/enterprise-frontier-safeguards/external-storage?cloud=claude#if-an-aws-organization-policy-blocks-anthropic).

</Where>

<Where bucket="gcs" label="Google Cloud Storage">

Before your customer picks a region, send them the [supported Cloud Storage regions](https://platform.claude.com/docs/en/manage-claude/enterprise-frontier-safeguards/external-storage?cloud=claude\&bucket=gcs#supported-regions) and the [organization policies to check](https://platform.claude.com/docs/en/manage-claude/enterprise-frontier-safeguards/external-storage?cloud=claude\&bucket=gcs#check-your-policies).

</Where>

<Where method="api" label="Admin API">

Make the same calls as in the [Admin API steps for customer-owned storage](https://platform.claude.com/docs/en/manage-claude/enterprise-frontier-safeguards/external-storage?cloud=claude\&method=api), with the settings on this page. Use a credential from <Where bucket="s3" label="Amazon S3">[Authenticate your requests](https://platform.claude.com/docs/en/manage-claude/enterprise-frontier-safeguards/external-storage?cloud=claude\&method=api#api-authenticate)</Where> <Where bucket="gcs" label="Google Cloud Storage">[Authenticate your Cloud Storage requests](https://platform.claude.com/docs/en/manage-claude/enterprise-frontier-safeguards/external-storage?cloud=claude\&bucket=gcs\&method=api#gcs-api-authenticate)</Where>, not the one for [onboarding calls](https://platform.claude.com/docs/en/manage-claude/enterprise-frontier-safeguards/platforms-workspace-rules#credentials).

</Where>

## 1. Connect the customer’s bucket

<Warning>
  Set the customer’s user profile when you connect the bucket. You can’t add it later, and without it, other customers’ data can end up in the bucket.
</Warning>

Before you connect the bucket, read [what your customer can see](https://platform.claude.com/docs/en/manage-claude/enterprise-frontier-safeguards/platforms-customer-bucket#what-your-customer-can-see). During the beta, talk to your Anthropic account team before you attach a customer’s bucket or register their key. The attach can affect whether Transcripts and Safety Cases arrive in your organization’s buckets, including your own.

<Where method="console" label="Claude Console">

With **Organization** selected at the top of the Claude Console’s [Data retention](https://platform.claude.com/data-controls/retention) page, follow **Connect storage** under **Storage destinations**. For a customer’s bucket, do two more things in the dialog box:

* Select **Use this storage destination exclusively for one of your customers** and their user profile. If the checkbox doesn’t appear, cancel and [register the bucket with the Admin API](https://platform.claude.com/docs/en/manage-claude/enterprise-frontier-safeguards/platforms-customer-bucket-set-up#api-register).
* At the <Where bucket="s3" label="Amazon S3">**Create in AWS**</Where> <Where bucket="gcs" label="Google Cloud Storage">**Create in Google Cloud**</Where> step, give your customer what that step shows.

</Where>

<Where method="api" label="Admin API">

Call `POST /v1/organizations/external_storage` and set `user_profile_id` (java: `userProfileId`; php: `userProfileID`; csharp, go: `UserProfileID`) to the customer’s user profile ID. <Where bucket="gcs" label="Google Cloud Storage">Send this sample’s request, but replace its `provider_config` (java, php: `providerConfig`; csharp, go: `ProviderConfig`) with the `gcp` one from [Register your bucket](https://platform.claude.com/docs/en/manage-claude/enterprise-frontier-safeguards/external-storage?cloud=claude\&bucket=gcs\&method=api#gcs-api-register).</Where>

<CodeGroup>
  <CodeGroupItem>
    This request sends an access token from `$ANTHROPIC_AUTH_TOKEN`.

    ```bash cURL
    curl https://api.anthropic.com/v1/organizations/external_storage \
      -H "authorization: Bearer $ANTHROPIC_AUTH_TOKEN" \
      -H "anthropic-version: 2026-10-21" \
      -H "anthropic-beta: efs-2026-10-01" \
      -H "content-type: application/json" \
      -d '{
        "display_name": "Example Co retention",
        "user_profile_id": "uprof_011CZkZCu8hGbp5mYRQgUmz9",
        "provider_config": {
          "type": "aws",
          "account_id": "444455556666",
          "bucket_name": "exampleco-claude-retention",
          "region": "us-east-1"
        }
      }'
    ```
  </CodeGroupItem>

  ```bash CLI
  ant beta:organization:external-storage create \
    --display-name "Example Co retention" \
    --user-profile-id uprof_011CZkZCu8hGbp5mYRQgUmz9 \
    --provider-config '{type: aws, account_id: "444455556666", bucket_name: exampleco-claude-retention, region: us-east-1}'
  ```

  ```python Python
  import anthropic

  client = anthropic.Anthropic()

  storage = client.beta.organization.external_storage.create(
      display_name="Example Co retention",
      user_profile_id="uprof_011CZkZCu8hGbp5mYRQgUmz9",
      provider_config={
          "type": "aws",
          "account_id": "444455556666",
          "bucket_name": "exampleco-claude-retention",
          "region": "us-east-1",
      },
  )

  print(f"id: {storage.id}")
  print(f"status: {storage.status.type}")
  ```

  ```typescript TypeScript
  import Anthropic from "@anthropic-ai/sdk";

  const client = new Anthropic();

  const storage = await client.beta.organization.externalStorage.create({
    display_name: "Example Co retention",
    user_profile_id: "uprof_011CZkZCu8hGbp5mYRQgUmz9",
    provider_config: {
      type: "aws",
      account_id: "444455556666",
      bucket_name: "exampleco-claude-retention",
      region: "us-east-1"
    }
  });

  console.log(`id: ${storage.id}`);
  console.log(`status: ${storage.status.type}`);
  ```

  ```csharp C#
  using Anthropic;
  using Anthropic.Models.Beta.Organization.ExternalStorage;

  AnthropicClient client = new();

  var storage = await client.Beta.Organization.ExternalStorage.Create(new()
  {
      DisplayName = "Example Co retention",
      UserProfileID = "uprof_011CZkZCu8hGbp5mYRQgUmz9",
      ProviderConfig = new BetaAwsExternalStorageConfigParam
      {
          AccountID = "444455556666",
          BucketName = "exampleco-claude-retention",
          Region = "us-east-1",
      },
  });

  Console.WriteLine($"id: {storage.ID}");
  Console.WriteLine($"status: {storage.Status.Type.Raw()}");
  ```

  ```go Go
  package main

  import (
  	"context"
  	"fmt"
  	"log"

  	"github.com/anthropics/anthropic-sdk-go/v2"
  )

  func main() {
  	client := anthropic.NewClient()

  	storage, err := client.Beta.Organization.ExternalStorage.New(
  		context.Background(),
  		anthropic.BetaOrganizationExternalStorageNewParams{
  			DisplayName:   anthropic.String("Example Co retention"),
  			UserProfileID: anthropic.String("uprof_011CZkZCu8hGbp5mYRQgUmz9"),
  			ProviderConfig: anthropic.BetaOrganizationExternalStorageNewParamsProviderConfigUnion{
  				OfAWS: &anthropic.BetaAWSExternalStorageConfigParam{
  					AccountID:  "444455556666",
  					BucketName: "exampleco-claude-retention",
  					Region:     "us-east-1",
  				},
  			},
  		},
  	)
  	if err != nil {
  		log.Fatal(err)
  	}

  	fmt.Printf("id: %s\n", storage.ID)
  	fmt.Printf("status: %s\n", storage.Status.Type)
  }
  ```

  ```java Java
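  import com.anthropic.client.AnthropicClient;
  import com.anthropic.client.okhttp.AnthropicOkHttpClient;
  import com.anthropic.models.beta.organization.externalstorage.BetaAwsExternalStorageConfigParam;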
  import com.anthropic.models.beta.organization.externalstorage.ExternalStorageCreateParams;

  void main() {
      AnthropicClient client = AnthropicOkHttpClient.fromEnv();

      var params = ExternalStorageCreateParams.builder()
          .displayName("Example Co retention")
          .userProfileId("uprof_011CZkZCu8hGbp5mYRQgUmz9")
          .providerConfig(BetaAwsExternalStorageConfigParam.builder()
              .accountId("444455556666")
              .bucketName("exampleco-claude-retention")
              .region("us-east-1")
              .build())
          .build();
      var storage = client.beta().organization().externalStorage().create(params);

      IO.println("id: " + storage.id());
      IO.println("status: " + storage.status().type());
  }
  ```

  ```php PHP
  <?php

  require_once __DIR__ . '/vendor/autoload.php';

  use Anthropic\Client;

  $client = new Client();

  $storage = $client->beta->organization->externalStorage->create(
      displayName: 'Example Co retention',
      userProfileID: 'uprof_011CZkZCu8hGbp5mYRQgUmz9',
      providerConfig: [
          'type' => 'aws',
          'accountID' => '444455556666',
          'bucketName' => 'exampleco-claude-retention',
          'region' => 'us-east-1',
      ],
  );

  echo "id: {$storage->id}\n";
  echo "status: {$storage->status->type}\n";
  ```

  ```ruby Ruby
  require "anthropic"

  client = Anthropic::Client.new

  storage = client.beta.organization.external_storage.create(
    display_name: "Example Co retention",
    user_profile_id: "uprof_011CZkZCu8hGbp5mYRQgUmz9",
    provider_config: {
      type: :aws,
      account_id: "444455556666",
      bucket_name: "exampleco-claude-retention",
      region: "us-east-1"
    }
  )

  puts "id: #{storage.id}"
  puts "status: #{storage.status.type}"
  ```

  ```rust Rust
  // cargo add anthropic --features admin
  // cargo add tokio --features macros,rt-multi-thread
  use anthropic::{
      Client,
      types::beta::organization::external_storage::{
          BetaAwsExternalStorageConfigParam, ExternalStorageCreateParams,
      },
  };

  #[tokio::main]
  async fn main() -> anthropic::Result<()> {
      let client = Client::from_env()?;

      let provider_config = BetaAwsExternalStorageConfigParam::builder()
          .account_id("444455556666")
          .bucket_name("exampleco-claude-retention")
          .region("us-east-1")
          .build();
      let params = ExternalStorageCreateParams::new(provider_config)
          .display_name("Example Co retention")
          .user_profile_id("uprof_011CZkZCu8hGbp5mYRQgUmz9");
      let external_storage = client.beta().organization().external_storage();
      let storage = external_storage.create(params).await?;

      println!("id: {}", storage.id);
      println!("status: {}", storage.status.kind());
      Ok(())
  }
  ```
</CodeGroup>

Then, <Where bucket="s3" label="Amazon S3">[get the setup file and its commands](https://platform.claude.com/docs/en/manage-claude/enterprise-frontier-safeguards/external-storage?cloud=claude\&method=api#get-the-setup-file)</Where> <Where bucket="gcs" label="Google Cloud Storage">[get the Terraform file and commands](https://platform.claude.com/docs/en/manage-claude/enterprise-frontier-safeguards/external-storage?cloud=claude\&bucket=gcs\&method=api#gcs-api-get-the-setup-file)</Where> from the Claude Console for your customer to run.

</Where>

<Where bucket="gcs" label="Google Cloud Storage">

Give your customer the [Cloud Storage setup steps](https://platform.claude.com/docs/en/manage-claude/enterprise-frontier-safeguards/external-storage?cloud=claude\&bucket=gcs), the Terraform file, and the two `terraform` commands from the Console, which carry their user profile ID. Tell them two things:

* They do only the Google Cloud steps, with the file and commands that you give them. You handle the rest of that page, and they report failures to you.
* Their folders are under `<organization ID>/<user profile ID>/`, not `<organization ID>/` as other EFS pages show. This path applies to the access that they grant reviewers, to `safeguards-data/slab/`, and to `review-responses/`, where Anthropic reads their responses to Safety Cases.
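
If you generate these paths for your customer, a minimal sketch might look like the following. The `customer_folder` helper and the organization ID are hypothetical, and the sketch assumes that each folder sits directly under the two ID segments, so check the result against the Cloud Storage setup steps.

```python
def customer_folder(organization_id: str, user_profile_id: str, folder: str) -> str:
    """Hypothetical helper: return a folder's prefix in a customer-held bucket."""
    # Assumption: each folder sits directly under the two ID segments.
    return f"{organization_id}/{user_profile_id}/{folder.strip('/')}/"


# Placeholder organization ID; the user profile ID is the sample one on this page.
ORG_ID = "00000000-0000-0000-0000-000000000000"
PROFILE_ID = "uprof_011CZkZCu8hGbp5mYRQgUmz9"

for name in ("safeguards-data/slab/", "review-responses/"):
    print(customer_folder(ORG_ID, PROFILE_ID, name))
```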

</Where>

<Where method="console" label="Claude Console">

<Where bucket="s3" label="Amazon S3">To review the file first, read the [Amazon S3 setup files](https://platform.claude.com/docs/en/manage-claude/enterprise-frontier-safeguards/platforms-customer-bucket-setup-files#review-only). </Where>After your customer confirms that they ran the setup,<Where bucket="gcs" label="Google Cloud Storage"> wait 10 minutes for the grants to take effect, then</Where> click **Test setup**. If you closed the dialog box, click **Finish setup** beside the bucket first. You can’t select the bucket for a workspace until the test passes.

</Where>

<Where method="api" label="Admin API">

<Where bucket="s3" label="Amazon S3">To review the file first, read the [Amazon S3 setup files](https://platform.claude.com/docs/en/manage-claude/enterprise-frontier-safeguards/platforms-customer-bucket-setup-files#review-only). </Where>After your customer confirms that they ran the setup,<Where bucket="gcs" label="Google Cloud Storage"> wait 10 minutes for the grants to take effect, then</Where> <Where bucket="s3" label="Amazon S3">[activate the bucket](https://platform.claude.com/docs/en/manage-claude/enterprise-frontier-safeguards/external-storage?cloud=claude\&method=api#api-activate)</Where> <Where bucket="gcs" label="Google Cloud Storage">[activate the customer’s bucket](https://platform.claude.com/docs/en/manage-claude/enterprise-frontier-safeguards/external-storage?cloud=claude\&bucket=gcs\&method=api#gcs-api-activate)</Where> as you would your own.

</Where>

## 2. Optional: Send the key setup instructions

The customer’s key is [separate from the bucket’s key](https://platform.claude.com/docs/en/manage-claude/enterprise-frontier-safeguards/customer-managed-keys#if-you-use-your-own-bucket) and protects only data written after [the key takes effect](https://platform.claude.com/docs/en/manage-claude/cmek-how-it-works#when-your-key-takes-effect).

Copy or download `customer-key-setup.md`:

<File filename="customer-key-setup.md" size="sm">
  ````markdown
  # Set up your own encryption key for Claude

  Create a key in your own cloud account, and send its details to the company that
  gave you these instructions. That company registers the key with Anthropic, and
  Anthropic uses it to encrypt certain data at rest. To learn what the key
  protects and what happens if you disable or delete it, see this page:
  https://platform.claude.com/docs/en/manage-claude/cmek

  Use these two IDs, which tie the key to your account with that company:

  - Organization ID: <ORGANIZATION_UUID>
  - User profile ID: <USER_PROFILE_ID>

  Create a new key with the guide for your cloud. Skip the parts headed "In
  Claude" and anything about the Claude Console, because that company handles
  those. Wherever the guide asks for your Anthropic organization ID, use the
  organization ID above, even if your company has its own. If the guide says to
  contact Anthropic, contact that company.

  ## AWS KMS

  1. Follow this guide, with two changes:
     https://platform.claude.com/docs/en/manage-claude/cmek-aws-kms
     - Don't limit the key to specific workspaces.
     - In the key policy, replace the `StringEquals` block with this one:

       ```json
       "StringEquals": {
         "kms:EncryptionContext:anthropic:org_uuid": ["<ORGANIZATION_UUID>"],
         "kms:EncryptionContext:anthropic:user_profile_id": ["<USER_PROFILE_ID>"]
       }
       ```

  2. Send back the key's ARN.

  ## Google Cloud KMS

  1. Follow this guide:
     https://platform.claude.com/docs/en/manage-claude/cmek-google-cloud-kms
     Where the guide adds the organization label, also add the label
     `anthropic-efs-user-profile`, set to the user profile ID in lowercase.
  2. Send back the key's full resource name.

  ## Azure Key Vault

  1. Follow this guide:
     https://platform.claude.com/docs/en/manage-claude/cmek-azure-key-vault
     Where the guide adds the organization tag, also add the tag
     `anthropic-efs-user-profile`, set to the user profile ID with its capitals
     kept.
  2. Send back the vault URI, key name, and tenant ID.
  ````
</File>

Make three edits to the file before you send it to your customer:

* Replace every `<ORGANIZATION_UUID>` with the ID of the organization that carries your customers’ traffic, not your [internal organization](https://platform.claude.com/docs/en/manage-claude/enterprise-frontier-safeguards/platforms-internal-organization). It’s the UUID on the [organization settings](https://platform.claude.com/settings/organization) page, without the `org_` prefix.
* Replace every `<USER_PROFILE_ID>` with the customer’s user profile ID.
* Add where your customer should send the key details.
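
If you send the file to many customers, you can script these edits. This is a minimal sketch for Python 3.9 or later; the `fill_key_setup` helper, the closing sentence it appends, the short sample template, and the sample UUID and address are all hypothetical.

```python
import uuid


def fill_key_setup(
    template: str, organization_id: str, user_profile_id: str, reply_to: str
) -> str:
    """Hypothetical helper: apply the three edits to customer-key-setup.md."""
    # The file needs the bare UUID from the organization settings page.
    # uuid.UUID raises ValueError if the value isn't a UUID.
    org_uuid = str(uuid.UUID(organization_id))
    filled = template.replace("<ORGANIZATION_UUID>", org_uuid)
    filled = filled.replace("<USER_PROFILE_ID>", user_profile_id)
    # Assumed wording for where to send the details; adjust it to your process.
    return f"{filled.rstrip()}\n\nSend the key details to {reply_to}.\n"


# Two lines of the template stand in for the full file's contents.
sample = (
    "- Organization ID: <ORGANIZATION_UUID>\n"
    "- User profile ID: <USER_PROFILE_ID>\n"
)
instructions = fill_key_setup(
    sample,
    "12345678-1234-1234-1234-123456789abc",
    "uprof_011CZkZCu8hGbp5mYRQgUmz9",
    "keys@example.com",
)
print(instructions)
```

The UUID check catches a malformed value only. It can’t tell which organization an ID belongs to, so confirm that yourself.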

## 3. Optional: Check and add the customer’s key

<Where method="api" label="Admin API">

<Warning>
  Accept only letters, digits, `:`, `/`, `.`, `-`, and `_` in the key values that a customer sends back. The `ant` CLI treats a value such as `@.env` as a file name and sends that file’s contents.
</Warning>
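
One way to enforce this rule is an allowlist check that runs before a value reaches the CLI. In this sketch, the `check_key_value` helper and the sample ARN are hypothetical, and letters and digits are assumed to mean ASCII only.

```python
import re

# Assumption: "letters" and "digits" mean ASCII letters and digits.
ALLOWED = re.compile(r"[A-Za-z0-9:/._-]+")


def check_key_value(value: str) -> str:
    """Hypothetical helper: return the value if every character is allowed."""
    # fullmatch tests the whole string, so it also rejects an empty value
    # and a trailing newline.
    if not ALLOWED.fullmatch(value):
        raise ValueError(f"disallowed characters in key value: {value!r}")
    return value


arn = check_key_value(
    "arn:aws:kms:us-east-1:444455556666:key/1234abcd-12ab-34cd-56ef-1234567890ab"
)
```

With this check, a value such as `@.env` raises an error instead of reaching `ant`.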

</Where>

Anthropic doesn’t check who owns a key, and whoever owns it controls the encryption of your customer’s data. First, confirm that the AWS account, Google Cloud project, or Azure tenant in the values your customer sends back is theirs. Use your own records or a contact you already trust.
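
An AWS KMS key ARN contains the account ID, and a Cloud KMS resource name contains the project, so you can extract either one and compare it with your records. This sketch assumes a key ARN (not an alias) in the standard `aws` partition; the `key_owner` helper, the trusted record, and the sample ARN are hypothetical.

```python
import re

# Assumed formats: a key ARN in the standard aws partition, and a Cloud KMS
# key resource name without a version suffix.
AWS_KEY_ARN = re.compile(r"arn:aws:kms:[a-z0-9-]+:([0-9]{12}):key/[A-Za-z0-9-]+")
GCP_KEY_NAME = re.compile(
    r"projects/([^/]+)/locations/[^/]+/keyRings/[^/]+/cryptoKeys/[^/]+"
)


def key_owner(key_reference: str) -> str:
    """Hypothetical helper: return the AWS account ID or Google Cloud project."""
    for pattern in (AWS_KEY_ARN, GCP_KEY_NAME):
        match = pattern.fullmatch(key_reference)
        if match:
            return match.group(1)
    raise ValueError(f"unrecognized key reference: {key_reference!r}")


# Hypothetical value from your own records, not from the customer's reply.
trusted_owner = "444455556666"
received = "arn:aws:kms:us-east-1:444455556666:key/1234abcd-12ab-34cd-56ef-1234567890ab"

if key_owner(received) != trusted_owner:
    raise SystemExit("The key isn't in the account on record. Don't register it.")
```

For Azure Key Vault, your customer sends the tenant ID as a separate value, so compare it with your records directly.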

<Where method="console" label="Claude Console">

Follow **Add key** under **Encryption keys** on the [Data retention](https://platform.claude.com/data-controls/retention) page, and select **Use this key exclusively for one of your customers**. If that checkbox doesn’t appear, close the dialog box and [add the key with the Admin API](https://platform.claude.com/docs/en/manage-claude/enterprise-frontier-safeguards/platforms-customer-bucket-set-up#api-key).

</Where>

<Where method="api" label="Admin API">

[Create and validate the external key](https://platform.claude.com/docs/en/manage-claude/cmek-admin-api#create-validate-attach), and also set `user_profile_id` (java: `userProfileId`; php: `userProfileID`; csharp, go: `UserProfileID`) to the customer’s user profile ID. Stop before the attach step, because you attach the key when you create the workspace in step 4.

</Where>

## 4. Create the linked workspace

Before you create the workspace, read [what EFS changes and the rule against protected health information](https://platform.claude.com/docs/en/manage-claude/enterprise-frontier-safeguards/platforms-set-up#set-up-key-and-bucket). One change is that [Access Transparency](https://platform.claude.com/docs/en/manage-claude/enterprise-frontier-safeguards/platforms-workspace-rules#when-it-turns-on) turns on permanently for the workspace. Keep three more things in mind:

* You can’t change or remove the workspace’s customer. Never reuse the workspace and its user profile for another customer, or the new customer’s safety data goes to the first customer’s bucket and key.
* The bucket <Where bucket="s3" label="Amazon S3">[is tied to your Anthropic organization](https://platform.claude.com/docs/en/manage-claude/enterprise-frontier-safeguards/external-storage?cloud=claude#before-you-begin)</Where> <Where bucket="gcs" label="Google Cloud Storage">[is tied to your organization](https://platform.claude.com/docs/en/manage-claude/enterprise-frontier-safeguards/external-storage?cloud=claude\&bucket=gcs#gcs-use-your-bucket-in-a-workspace)</Where> from its first successful attach.
* Attaching a key is permanent. You can’t delete Anthropic’s record of the key, even after you archive the workspace and delete the user profile.

If the customer already has a linked workspace, follow [Workspaces already linked to a customer](https://platform.claude.com/docs/en/manage-claude/enterprise-frontier-safeguards/platforms-customer-bucket-setup-files#existing-linked-workspace). Otherwise, create a new workspace and move any existing traffic to it.

### Create the workspace

<Where method="console" label="Claude Console">

Follow **Create workspace** on the [Workspaces](https://platform.claude.com/settings/workspaces) page. Select **Use this workspace exclusively for one of your customers**, **Enterprise Frontier Safeguards**, their bucket for [both storage settings](https://platform.claude.com/docs/en/manage-claude/enterprise-frontier-safeguards/customer-owned-storage#the-two-storage-settings), and any key.

</Where>

<Where method="api" label="Admin API">

<Where bucket="s3" label="Amazon S3">[Create the workspace](https://platform.claude.com/docs/en/manage-claude/enterprise-frontier-safeguards/external-storage?cloud=claude\&method=api#api-create-workspace-attached)</Where> <Where bucket="gcs" label="Google Cloud Storage">[Create the workspace](https://platform.claude.com/docs/en/manage-claude/enterprise-frontier-safeguards/external-storage?cloud=claude\&bucket=gcs\&method=api#gcs-api-create-workspace-attached)</Where> with a credential that can attach storage, and set these fields:

| Field | Value |
| ----- | ----- |
| `user_profile_id` (java: `userProfileId`; php: `userProfileID`; csharp, go: `UserProfileID`) | The customer’s user profile ID, which [links the workspace](https://platform.claude.com/docs/en/manage-claude/user-profiles/attribute-requests#if-a-workspace-has-a-profile-attached) |
| `safeguards_storage` (java, php: `safeguardsStorage`; csharp, go: `SafeguardsStorage`)<br />`transcripts_storage` (java, php: `transcriptsStorage`; csharp, go: `TranscriptsStorage`) | The bucket that you registered, in both |
| `external_key_id` (java: `externalKeyId`; php: `externalKeyID`; csharp, go: `ExternalKeyID`) | The key, if you registered one |

If the request returns `baa_confirmation_required`, [create the workspace in the Claude Console](https://platform.claude.com/docs/en/manage-claude/enterprise-frontier-safeguards/platforms-customer-bucket-set-up#console-workspace) instead.
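
The fields in the table can be assembled as in this minimal sketch. The `link_fields` helper and the placeholder values are hypothetical, and the sketch treats the storage value as opaque: take its exact shape, and the rest of the request, from the workspace creation steps.

```python
from typing import Any, Optional


def link_fields(
    user_profile_id: str, storage: Any, external_key_id: Optional[str] = None
) -> dict:
    """Hypothetical helper: build the customer-specific workspace fields."""
    fields = {
        "user_profile_id": user_profile_id,
        # The same registered bucket goes in both storage settings.
        "safeguards_storage": storage,
        "transcripts_storage": storage,
    }
    # Include the key only if you registered one.
    if external_key_id is not None:
        fields["external_key_id"] = external_key_id
    return fields


# "REGISTERED_BUCKET" is a placeholder, not the value's real shape.
fields = link_fields("uprof_011CZkZCu8hGbp5mYRQgUmz9", "REGISTERED_BUCKET")
```

Taking one `storage` argument for both settings keeps them from pointing at different buckets by mistake.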

</Where>

## 5. Tell your customer what to expect

Tell your customer four things:

* Anthropic doesn’t notify them of a Safety Case, and you can’t respond for them. They set up [alerts for new files](https://platform.claude.com/docs/en/manage-claude/enterprise-frontier-safeguards/safety-case-files#alerts) and answer with a [response file](https://platform.claude.com/docs/en/manage-claude/enterprise-frontier-safeguards/safety-case-files#response-file)<Where bucket="gcs" label="Google Cloud Storage">, in the [customer’s own folders](https://platform.claude.com/docs/en/manage-claude/enterprise-frontier-safeguards/platforms-customer-bucket-set-up#gcs-folders)</Where>.
* New objects <Where bucket="s3" label="Amazon S3">[can take a while to appear](https://platform.claude.com/docs/en/manage-claude/enterprise-frontier-safeguards/external-storage?cloud=claude#how-long-changes-take)</Where> <Where bucket="gcs" label="Google Cloud Storage">[can take time to appear](https://platform.claude.com/docs/en/manage-claude/enterprise-frontier-safeguards/external-storage?cloud=claude\&bucket=gcs#confirm-that-objects-arrive)</Where> in their bucket.
* If they need more time on a Safety Case, they tell you before its 7-day response period ends, as in [Reach out for help](https://platform.claude.com/docs/en/manage-claude/enterprise-frontier-safeguards/flagged-cases#get-help).
* On Claude Platform, their Transcripts leave out your system prompt, tool definitions, MCP server definitions, and output schemas.

## Verify

Before you send real traffic, send test requests with the customer’s user profile ID through the linked workspace to <Where bucket="s3" label="Amazon S3">[confirm that the attach took effect](https://platform.claude.com/docs/en/manage-claude/enterprise-frontier-safeguards/external-storage?cloud=claude#how-long-changes-take)</Where> <Where bucket="gcs" label="Google Cloud Storage">[confirm that objects arrive](https://platform.claude.com/docs/en/manage-claude/enterprise-frontier-safeguards/external-storage?cloud=claude\&bucket=gcs#confirm-that-objects-arrive)</Where>. Your customer checks their bucket for the new objects<Where bucket="gcs" label="Google Cloud Storage">, in the [customer’s own folders](https://platform.claude.com/docs/en/manage-claude/enterprise-frontier-safeguards/platforms-customer-bucket-set-up#gcs-folders)</Where>.

Then, send their requests through the linked workspace, with the [user profile ID on every request](https://platform.claude.com/docs/en/manage-claude/enterprise-frontier-safeguards/platforms-onboard#name-the-customer). An unlinked workspace also accepts their requests but applies its own key, bucket, and retention settings to their data.
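
Because an unlinked workspace still accepts the requests, it can help to make your own routing fail instead of falling back to a default. This sketch assumes one linked workspace per customer, held in memory; the `WorkspaceRouter` class and the workspace name are hypothetical and aren’t part of any SDK.

```python
class WorkspaceRouter:
    """Hypothetical router from a user profile ID to its linked workspace."""

    def __init__(self) -> None:
        # Assumption: one linked workspace per customer.
        self._workspace_by_profile: dict[str, str] = {}

    def link(self, user_profile_id: str, workspace: str) -> None:
        # Refuse to record a workspace that already belongs to another customer.
        for profile, existing in self._workspace_by_profile.items():
            if existing == workspace and profile != user_profile_id:
                raise ValueError(f"{workspace} is linked to another customer")
        self._workspace_by_profile[user_profile_id] = workspace

    def workspace_for(self, user_profile_id: str) -> str:
        # Raise instead of falling back to a shared, unlinked workspace.
        try:
            return self._workspace_by_profile[user_profile_id]
        except KeyError:
            raise LookupError(f"no linked workspace for {user_profile_id}") from None


router = WorkspaceRouter()
router.link("uprof_011CZkZCu8hGbp5mYRQgUmz9", "example-co-workspace")
```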

## Reference

<CardGroup cols={2}>
  <Card title="Bucket lookup and setup files" icon="file" href="https://platform.claude.com/docs/en/manage-claude/enterprise-frontier-safeguards/platforms-customer-bucket-setup-files">
    Find buckets, reuse a linked workspace, and review the files.
  </Card>

  <Card title="Workspace and platform rules" icon="sitemap" href="https://platform.claude.com/docs/en/manage-claude/enterprise-frontier-safeguards/platforms-workspace-rules">
    Credentials, Access Transparency, and other platforms.
  </Card>
</CardGroup>

## Related topics

<CardGroup cols={2}>
  <Card title="Use a customer’s own bucket and key" icon="database" href="https://platform.claude.com/docs/en/manage-claude/enterprise-frontier-safeguards/platforms-customer-bucket">
    When it fits, and what your customer can see.
  </Card>

  <Card title="Manage customers" icon="sliders" href="https://platform.claude.com/docs/en/manage-claude/enterprise-frontier-safeguards/platforms-manage-customers">
    Approvals, Safety Cases, and failures.
  </Card>
</CardGroup>