---
title: Set up your organization to offer Enterprise Frontier Safeguards
url: https://platform.claude.com/docs/en/manage-claude/enterprise-frontier-safeguards/platforms-set-up
description: Accept the terms, connect your bucket, and create the workspaces that carry your customers' traffic. You do this once.
---

These steps prepare your organization to [offer Enterprise Frontier Safeguards (EFS) to your customers](https://platform.claude.com/docs/en/manage-claude/enterprise-frontier-safeguards/platforms) on Claude Platform. Some settings can’t be undone, so follow the steps in order.

On Amazon Bedrock, follow [Offer Enterprise Frontier Safeguards on Amazon Bedrock](https://platform.claude.com/docs/en/manage-claude/enterprise-frontier-safeguards/platforms-amazon-bedrock) instead. For other platforms, start from [EFS availability](https://platform.claude.com/docs/en/manage-claude/enterprise-frontier-safeguards/platforms#availability).

## Prerequisites

As an Organization Admin, do every step in the organization that carries your customers’ traffic. You need:

* **Approval:** Anthropic approved your company to [offer EFS](https://platform.claude.com/docs/en/manage-claude/enterprise-frontier-safeguards/platforms#become-a-platform-provider). Not every approved company can provide EFS for a [promptable offering](https://platform.claude.com/docs/en/manage-claude/enterprise-frontier-safeguards/platforms#who-must-be-eligible).
* **Your path:** You [chose a path](https://platform.claude.com/docs/en/manage-claude/enterprise-frontier-safeguards/platforms#choose-your-path), because steps 3 and 4 depend on who holds the key and bucket.

<Where method="api" label="Admin API">

Steps 3 and 4 follow the [Admin API steps for customer-owned storage](https://platform.claude.com/docs/en/manage-claude/enterprise-frontier-safeguards/external-storage?cloud=claude\&method=api). Use a credential from [Authenticate your requests](https://platform.claude.com/docs/en/manage-claude/enterprise-frontier-safeguards/external-storage?cloud=claude\&method=api#api-authenticate), not the one for [onboarding calls](https://platform.claude.com/docs/en/manage-claude/enterprise-frontier-safeguards/platforms-workspace-rules#credentials).

</Where>

## 1. Accept the EFS terms

Before you accept, read [what getting access to EFS changes](https://platform.claude.com/docs/en/manage-claude/enterprise-frontier-safeguards/setup-console#what-getting-access-changes) and [what can block EFS for your internal organization](https://platform.claude.com/docs/en/manage-claude/enterprise-frontier-safeguards/platforms-internal-organization#what-can-block-efs-for-the-internal-organization). If your customers’ traffic includes protected health information (PHI), first plan to [split traffic with PHI](https://platform.claude.com/docs/en/manage-claude/enterprise-frontier-safeguards/platforms-workspace-rules#traffic-with-phi).

If your company has both a Business Associate Agreement (BAA) with Anthropic and Legacy Zero Data Retention (ZDR), [use EFS in a new organization](https://platform.claude.com/docs/en/manage-claude/enterprise-frontier-safeguards/setup-console#baa). Don’t confirm that your current organization is free of PHI, either in the Verification Portal or through your account team.

Keep your customers’ traffic in one organization and your own internal use of Claude in another. Separate workspaces in one organization aren’t enough.

In the [Verification Portal](https://portal.anthropic.com), these choices are hard or impossible to reverse:

* **Customer use:** The **Enterprise Frontier Safeguards** card under **Programs** should mention your customers. If it doesn’t, choose **Customer use** when the portal asks, before you accept the terms. You can’t [switch back from Customer use](https://platform.claude.com/docs/en/manage-claude/enterprise-frontier-safeguards/setup-console#accept-the-terms-steps) yourself. If the portal doesn’t offer **Customer use**, stop and [ask your account team](https://platform.claude.com/docs/en/manage-claude/enterprise-frontier-safeguards/platforms#become-a-platform-provider).
* **Internal organization:** The card’s setup steps can [create or link your internal organization](https://platform.claude.com/docs/en/manage-claude/enterprise-frontier-safeguards/platforms-internal-organization#create-or-link-the-internal-organization), and that link can’t be undone.
* **PHI:** Confirming that an organization doesn’t process PHI [rules out HIPAA readiness](https://platform.claude.com/docs/en/manage-claude/enterprise-frontier-safeguards/setup-console#phi) for it. An organization that processes PHI doesn’t get EFS. If the portal creates or links another organization for customer use, do the remaining steps in that one. If your organization processes PHI and the portal offers no other organization, stop and ask your account team.
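
Because these choices are hard to reverse, it can help to write the decision down before you open the portal. The following is a minimal sketch of the rules in this step, assuming you gather the facts by hand. `OrgFacts`, its fields, and `actions_before_accepting` are hypothetical names for illustration, and the order of the checks is one reading of the rules, not an Anthropic API.

```python
from dataclasses import dataclass


@dataclass
class OrgFacts:
    """Hypothetical record of facts you gather by hand. Not an Anthropic type."""

    has_baa: bool
    has_legacy_zdr: bool
    processes_phi: bool
    portal_provides_other_org: bool  # Portal creates or links one for customer use.
    card_mentions_customers: bool
    customer_use_offered: bool


def actions_before_accepting(org: OrgFacts) -> list[str]:
    """Hypothetical helper: list the next actions for step 1, in order."""
    # BAA plus Legacy ZDR: don't confirm this organization is free of PHI.
    if org.has_baa and org.has_legacy_zdr:
        return ["use EFS in a new organization"]
    # The card doesn't mention customers, and Customer use isn't offered.
    if not org.card_mentions_customers and not org.customer_use_offered:
        return ["stop and ask your account team"]
    # An organization that processes PHI doesn't get EFS itself.
    if org.processes_phi and not org.portal_provides_other_org:
        return ["stop and ask your account team"]

    actions = []
    if not org.card_mentions_customers:
        actions.append("choose Customer use")  # Must happen before accepting.
    actions.append("accept the EFS terms")
    if org.portal_provides_other_org:
        actions.append("do the remaining steps in the other organization")
    return actions


example = OrgFacts(
    has_baa=False,
    has_legacy_zdr=False,
    processes_phi=False,
    portal_provides_other_org=False,
    card_mentions_customers=False,
    customer_use_offered=True,
)
print(actions_before_accepting(example))
# ['choose Customer use', 'accept the EFS terms']
```

The stop conditions come first, so the sketch never suggests accepting terms when one of them applies.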

If you haven’t already, accept the current terms on the portal’s **Enterprise Frontier Safeguards** card. They cover your own use of EFS and your customers’ use. Any other terms card covers separate terms. Follow the EFS card’s setup steps until they send you to the Claude Console.

## 2. Check your access

In the Claude Console, select the organization that carries your customers’ traffic. On the [Programs](https://platform.claude.com/settings/programs) page, look for a **Configure** button on **Enterprise Frontier Safeguards**. The button means that the organization has access to EFS. If it’s missing, reload the page after a few minutes.

[Customer-managed keys](https://platform.claude.com/docs/en/manage-claude/enterprise-frontier-safeguards/customer-managed-keys) are optional, and access to them can take a day longer. To use your key or a customer’s, select **Organization** on the [Data retention](https://platform.claude.com/data-controls/retention) page. Wait for **Encryption keys** to appear there before you register the key or create the workspace.

Before you continue, check these cases:

| Case | What to do |
| ----- | ----- |
| **Configure** is still missing. | Check the [cases that need another step](https://platform.claude.com/docs/en/manage-claude/enterprise-frontier-safeguards/setup-console#accept-the-terms-steps). |
| The organization has or once had EFS only for your own use. | Have your Anthropic account team confirm that you can offer EFS to your customers.<br />Without an account team, contact the [Anthropic sales team](https://claude.com/contact-sales). |
| You want to use a key, and **Encryption keys** is still missing after a day. | Ask your account team or [contact support](https://support.claude.com/en/articles/9015913-how-to-get-support). |
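
The access checks in this step can be sketched as a small checklist. This is a minimal sketch, assuming you read each value off the Console pages yourself. The function and its parameters are hypothetical, and treating “a day” as 24 hours is an assumption.

```python
KEY_ACCESS_WAIT_HOURS = 24  # Assumption: "a day" read as 24 hours.


def access_blockers(
    *,
    configure_visible: bool,
    had_own_use_only_efs: bool,
    wants_key: bool,
    encryption_keys_visible: bool,
    hours_waited: float,
) -> list[str]:
    """Hypothetical helper: list what to resolve before step 3."""
    blockers = []
    if not configure_visible:
        blockers.append("reload, then check the cases that need another step")
    if had_own_use_only_efs:
        blockers.append("have your account team confirm you can offer EFS")
    # Keys are optional, so a missing section matters only if you use one.
    if wants_key and not encryption_keys_visible:
        if hours_waited < KEY_ACCESS_WAIT_HOURS:
            blockers.append("wait for Encryption keys to appear")
        else:
            blockers.append("ask your account team or contact support")
    return blockers


print(
    access_blockers(
        configure_visible=True,
        had_own_use_only_efs=False,
        wants_key=True,
        encryption_keys_visible=False,
        hours_waited=3,
    )
)
# ['wait for Encryption keys to appear']
```

An empty list means that none of the cases in the table apply.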

## 3. Connect your bucket

Skip steps 3 and 4 if all your customers [hold their own key and bucket](https://platform.claude.com/docs/en/manage-claude/enterprise-frontier-safeguards/platforms-customer-bucket).

Use a bucket that can receive [Transcripts and Safety Cases](https://platform.claude.com/docs/en/manage-claude/enterprise-frontier-safeguards/external-storage?cloud=claude#case-and-transcript-bucket). Transcripts are readable copies of prompts and responses. Without such a bucket, you get no Safety Cases for requests that carry a user profile ID.

<Where method="console" label="Claude Console">

At the top of the Console’s [Data retention](https://platform.claude.com/data-controls/retention) page, select **Organization**. Then, with your cloud team, follow **Connect storage** under **Storage destinations**. [Set up customer-owned storage](https://platform.claude.com/docs/en/manage-claude/enterprise-frontier-safeguards/external-storage?cloud=claude) covers the part in your cloud account. If you use a key, [create and register your customer-managed key](https://platform.claude.com/docs/en/manage-claude/enterprise-frontier-safeguards/customer-managed-keys).

</Where>

<Where method="api" label="Admin API">

[Set up customer-owned storage](https://platform.claude.com/docs/en/manage-claude/enterprise-frontier-safeguards/external-storage?cloud=claude) covers the part in your cloud account. In the Admin API steps, use these settings:

* **[Register the bucket](https://platform.claude.com/docs/en/manage-claude/enterprise-frontier-safeguards/external-storage?cloud=claude\&method=api#api-register):** Send no user profile ID.
* **[Create and validate your key](https://platform.claude.com/docs/en/manage-claude/cmek-admin-api#create-validate-attach):** If you use a key, create and validate it, then stop before the attach step.
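
If you script your setup, the Admin API work in this step can be sketched as an ordered task list. This minimal sketch makes no requests. The function name, its parameters, and the task labels are hypothetical, so take the real calls from the linked Admin API steps.

```python
def step_3_tasks(
    *, all_customers_hold_key_and_bucket: bool, uses_key: bool
) -> list[str]:
    """Hypothetical planner: task labels only, not Admin API operation names."""
    # Customers who hold their own key and bucket make steps 3 and 4 unnecessary.
    if all_customers_hold_key_and_bucket:
        return []

    tasks = ["register the bucket with no user profile ID"]
    if uses_key:
        # No attach task here: step 4 sets the key when it creates the workspace.
        tasks += ["create the key", "validate the key"]
    return tasks


for task in step_3_tasks(all_customers_hold_key_and_bucket=False, uses_key=True):
    print(task)
```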

</Where>

## 4. Create the workspace that has EFS on

Turning on EFS for a new or existing workspace turns off Anthropic Human Review, an Anthropic team’s review of what safety monitoring finds. It also has these effects:

| Area | Effect |
| ----- | ----- |
| Batches | The workspace refuses new batches [if your organization has Legacy ZDR](https://platform.claude.com/docs/en/manage-claude/enterprise-frontier-safeguards/human-review-and-access-transparency#turn-off-anthropic-human-review).<br />Otherwise, Anthropic [stores batch prompts and responses outside your bucket](https://platform.claude.com/docs/en/manage-claude/enterprise-frontier-safeguards/faq#data-and-retention). |
| Agents | The workspace [refuses some features](https://platform.claude.com/docs/en/manage-claude/enterprise-frontier-safeguards/human-review-and-access-transparency#turn-off-anthropic-human-review), such as new Claude Managed Agents sessions. Existing sessions stop accepting new messages. |
| Access Transparency | [Access Transparency turns on](https://platform.claude.com/docs/en/manage-claude/enterprise-frontier-safeguards/platforms-workspace-rules#when-it-turns-on) permanently for the workspace.<br />It records when Anthropic personnel access [covered data](https://platform.claude.com/docs/en/manage-claude/access-transparency#what-access-transparency-covers). It might record nothing for up to 2 hours after it turns on. |
| Claude Code data sharing | Turning off Human Review ends Claude Code data sharing in the [Development Partner Program](https://code.claude.com/docs/en/data-usage#development-partner-program) for your whole organization. |
| Bucket and key | After you attach your bucket, no other Anthropic organization can use it for customer-owned storage.<br />Attaching a customer-managed key is permanent. |
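
Some rows in the table apply only to certain setups. The following minimal sketch filters them to the effects that a given workspace would see and works out when the Access Transparency recording gap should end. The functions and parameters are hypothetical, and the timestamp is a made-up example.

```python
from datetime import datetime, timedelta, timezone

RECORDING_GAP = timedelta(hours=2)  # Upper bound from the table.


def effects_to_review(
    *,
    legacy_zdr: bool,
    uses_batches: bool,
    uses_managed_agents: bool,
    shares_claude_code_data: bool,
    attaches_key: bool,
) -> list[str]:
    """Hypothetical helper: list the effects that apply to one workspace."""
    # These two apply to every workspace created in this step.
    effects = [
        "Access Transparency turns on permanently",
        "no other organization can use the bucket for customer-owned storage",
    ]
    if uses_batches:
        effects.append(
            "new batches are refused"
            if legacy_zdr
            else "batch prompts and responses are stored outside your bucket"
        )
    if uses_managed_agents:
        effects.append("new agent sessions are refused; existing ones stop taking messages")
    if shares_claude_code_data:
        effects.append("Claude Code data sharing ends for the whole organization")
    if attaches_key:
        effects.append("the key attachment is permanent")
    return effects


def recording_gap_ends(turned_on_at: datetime) -> datetime:
    """Return the end of the window in which nothing might be recorded."""
    return turned_on_at + RECORDING_GAP


turned_on = datetime(2025, 1, 1, 9, 0, tzinfo=timezone.utc)  # Hypothetical time.
print(recording_gap_ends(turned_on).isoformat())
# 2025-01-01T11:00:00+00:00
```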

### Create the workspace

<Warning>
  EFS is not a [HIPAA-eligible service](https://platform.claude.com/docs/en/manage-claude/api-and-data-retention#hipaa-readiness) and is not covered under your Business Associate Agreement (BAA). Do not send protected health information (PHI) to a workspace that uses EFS.
</Warning>

This rule also applies to PHI that you send on behalf of your customers. [Plan your setup](https://platform.claude.com/docs/en/manage-claude/enterprise-frontier-safeguards/setup-console#plan-your-setup) explains where to run workloads with PHI.

To use a workspace that already exists, follow [Existing workspaces and Legacy ZDR](https://platform.claude.com/docs/en/manage-claude/enterprise-frontier-safeguards/platforms-workspace-rules#existing-workspaces) instead. If that workspace carries traffic, Access Transparency might not cover some requests for as long as they’re kept.

<Where method="console" label="Claude Console">

Follow **Create workspace** on the [Workspaces](https://platform.claude.com/settings/workspaces) page. Select **Enterprise Frontier Safeguards**, your bucket for [both storage settings](https://platform.claude.com/docs/en/manage-claude/enterprise-frontier-safeguards/customer-owned-storage#the-two-storage-settings), and your key if you use one.

If the page asks a question about your end users, answer it with the test in [Promptable and non-promptable offerings](https://platform.claude.com/docs/en/manage-claude/user-profiles/promptable-offerings#classify-an-offering). If you answer **No**, pick a [user profile for your whole application](https://platform.claude.com/docs/en/manage-claude/enterprise-frontier-safeguards/platforms-whole-application) or let setup create one. This sends your answer to Anthropic.

</Where>

<Where method="api" label="Admin API">

The Claude Console can request approval of a [user profile for your whole application](https://platform.claude.com/docs/en/manage-claude/enterprise-frontier-safeguards/platforms-whole-application). If you need that approval, [create the workspace in the Console](https://platform.claude.com/docs/en/manage-claude/enterprise-frontier-safeguards/platforms-set-up#console-workspace).

Otherwise, [create the workspace with the Admin API](https://platform.claude.com/docs/en/manage-claude/enterprise-frontier-safeguards/external-storage?cloud=claude\&method=api#api-create-workspace-attached) and set both `safeguards_storage` and `transcripts_storage` to your bucket. If you use a key, also set `external_key_id`. Some languages name these fields differently:

| Field | Java | PHP | C#, Go |
| ----- | ----- | ----- | ----- |
| `safeguards_storage` | `safeguardsStorage` | `safeguardsStorage` | `SafeguardsStorage` |
| `transcripts_storage` | `transcriptsStorage` | `transcriptsStorage` | `TranscriptsStorage` |
| `external_key_id` | `externalKeyId` | `externalKeyID` | `ExternalKeyID` |

If the request returns `baa_confirmation_required`, [create the workspace in the Claude Console](https://platform.claude.com/docs/en/manage-claude/enterprise-frontier-safeguards/platforms-set-up#console-workspace) instead.

If the two storage fields name different buckets, Transcripts and Safety Cases might not arrive, so [use the same bucket](https://platform.claude.com/docs/en/manage-claude/enterprise-frontier-safeguards/external-storage?cloud=claude\&method=api#api-attach-transcripts).
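
One way to keep the two storage fields in sync is to fill both from a single value. This minimal sketch builds only the storage and key fields named on this page and doesn’t send a request. The bucket value passes through unchanged. The helper names are hypothetical, and the full request might need other fields from the linked Admin API steps.

```python
from typing import Any, Optional


def storage_fields(bucket: Any, external_key_id: Optional[str] = None) -> dict:
    """Hypothetical helper: build the storage and key part of the request body."""
    # One value feeds both fields, so they can't name different buckets.
    fields = {"safeguards_storage": bucket, "transcripts_storage": bucket}
    if external_key_id is not None:
        fields["external_key_id"] = external_key_id  # Attaching a key is permanent.
    return fields


def needs_console(error_code: Optional[str]) -> bool:
    """Return True if the workspace must be created in the Claude Console."""
    # Assumption: the caller has already extracted the code from the response.
    return error_code == "baa_confirmation_required"
```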

</Where>

## 5. Optional: Create a workspace for customers without EFS

Before you serve a customer who [isn’t eligible for EFS](https://platform.claude.com/docs/en/manage-claude/enterprise-frontier-safeguards/platforms#confirm-eligibility), create a separate workspace with EFS off and [Human Review](https://platform.claude.com/docs/en/manage-claude/enterprise-frontier-safeguards/human-review-and-access-transparency) on. In that workspace, models that [require 30-day data retention](https://platform.claude.com/docs/en/manage-claude/api-and-data-retention#model-specific-data-retention-requirements) need the **Anthropic managed** card, the Console’s option for storage that Anthropic runs.
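
With two workspaces, your application has to pick one for each request. The following is a minimal routing sketch, assuming you track eligibility and PHI in your own records. The workspace labels, `Customer`, and `pick_workspace` are hypothetical. The sketch refuses all PHI instead of guessing a destination, because PHI workloads need their own plan.

```python
from dataclasses import dataclass

# Hypothetical labels for your own routing table, not real workspace IDs.
EFS_WORKSPACE = "customers-efs-on"
HUMAN_REVIEW_WORKSPACE = "customers-efs-off"


@dataclass
class Customer:
    """Hypothetical record from your own systems."""

    name: str
    efs_eligible: bool


def pick_workspace(customer: Customer, contains_phi: bool) -> str:
    """Choose the workspace that should carry one request."""
    # PHI must never reach a workspace that uses EFS. This sketch rejects it
    # for every customer and leaves the destination to your PHI setup.
    if contains_phi:
        raise ValueError(f"route PHI for {customer.name} through your PHI setup")
    return EFS_WORKSPACE if customer.efs_eligible else HUMAN_REVIEW_WORKSPACE


print(pick_workspace(Customer("example-co", efs_eligible=False), contains_phi=False))
# customers-efs-off
```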

## Verify

In the workspace’s side panel on the [Workspaces](https://platform.claude.com/settings/workspaces) page, check that **Case review by** reads **My organization** or **My organization (approved user profiles only)**.

Before you send real traffic, [confirm that the bucket change took effect](https://platform.claude.com/docs/en/manage-claude/enterprise-frontier-safeguards/external-storage?cloud=claude#how-long-changes-take). Until then, Sealed Safety Data might go to Anthropic-managed storage.

Send [test requests](https://platform.claude.com/docs/en/manage-claude/enterprise-frontier-safeguards/platforms-onboard#test-your-setup) only after Anthropic approves your first user profile. To get that approval, [onboard your first customer](https://platform.claude.com/docs/en/manage-claude/enterprise-frontier-safeguards/platforms-onboard) or [use one user profile for your whole application](https://platform.claude.com/docs/en/manage-claude/enterprise-frontier-safeguards/platforms-whole-application).
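
The three checks in this section can be sketched as one gate. This minimal sketch assumes that you read the **Case review by** value from the side panel and confirm the other two conditions by hand. The function and its parameters are hypothetical.

```python
# The two values that the side panel should show for an EFS workspace.
EXPECTED_REVIEWERS = {
    "My organization",
    "My organization (approved user profiles only)",
}


def open_checks(
    *, case_review_by: str, bucket_change_applied: bool, first_profile_approved: bool
) -> list[str]:
    """Hypothetical helper: list the verification checks that still fail."""
    failing = []
    if case_review_by not in EXPECTED_REVIEWERS:
        failing.append("Case review by shows an unexpected value")
    if not bucket_change_applied:
        # Sealed Safety Data might still go to Anthropic-managed storage.
        failing.append("hold real traffic until the bucket change takes effect")
    if not first_profile_approved:
        failing.append("hold test requests until a user profile is approved")
    return failing


print(
    open_checks(
        case_review_by="My organization",
        bucket_change_applied=True,
        first_profile_approved=False,
    )
)
# ['hold test requests until a user profile is approved']
```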

## More on EFS for your customers

<CardGroup cols={2}>
  <Card title="Offer EFS to your customers" icon="shield" href="https://platform.claude.com/docs/en/manage-claude/enterprise-frontier-safeguards/platforms">
    How it works, and which path fits.
  </Card>

  <Card title="Troubleshooting" icon="wrench" href="https://platform.claude.com/docs/en/manage-claude/enterprise-frontier-safeguards/platforms-troubleshooting">
    Refused changes, missing controls, and error codes.
  </Card>
</CardGroup>

## Reference

<CardGroup cols={2}>
  <Card title="Workspace and platform rules" icon="sitemap" href="https://platform.claude.com/docs/en/manage-claude/enterprise-frontier-safeguards/platforms-workspace-rules">
    Credentials, Access Transparency, and other platforms.
  </Card>

  <Card title="Status fields and events" icon="book" href="https://platform.claude.com/docs/en/manage-claude/enterprise-frontier-safeguards/platforms-status-fields-and-events">
    Status values, features, and the change event.
  </Card>
</CardGroup>