---
title: Troubleshoot Enterprise Frontier Safeguards for your customers
url: https://platform.claude.com/docs/en/manage-claude/enterprise-frontier-safeguards/platforms-troubleshooting
description: Fix refused changes, missing controls, unapproved user profiles, and errors with a customer's bucket or key.
---

These fixes apply when you [offer Enterprise Frontier Safeguards (EFS) to your customers](https://platform.claude.com/docs/en/manage-claude/enterprise-frontier-safeguards/platforms). First, make sure that you use the latest version of the [client SDK](https://platform.claude.com/docs/en/cli-sdks-libraries/overview) or the [`ant` CLI](https://platform.claude.com/docs/en/cli-sdks-libraries/cli/quickstart). The samples that download the eligibility list and mark customers require the latest version.

## Anthropic refuses a change to a workspace

| What Anthropic refused | Fix |
| ----- | ----- |
| Turning on EFS or turning off [Anthropic Human Review](https://platform.claude.com/docs/en/manage-claude/enterprise-frontier-safeguards/human-review-and-access-transparency#turn-off-anthropic-human-review) while the Compliance API is off | [Turn on the Compliance API](https://platform.claude.com/docs/en/manage-claude/compliance-api-access#set-up-the-compliance-api). |
| Turning on EFS or turning off Human Review on the Default Workspace | Use a workspace other than the Default Workspace. |
| Attaching a bucket or key while Human Review is still on | With the Admin API, attach the bucket and turn off Human Review in one request that [sets both storage fields](https://platform.claude.com/docs/en/manage-claude/enterprise-frontier-safeguards/external-storage?cloud=claude&method=api#api-attach-transcripts). |
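
If you automate workspace changes, you can check for these three refusals before you send the request. The following is a minimal sketch. `WorkspaceChange`, its fields, and `refusal_fixes` are hypothetical names, not Admin API fields, and you fill them in from your own records.

```python
from dataclasses import dataclass


@dataclass
class WorkspaceChange:
    """Hypothetical summary of a planned change (not Admin API field names)."""

    compliance_api_on: bool
    is_default_workspace: bool
    human_review_on: bool  # The current setting, before the change.
    turn_on_efs: bool = False
    turn_off_human_review: bool = False
    attach_bucket_or_key: bool = False


def refusal_fixes(change: WorkspaceChange) -> list[str]:
    """Return one fix for each refusal in the table that the change would hit."""
    fixes = []
    # The first two rows apply to either of these changes.
    restricted = change.turn_on_efs or change.turn_off_human_review
    if restricted and not change.compliance_api_on:
        fixes.append("turn on the Compliance API")
    if restricted and change.is_default_workspace:
        fixes.append("use a workspace other than the Default Workspace")
    # Attaching is refused unless Human Review is already off or goes off now.
    review_stays_on = change.human_review_on and not change.turn_off_human_review
    if change.attach_bucket_or_key and review_stays_on:
        fixes.append("attach and turn off Human Review in one request")
    return fixes
```

An empty list means only that none of these three refusals applies. It doesn’t guarantee that Anthropic accepts the change.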

## You can’t download the eligibility list or mark a customer

If your customers [apply to Anthropic directly](https://platform.claude.com/docs/en/manage-claude/enterprise-frontier-safeguards/platforms-eligibility-rules#customers-who-apply), you don’t get the eligibility list and you don’t mark customers. In that case, a 404 error on the request for the newest list version and a 403 error on a request that marks a customer are expected and need no fix.

| What you see | Fix |
| ----- | ----- |
| A 404 error on the request for the newest list version, or an empty `data` list | Check that the credential isn’t from your [internal organization](https://platform.claude.com/docs/en/manage-claude/enterprise-frontier-safeguards/platforms-internal-organization). Then check that your organization is approved to offer EFS and has [accepted the EFS terms](https://platform.claude.com/docs/en/manage-claude/enterprise-frontier-safeguards/platforms-set-up#sign-the-terms). The download needs both the approval and the accepted terms.<br />If the error remains or the list is empty, ask your Anthropic account team. |
| A 403 error on a request that marks a customer | Ask your account team. |
| You can’t use the API | Ask your account team for the list and each new version.<br />They send each version as a CSV file, along with that version’s ID. |
| A 400, 429, or 503 error on either request, or a 404 error when you download the list’s file | Follow [Download the list with the API](https://platform.claude.com/docs/en/manage-claude/user-profiles/check-eligibility#download-with-the-api) or [Mark each eligible end customer](https://platform.claude.com/docs/en/manage-claude/user-profiles/check-eligibility#mark-each-eligible-end-customer). |
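
The same status code calls for a different fix depending on the request, so it can help to route errors by both. This sketch encodes the rules in this section. The request labels (`"newest_version"`, `"list_file"`, `"mark"`) and the function name are hypothetical and don’t correspond to API endpoints.

```python
from typing import Optional


def eligibility_fix(
    request: str,  # Hypothetical label: "newest_version", "list_file", or "mark".
    status: int,
    *,
    customers_apply_directly: bool = False,
    data_is_empty: bool = False,
) -> Optional[str]:
    """Map a request and its HTTP status to a fix, or None if no row matches."""
    key = (request, status)
    # These two errors are expected when customers apply to Anthropic directly.
    if customers_apply_directly and key in {("newest_version", 404), ("mark", 403)}:
        return "expected, no fix needed"
    if request == "newest_version" and (status == 404 or data_is_empty):
        return "check credential, approval, and terms"
    if key == ("mark", 403):
        return "ask your account team"
    # 400, 429, and 503 apply to either request; 404 applies to the file download.
    if request in {"newest_version", "mark"} and status in {400, 429, 503}:
        return "follow the API guide for this request"
    if key == ("list_file", 404):
        return "follow the API guide for this request"
    return None
```

The check for direct applicants comes first so that expected errors don’t raise alerts.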

## A control is missing in the Claude Console

| Missing control | Fix |
| ----- | ----- |
| **Add user profile** | [Create the user profile with the API](https://platform.claude.com/docs/en/manage-claude/user-profiles/attribute-requests#create-a-profile-for-each-end-customer). |
| **Configure** on the **Programs** page | [Check your access to EFS](https://platform.claude.com/docs/en/manage-claude/enterprise-frontier-safeguards/platforms-set-up#anthropic-setup). |
| **EFS eligible** | Check that you have the Organization Admin role and that your organization [accepted the EFS terms](https://platform.claude.com/docs/en/manage-claude/enterprise-frontier-safeguards/platforms-set-up#sign-the-terms).<br />If both are true, ask your account team. |
| **Encryption keys** | Check that you have the Organization Admin role and that **Organization** is selected on the **Data retention** page.<br />If the control is still missing a day after you got [access to EFS](https://platform.claude.com/docs/en/manage-claude/enterprise-frontier-safeguards/platforms-set-up#anthropic-setup), ask your account team or [contact support](https://support.claude.com/en/articles/9015913-how-to-get-support). |
| **Eligibility list version** | The Console can’t record a list match.<br />For a customer you found on the list, [mark the customer with the API](https://platform.claude.com/docs/en/manage-claude/enterprise-frontier-safeguards/platforms-onboard#mark-eligible). |
| The version you matched against, under **Eligibility list version** | First, match the customer against the [newest eligibility list](https://platform.claude.com/docs/en/manage-claude/enterprise-frontier-safeguards/platforms-manage-customers#check-for-new-versions). |
| A download for the eligibility list | The Console has none.<br />[Download the list with the API](https://platform.claude.com/docs/en/manage-claude/user-profiles/check-eligibility#download-with-the-api). |
| **Use this workspace exclusively for one of your customers** | Create the customer’s user profile first, because the checkbox needs at least one.<br />If it’s still missing, ask your account team. |

## A customer has no status

The customer’s [EFS status](https://platform.claude.com/docs/en/manage-claude/enterprise-frontier-safeguards/platforms-status-fields-and-events#programs-field), `programs.efs` (csharp, go: `Programs.Efs`), is `null` (python, rust: `None`; ruby: `nil`; java: `Optional.empty()`) if your organization isn’t set up for programs or the customer isn’t marked as eligible. That empty value doesn’t tell you whether Anthropic declined the user profile. For a marked user profile, a decline normally reads `rejected`.

A customer who [applies to Anthropic directly](https://platform.claude.com/docs/en/manage-claude/enterprise-frontier-safeguards/platforms-eligibility-rules#customers-who-apply) has no mark, so only the first of the following steps applies. Until Anthropic approves them, their status can be empty. If the status is still empty after that step, ask the customer where their application stands.

If you expected a status, these steps find the cause:

<Steps>
  <Step title="Read the status again">
    Retrieve the individual user profile without any beta whose name starts with `user-profiles-`, because some of those betas leave out `programs` (csharp, go: `Programs`).
  </Step>

  <Step title="Look for the mark">
    Retrieve the user profile again with the `platform-efs-attestation-2026-11-05` beta and read `policy_attestations` (java, php: `policyAttestations`; csharp, go: `PolicyAttestations`). Without that beta, the field might be empty, so the response can’t confirm a mark. A mark made in the Console might have the type `unspecified`, and it still counts.
  </Step>

  <Step title="Mark the customer if needed">
    If the customer has no mark and you found them eligible, follow [Create and mark the user profile](https://platform.claude.com/docs/en/manage-claude/enterprise-frontier-safeguards/platforms-onboard#mark-eligible). Don’t mark a [user profile for your whole application](https://platform.claude.com/docs/en/manage-claude/enterprise-frontier-safeguards/platforms-whole-application).
  </Step>

  <Step title="Ask your account team">
    If `programs.efs` (csharp, go: `Programs.Efs`) is still `null` (python, rust: `None`; ruby: `nil`; java: `Optional.empty()`) for a marked customer, ask your account team.
  </Step>
</Steps>
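
The steps above can be sketched as two small helpers: one picks the betas for each retrieval, and one picks the next action from the two responses. The function names are hypothetical. The sketch assumes that you already parsed each response into a dictionary and that the second retrieval keeps the filtered betas from the first. It looks for the mark under the `efs_edc_20261119` key in `policy_attestations`.

```python
ATTESTATION_BETA = "platform-efs-attestation-2026-11-05"


def betas_for_reads(betas: list[str]) -> tuple[list[str], list[str]]:
    """Return the betas for the status read and for the mark read."""
    # Some user-profiles-* betas leave out `programs`, so drop all of them.
    status_betas = [b for b in betas if not b.startswith("user-profiles-")]
    # Assumption: the mark read uses the same betas plus the attestation beta.
    mark_betas = [b for b in status_betas if b != ATTESTATION_BETA]
    mark_betas.append(ATTESTATION_BETA)
    return status_betas, mark_betas


def next_step(
    status_read: dict,
    mark_read: dict,
    *,
    applied_directly: bool,
    found_eligible: bool,
    whole_application: bool = False,
) -> str:
    """Pick the next action for a customer whose status looked empty."""
    if (status_read.get("programs") or {}).get("efs") is not None:
        return "status found"
    if applied_directly:
        # Direct applicants have no mark, so the remaining steps don't apply.
        return "ask the customer about their application"
    # A mark of type "unspecified" still counts.
    if (mark_read.get("policy_attestations") or {}).get("efs_edc_20261119") is not None:
        return "ask your account team"
    if found_eligible and not whole_application:
        return "mark the customer"
    return "leave the user profile unmarked"
```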

## A customer’s feature stays `inactive`

A [feature that a customer’s approval covers](https://platform.claude.com/docs/en/manage-claude/enterprise-frontier-safeguards/platforms-status-fields-and-events#programs-field), such as `storage`, can stay `inactive`. Check whether you marked the customer while your organization had only the zero data retention (ZDR) terms. A mark made at that time leaves `storage` set to `inactive`, and the status can stay `pending`.

To move that customer to EFS, follow these steps:

1. Finish [setting up your organization](https://platform.claude.com/docs/en/manage-claude/enterprise-frontier-safeguards/platforms-set-up), including the EFS terms.
2. Have your account team confirm that you can mark this customer for EFS. Wait for the answer, because the next steps end the customer’s ZDR.
3. Move the customer’s ZDR requests to [30-day retention](https://platform.claude.com/docs/en/manage-claude/user-profiles/check-eligibility#separate-eligible-traffic) or pause them.
4. [Remove the mark](https://platform.claude.com/docs/en/manage-claude/user-profiles/check-eligibility#remove-a-mark).
5. [Mark the customer again](https://platform.claude.com/docs/en/manage-claude/enterprise-frontier-safeguards/platforms-onboard#mark-eligible).
6. [Check their status](https://platform.claude.com/docs/en/manage-claude/enterprise-frontier-safeguards/platforms-onboard#check-status). Wait for Anthropic to approve the user profile before you move their requests to a workspace with EFS on.

For any other cause, ask your account team. If you don’t have one, contact the [Anthropic sales team](https://claude.com/contact-sales).
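
The order of the six steps matters, because the steps after the account team’s confirmation end the customer’s ZDR. If you track several customers through the move, a small gate can keep the steps in order. This is a sketch: the step keys and `next_action` are hypothetical names for your own records, not API values.

```python
# Hypothetical record keys, in the order the steps must happen.
STEPS = [
    ("org_set_up", "finish organization setup, including the EFS terms"),
    ("team_confirmed", "wait for the account team to confirm"),
    ("zdr_requests_moved", "move ZDR requests to 30-day retention or pause them"),
    ("mark_removed", "remove the mark"),
    ("marked_again", "mark the customer again"),
    ("approved", "check the status and wait for approval"),
]


def next_action(done: set[str]) -> str:
    """Return the action for the earliest step that isn't done yet."""
    for key, action in STEPS:
        if key not in done:
            return action
    # Every step is done, including Anthropic's approval of the user profile.
    return "move requests to a workspace with EFS on"
```

Because the function returns the earliest unfinished step, it never suggests removing the mark before the confirmation is recorded.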

## A bucket’s activation is refused after you deleted the customer’s user profile

Delete the bucket’s registration, then [register the customer’s bucket again](https://platform.claude.com/docs/en/manage-claude/enterprise-frontier-safeguards/platforms-customer-bucket-set-up#connect-the-bucket) with their current user profile and a new bucket name. Give your customer the new file and commands from **Finish setup**.

## You can’t respond to a Safety Case or read a message

| What you see | Fix |
| ----- | ----- |
| A 403 error when you respond to a [Safety Case](https://platform.claude.com/docs/en/manage-claude/enterprise-frontier-safeguards/flagged-cases) | If your customer reviews that Safety Case from their own bucket, leave the response to them. |
| A 404 error when you [read a message](https://platform.claude.com/docs/en/manage-claude/enterprise-frontier-safeguards/safety-cases-api#read-a-message) | If you hold the bucket, look for the [message’s Transcript](https://platform.claude.com/docs/en/manage-claude/enterprise-frontier-safeguards/safety-case-files#transcript) there.<br />If your customer holds it, they review it. |

Retrying doesn’t fix the 404 error in two cases:

* An access token can’t read a message in the organization that carries your customers’ traffic.
* No key or access token can read a message from a workspace that is or was linked to a user profile.
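
If your code retries failed reads, you can exclude these two cases and go to the bucket instead. In this sketch, the function names, parameters, and the `"access_token"` and `"key"` labels are hypothetical, and you supply the values from your own configuration.

```python
def message_404_is_permanent(
    credential: str,  # Hypothetical label: "access_token" or "key".
    *,
    customer_traffic_org: bool,
    workspace_ever_linked: bool,
) -> bool:
    """Return True for the two cases where retrying can't fix the 404."""
    # A current or past link to a user profile blocks every credential type.
    if workspace_ever_linked:
        return True
    # Access tokens can't read messages in the customer-traffic organization.
    return credential == "access_token" and customer_traffic_org


def where_to_review(you_hold_bucket: bool) -> str:
    """Say who reviews the message after a 404, based on who holds the bucket."""
    if you_hold_bucket:
        return "look for the Transcript in your bucket"
    return "your customer reviews it"
```

A `False` result means only that neither case applies. It doesn’t mean that a retry will succeed.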

## Registering a webhook endpoint returns a 403 or 404 error

Check the [organization webhook errors](https://platform.claude.com/docs/en/manage-claude/organization-webhooks#errors). If that section doesn’t explain the error, ask your Anthropic account team.

## Errors

### `storage_not_approved` and other approval errors

In a workspace with EFS on, Anthropic can refuse a request with a 400 error. Its `error.details.error_code` is one of these:

* `storage_not_approved`
* `human_review_exemption_not_approved`
* `access_transparency_not_approved`

Check for these causes. The last two involve the `storage` and `human_review_exemption` features.

| Cause | Fix |
| ----- | ----- |
| No approved user profile ID | Check that the request carries an [approved user profile ID](https://platform.claude.com/docs/en/manage-claude/enterprise-frontier-safeguards/platforms-onboard#check-status). |
| Your own request | Don’t send your own requests through that workspace. |
| An inactive feature | If `storage` or `human_review_exemption` is still `inactive` after a few minutes, follow the [fix for an inactive feature](https://platform.claude.com/docs/en/manage-claude/enterprise-frontier-safeguards/platforms-troubleshooting#feature-stays-inactive). |
| Continued refusals | If refusals continue a few minutes after both features are `active`, ask your account team. |

Don’t rely on these errors to find unapproved user profiles, because some requests from those profiles might not be refused. EFS still applies to those requests, and the workspace’s bucket holds their safety data.

A workspace without EFS can also return `access_transparency_not_approved`. For those requests, follow [Customers without EFS](https://platform.claude.com/docs/en/manage-claude/enterprise-frontier-safeguards/platforms-eligibility-rules#customers-without-efs).
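
To handle these refusals in one place, read `error.details.error_code` from the response body and then work through the causes. The following is a minimal sketch. The function names and parameters are hypothetical, and it assumes that you pass the raw JSON body and supply the feature states yourself.

```python
import json
from typing import Optional

APPROVAL_CODES = frozenset({
    "storage_not_approved",
    "human_review_exemption_not_approved",
    "access_transparency_not_approved",
})


def approval_error_code(status: int, body: str) -> Optional[str]:
    """Return the approval error code from a 400 response, or None."""
    if status != 400:
        return None
    error = json.loads(body).get("error") or {}
    code = (error.get("details") or {}).get("error_code")
    return code if code in APPROVAL_CODES else None


def approval_fix(
    code: str,
    *,
    efs_on: bool,
    own_request: bool,
    profile_approved: bool,
    features: dict[str, str],  # Hypothetical map, such as {"storage": "active"}.
) -> str:
    """Pick the fix for an approval error code."""
    if not efs_on and code == "access_transparency_not_approved":
        return "follow Customers without EFS"
    if own_request:
        return "send your own requests through another workspace"
    if not profile_approved:
        return "send an approved user profile ID"
    names = ("storage", "human_review_exemption")
    if any(features.get(name) == "inactive" for name in names):
        # Allow a few minutes before you treat the feature as stuck.
        return "follow the fix for an inactive feature"
    return "ask your account team if refusals continue"
```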

### `storage_not_ready`

If Messages API requests return this 503 error after a workspace gets a bucket, try again in a minute. Before you send real traffic, [verify the setup](https://platform.claude.com/docs/en/manage-claude/enterprise-frontier-safeguards/platforms-onboard#test-your-setup).
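
One way to handle this error is a bounded retry with a fixed one-minute wait. In this sketch, `send` is a hypothetical function that makes the request and returns the status code and parsed body. The limit of three attempts is an assumption, and so is reading the code from `error.details.error_code`, as for the approval errors.

```python
import time
from typing import Callable


def send_with_storage_retry(
    send: Callable[[], tuple[int, dict]],  # Hypothetical request function.
    attempts: int = 3,  # Assumption: choose a limit that fits your service.
    wait_seconds: float = 60.0,
    sleep: Callable[[float], None] = time.sleep,
) -> tuple[int, dict]:
    """Call send(), retrying only on a 503 with the code storage_not_ready."""
    if attempts < 1:
        raise ValueError("attempts must be at least 1")
    for attempt in range(1, attempts + 1):
        status, body = send()
        # Assumption: the code appears at error.details.error_code.
        details = (body.get("error") or {}).get("details") or {}
        not_ready = status == 503 and details.get("error_code") == "storage_not_ready"
        if not not_ready or attempt == attempts:
            break
        sleep(wait_seconds)
    return status, body
```

Any other response returns right away, and the last response returns when the attempts run out.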

### `grant_required`

You can get this error when you register a customer’s bucket with their user profile ID. Contact your Anthropic account team. Don’t retry without the user profile ID.
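
In automated onboarding, that means stopping on this error with no fallback path. This sketch assumes a hypothetical `register` function that makes the registration request and returns the error code, or `None` on success. The other names are hypothetical too.

```python
from typing import Callable, Optional


class NeedsAccountTeam(Exception):
    """Hypothetical signal that a person must contact the account team."""


def register_customer_bucket(
    register: Callable[[str, str], Optional[str]],  # Hypothetical request function.
    bucket: str,
    user_profile_id: str,
) -> None:
    """Register the bucket once, always with the customer's user profile ID."""
    if not user_profile_id:
        raise ValueError("user_profile_id is required")
    error_code = register(bucket, user_profile_id)
    if error_code == "grant_required":
        # Stop here. Don't send the request again without the user profile ID.
        raise NeedsAccountTeam(f"grant_required for {user_profile_id}")
    if error_code is not None:
        raise RuntimeError(error_code)
```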

### `key_profile_mismatch`

You can get this error when you attach a customer’s key. If the external key’s `user_profile_id` (java: `userProfileId`; php: `userProfileID`; csharp, go: `UserProfileID`) is wrong or missing and no workspace uses the key, you can [delete the external key](https://platform.claude.com/docs/en/api/organization/external_keys/delete) and [add the customer’s key again](https://platform.claude.com/docs/en/manage-claude/enterprise-frontier-safeguards/platforms-customer-bucket-set-up#add-the-key).
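
Both conditions must hold before you delete the key, so it can help to check them together. This sketch assumes that `external_key` is the parsed external key object and that you collected the IDs of the workspaces that use it. The function and parameter names are hypothetical.

```python
def can_replace_key(
    external_key: dict,
    expected_profile_id: str,
    workspaces_using_key: list[str],  # Assumption: you collect these IDs yourself.
) -> bool:
    """Return True if the key can be deleted and added again."""
    # A missing user_profile_id reads as None, which also counts as a mismatch.
    mismatched = external_key.get("user_profile_id") != expected_profile_id
    return mismatched and not workspaces_using_key
```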

## More on EFS for your customers

<CardGroup cols={2}>
  <Card title="Offer EFS to your customers" icon="shield" href="https://platform.claude.com/docs/en/manage-claude/enterprise-frontier-safeguards/platforms">
    How it works, and which path fits.
  </Card>

  <Card title="Set up your organization" icon="settings" href="https://platform.claude.com/docs/en/manage-claude/enterprise-frontier-safeguards/platforms-set-up">
    One-time setup of terms, bucket, and workspaces.
  </Card>
</CardGroup>

## Reference

<CardGroup cols={2}>
  <Card title="Workspace and platform rules" icon="sitemap" href="https://platform.claude.com/docs/en/manage-claude/enterprise-frontier-safeguards/platforms-workspace-rules">
    Credentials, Access Transparency, and other platforms.
  </Card>

  <Card title="Status fields and events" icon="book" href="https://platform.claude.com/docs/en/manage-claude/enterprise-frontier-safeguards/platforms-status-fields-and-events">
    Status values, features, and the change event.
  </Card>
</CardGroup>