---
title: Use a customer's own bucket and key
url: https://platform.claude.com/docs/en/manage-claude/enterprise-frontier-safeguards/platforms-customer-bucket
description: When a customer should hold their own bucket and key for Enterprise Frontier Safeguards, and what their team can read in that bucket.
---

With [Enterprise Frontier Safeguards (EFS)](https://platform.claude.com/docs/en/manage-claude/enterprise-frontier-safeguards/platforms), a customer can hold their own bucket in Amazon S3 or Google Cloud Storage. They can also hold their own key, but the key is optional.

## When to use a customer’s own bucket and key

Use a customer’s own bucket and key when the customer needs to:

* Keep safety data in their own cloud account
* Be able to revoke their key

## How a customer’s own bucket works

You send the customer’s traffic through a workspace that you link only to that customer, and their team reviews their [Safety Cases](https://platform.claude.com/docs/en/manage-claude/enterprise-frontier-safeguards/flagged-cases).

Whoever holds the key can revoke it for the traffic that uses it. A failure of your key or bucket affects every customer whose traffic uses that key or bucket. A failure of a customer’s key or bucket usually affects only that customer.
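
To see how far a failure reaches, you can model which bucket and key each customer’s traffic uses. This is a minimal sketch, not an Anthropic API: the `Route` type, the `affected_customers` function, and the customer, bucket, and key names are all hypothetical.

```python
from dataclasses import dataclass
from typing import Optional


# Assumption: this data model is hypothetical and exists only for illustration.
@dataclass(frozen=True)
class Route:
    customer: str
    bucket: str
    key: Optional[str]  # None when no key is attached


def affected_customers(routes: list, failed_resource: str) -> set:
    """Return the customers whose traffic uses the failed bucket or key."""
    return {
        route.customer
        for route in routes
        if failed_resource in (route.bucket, route.key)
    }


# Two customers share your bucket and key; one customer holds their own.
routes = [
    Route("customer-a", "platform-bucket", "platform-key"),
    Route("customer-b", "platform-bucket", "platform-key"),
    Route("customer-c", "customer-c-bucket", "customer-c-key"),
]

print(sorted(affected_customers(routes, "platform-key")))    # ['customer-a', 'customer-b']
print(sorted(affected_customers(routes, "customer-c-key")))  # ['customer-c']
```

The sketch covers only the usual case, where a customer’s own bucket and key carry that customer’s traffic alone.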

After a workspace uses the bucket, you can’t delete its storage destination. The customer should plan to [keep the bucket](https://platform.claude.com/docs/en/manage-claude/enterprise-frontier-safeguards/external-storage-manage?cloud=claude#change-or-stop-using-your-bucket), any key, and Anthropic’s access to both.
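
One way a customer on Amazon S3 might guard against deleting the bucket by accident is a bucket policy statement that denies `s3:DeleteBucket`. This page doesn’t require that statement, so treat the following as a sketch. The function, the statement ID, the bucket name, and the existing statement are hypothetical placeholders, not the policy that grants Anthropic access.

```python
import copy
import json

# Assumption: this statement ID is hypothetical.
SID = "DenyBucketDeletion"


def deny_bucket_deletion(policy: dict, bucket: str) -> dict:
    """Return a copy of the policy with a statement that denies s3:DeleteBucket."""
    updated = copy.deepcopy(policy)
    statements = updated.get("Statement", [])
    if isinstance(statements, dict):  # A policy can hold one statement without a list
        statements = [statements]
    # Keep every other statement, and drop any earlier copy of this one.
    statements = [s for s in statements if s.get("Sid") != SID]
    statements.append({
        "Sid": SID,
        "Effect": "Deny",
        "Principal": "*",
        "Action": "s3:DeleteBucket",
        "Resource": f"arn:aws:s3:::{bucket}",
    })
    updated["Statement"] = statements
    return updated


# Assumption: a placeholder for the policy that is already on the bucket.
current_policy = {
    "Version": "2012-10-17",
    "Statement": [{
        "Sid": "ExistingAccess",
        "Effect": "Allow",
        "Principal": {"AWS": "arn:aws:iam::111122223333:role/example-role"},
        "Action": "s3:PutObject",
        "Resource": "arn:aws:s3:::example-customer-bucket/*",
    }],
}

new_policy = deny_bucket_deletion(current_policy, "example-customer-bucket")
print(json.dumps(new_policy, indent=2))
```

The sketch merges the statement into the current policy because setting an S3 bucket policy replaces the whole policy, including any statements that grant access. It doesn’t protect the key, and anyone who can edit the policy can remove the statement.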

## What your customer can see

The prompts and instructions that you add to their traffic are encrypted and stored in their bucket as [Sealed Safety Data](https://platform.claude.com/docs/en/manage-claude/enterprise-frontier-safeguards/customer-owned-storage#what-is-stored), which their team can’t read. However, their team can read the bucket’s Transcripts (readable copies of prompts and responses) and Safety Cases, which show part of that text.

<Warning>
  A customer who holds the bucket and sends requests might infer text that you add to those requests, even with no Safety Case. That includes your system prompt, tool definitions, and tool results. Keep secrets out of that text.
</Warning>
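
One way to help keep secrets out of that text is to scan what you add before you send a request. The following is a minimal pattern-matching sketch. The function names, the part names (`system_prompt`, `tool_definitions`, `tool_results`), and the patterns are assumptions for illustration, not an EFS feature.

```python
import re

# Assumption: example patterns only; extend them to match your own secrets.
SECRET_PATTERNS = {
    "AWS access key ID": re.compile(r"\bAKIA[0-9A-Z]{16}\b"),
    "private key block": re.compile(r"-----BEGIN [A-Z ]*PRIVATE KEY-----"),
    "bearer token": re.compile(r"\bBearer [A-Za-z0-9._~+/-]{20,}"),
}


def iter_strings(value):
    """Yield every string value nested inside dicts, lists, and tuples."""
    if isinstance(value, str):
        yield value
    elif isinstance(value, dict):
        for item in value.values():
            yield from iter_strings(item)
    elif isinstance(value, (list, tuple)):
        for item in value:
            yield from iter_strings(item)


def find_secrets(added_text: dict) -> list:
    """Return a (part, label) pair for each part that matches a pattern."""
    findings = []
    for part, value in added_text.items():
        strings = list(iter_strings(value))
        for label, pattern in SECRET_PATTERNS.items():
            if any(pattern.search(text) for text in strings):
                findings.append((part, label))
    return findings


# Hypothetical text that you add to a customer's request.
added_text = {
    "system_prompt": "You are a support assistant.",
    "tool_definitions": [{"name": "lookup_order", "description": "Find an order."}],
    "tool_results": [{"content": "key=AKIAIOSFODNN7EXAMPLE"}],
}

print(find_secrets(added_text))  # [('tool_results', 'AWS access key ID')]
```

A scan like this catches only the formats that you list, so an empty result doesn’t prove that the text is free of secrets.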

Three rules apply to Transcripts:

* Their bucket receives Transcripts only for requests that lead to a Safety Case.
* Transcripts show Claude’s responses, tool calls with their results, and user messages, including text that you add to them.
* On Claude Platform, Transcripts leave out your system prompt, tool definitions, MCP server definitions, and output schemas.
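
These rules can be sketched as a filter over one exchange on Claude Platform. The `transcript_view` function and the part names are hypothetical and don’t reflect the actual Transcript format.

```python
from typing import Optional

# Assumption: hypothetical part names, not the fields of a real Transcript.
SHOWN_PARTS = ("user_messages", "responses", "tool_calls", "tool_results")


def transcript_view(exchange: dict, led_to_safety_case: bool) -> Optional[dict]:
    """Return the parts that a Transcript shows, or None if there is no Transcript."""
    if not led_to_safety_case:
        return None  # The bucket receives no Transcript for this request
    # Copy only the shown parts, which leaves out the system prompt,
    # tool definitions, MCP server definitions, and output schemas.
    return {part: exchange[part] for part in SHOWN_PARTS if part in exchange}


exchange = {
    "system_prompt": "Platform instructions",
    "tool_definitions": ["lookup_order"],
    "mcp_server_definitions": ["orders-server"],
    "output_schemas": ["order_summary"],
    "user_messages": ["[Text that you added] Where is my order?"],
    "responses": ["Your order shipped."],
    "tool_calls": ["lookup_order(42)"],
    "tool_results": ["shipped"],
}

print(transcript_view(exchange, led_to_safety_case=False))  # None
print(list(transcript_view(exchange, led_to_safety_case=True)))
# ['user_messages', 'responses', 'tool_calls', 'tool_results']
```

In this sketch, the text that you added to the user message stays readable because the whole message is copied.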

To keep your prompts hidden from a customer, hold the bucket yourself.

<CardGroup cols={1}>
  <Card title="Set up a customer’s own bucket and key" icon="rocket" href="https://platform.claude.com/docs/en/manage-claude/enterprise-frontier-safeguards/platforms-customer-bucket-set-up">
    A workspace linked to your customer, with their bucket and any key attached.
  </Card>
</CardGroup>

## Reference

<CardGroup cols={2}>
  <Card title="Bucket lookup and setup files" icon="file" href="https://platform.claude.com/docs/en/manage-claude/enterprise-frontier-safeguards/platforms-customer-bucket-setup-files">
    Find buckets, reuse a linked workspace, and review the files.
  </Card>

  <Card title="Workspace and platform rules" icon="sitemap" href="https://platform.claude.com/docs/en/manage-claude/enterprise-frontier-safeguards/platforms-workspace-rules">
    Credentials, Access Transparency, and other platforms.
  </Card>
</CardGroup>

## Related topics

<CardGroup cols={2}>
  <Card title="Onboard a customer" icon="check" href="https://platform.claude.com/docs/en/manage-claude/enterprise-frontier-safeguards/platforms-onboard">
    Get a customer’s user profile approved.
  </Card>

  <Card title="Manage customers" icon="sliders" href="https://platform.claude.com/docs/en/manage-claude/enterprise-frontier-safeguards/platforms-manage-customers">
    Approvals, Safety Cases, and failures.
  </Card>
</CardGroup>