---
title: Use one user profile for your whole application
url: https://platform.claude.com/docs/en/manage-claude/enterprise-frontier-safeguards/platforms-whole-application
description: When your path needs no eligibility check, get one user profile approved for your whole application and send its ID on every request.
---

If you answer **No** to the [question about your end users](https://platform.claude.com/docs/en/manage-claude/enterprise-frontier-safeguards/platforms#who-must-be-eligible) and you hold the key and bucket, one user profile covers your whole application for [Enterprise Frontier Safeguards (EFS)](https://platform.claude.com/docs/en/manage-claude/enterprise-frontier-safeguards/platforms). You skip the eligibility check and the [eligibility mark](https://platform.claude.com/docs/en/manage-claude/enterprise-frontier-safeguards/platforms-onboard#mark-eligible). Use the user profile only with that key and bucket.

This path is for Claude Platform. On a [cloud platform](https://platform.claude.com/docs/en/manage-claude/user-profiles/platforms), including Claude Platform on AWS, ask your account team before you create any user profiles. To find where to start on your platform, see [EFS availability](https://platform.claude.com/docs/en/manage-claude/enterprise-frontier-safeguards/platforms#availability).

## 1. Get the user profile approved

If you haven’t yet, [set up your organization](https://platform.claude.com/docs/en/manage-claude/enterprise-frontier-safeguards/platforms-set-up). Use the Claude Console for the workspace step of that setup.

You need one user profile that’s approved for your whole application. If a user profile already has that approval, keep using it, even if setup creates another.

The Claude Console might ask about your end users when you [create the workspace with EFS on](https://platform.claude.com/docs/en/manage-claude/enterprise-frontier-safeguards/platforms-set-up#set-up-key-and-bucket) or when you turn on EFS for the workspace. If your application has no approved user profile, the next step depends on whether the Console asked:

* **The Console asked:** Answering **No** with EFS selected creates or selects the user profile, which is [marked as non-promptable](https://platform.claude.com/docs/en/manage-claude/user-profiles/promptable-offerings). Copy its ID from the Console’s **User profiles** page, and [wait for Anthropic’s approval](https://platform.claude.com/docs/en/manage-claude/enterprise-frontier-safeguards/platforms-onboard#check-status).
* **The Console didn’t ask, or you turned on EFS with the Admin API:** [Create an `application` user profile](https://platform.claude.com/docs/en/manage-claude/user-profiles/attribute-requests#send-the-create-request) and request EFS approval for it.

To request approval or follow up on it, ask your Anthropic account team. If you don’t have one, contact the [Anthropic sales team](https://claude.com/contact-sales).

## 2. Send the user profile ID on every request

Send every request through the workspace that has EFS on, with the user profile ID in the `anthropic-user-profile-id` header. For the API details, see [Add the user profile ID to every request](https://platform.claude.com/docs/en/manage-claude/enterprise-frontier-safeguards/platforms-onboard#name-the-customer).
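
The following minimal sketch shows one way to attach the header to a Messages API request. Only the `anthropic-user-profile-id` header comes from this page. The endpoint and the request body assume the standard Messages API shape, the `anthropic-version` value is the latest API version, and the sketch assumes that an API key from the workspace with EFS on sends the request through that workspace. The `build_request` and `send` helpers are hypothetical, and the linked API details take precedence if they require other headers.

```python
import json
import urllib.request

# Assumption: the standard Messages API endpoint.
MESSAGES_URL = "https://api.anthropic.com/v1/messages"


def build_request(
    api_key: str, user_profile_id: str, model: str, prompt: str
) -> urllib.request.Request:
    """Hypothetical helper: build a request that carries the user profile ID."""
    if not user_profile_id:
        # Fail early so that no request goes out without the ID.
        raise ValueError("user_profile_id is required on every request")

    body = {
        "model": model,
        "max_tokens": 1024,  # Assumption: an illustrative limit.
        "messages": [{"role": "user", "content": prompt}],
    }
    return urllib.request.Request(
        MESSAGES_URL,
        data=json.dumps(body).encode("utf-8"),
        headers={
            # Assumption: this key belongs to the workspace with EFS on.
            "x-api-key": api_key,
            "anthropic-version": "2026-10-21",
            "content-type": "application/json",
            # The one approved user profile for the whole application.
            "anthropic-user-profile-id": user_profile_id,
        },
        method="POST",
    )


def send(request: urllib.request.Request) -> dict:
    """Hypothetical helper: send the request and return the parsed JSON."""
    with urllib.request.urlopen(request) as response:
        return json.load(response)
```

Building every request in one place makes it harder for a code path to leave out the header.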

Every request carries the same user profile ID, so the user profile doesn’t tell your customers apart. Log your own ID for the customer with each message ID so that you can trace a message back to its customer.
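
One possible way to keep that log is a structured line per message, as in this sketch. It assumes that the parsed API response has the message ID in an `id` field. The logger name, the record fields, and the `log_attribution` helper are hypothetical, so adapt them to your own logging setup.

```python
import json
import logging

logging.basicConfig(level=logging.INFO)
logger = logging.getLogger("message_attribution")  # Hypothetical logger name.


def log_attribution(customer_id: str, message: dict) -> dict:
    """Hypothetical helper: record which customer a message belongs to."""
    record = {
        "customer_id": customer_id,  # Your own ID for the customer.
        "message_id": message["id"],  # Assumption: the response has an `id` field.
    }
    # One JSON object per log line keeps the mapping easy to search.
    logger.info(json.dumps(record))
    return record
```

Call the helper right after each response arrives, while the customer’s ID is still in scope.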

## Verify

After the user profile is approved and before you send real traffic, [send test requests](https://platform.claude.com/docs/en/manage-claude/enterprise-frontier-safeguards/platforms-onboard#test-your-setup) and check that new objects appear in your bucket.
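
To script this check, you could list the bucket before the test request and poll until the listing changes. This is a minimal sketch that assumes nothing else writes to the bucket during the test. The `wait_for_new_objects` helper is hypothetical, `list_keys` and `send_test_request` stand in for your storage client and your request code, and the attempt count and delay are illustrative values rather than delivery guarantees.

```python
import time
from typing import Callable, Iterable, Set


def wait_for_new_objects(
    list_keys: Callable[[], Iterable[str]],  # Hypothetical: lists object keys.
    send_test_request: Callable[[], object],  # Hypothetical: sends one request.
    attempts: int = 10,  # Assumption: illustrative value.
    delay_seconds: float = 30.0,  # Assumption: illustrative value.
) -> Set[str]:
    """Return the keys that appear after the test request, or an empty set."""
    before = set(list_keys())  # Snapshot the bucket before the request.
    send_test_request()

    for _ in range(attempts):
        # Assumption: no other process writes to the bucket during the test.
        new_keys = set(list_keys()) - before
        if new_keys:
            return new_keys
        time.sleep(delay_seconds)  # Wait before listing the bucket again.

    return set()  # Nothing new appeared within the polling window.
```

An empty result means only that nothing appeared within the polling window, so check your setup or wait longer before you send real traffic.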

## Reference

<CardGroup cols={2}>
  <Card title="Workspace and platform rules" icon="sitemap" href="https://platform.claude.com/docs/en/manage-claude/enterprise-frontier-safeguards/platforms-workspace-rules">
    Credentials, Access Transparency, and other platforms.
  </Card>

  <Card title="Status fields and events" icon="book" href="https://platform.claude.com/docs/en/manage-claude/enterprise-frontier-safeguards/platforms-status-fields-and-events">
    Status values, features, and the change event.
  </Card>
</CardGroup>
