---
title: Customer-held bucket lookup, linked workspaces, and setup files
url: https://platform.claude.com/docs/en/manage-claude/enterprise-frontier-safeguards/platforms-customer-bucket-setup-files
description: Look up a customer's registered buckets, turn on Enterprise Frontier Safeguards in a workspace already linked to a customer, and review the Amazon S3 setup files.
---

This page lists the bucket lookup, linked workspace rules, and setup files for a [customer-held bucket and key](https://platform.claude.com/docs/en/manage-claude/enterprise-frontier-safeguards/platforms-customer-bucket) with [Enterprise Frontier Safeguards (EFS)](https://platform.claude.com/docs/en/manage-claude/enterprise-frontier-safeguards/platforms).

## A customer’s buckets

To list a customer’s registered buckets, call `GET /v1/organizations/external_storage` with a credential from [Authenticate your requests](https://platform.claude.com/docs/en/manage-claude/enterprise-frontier-safeguards/external-storage?cloud=claude\&method=api#api-authenticate). The Admin API refers to these buckets as External Storage. Filter by up to 10 user profile IDs with `user_profile_ids[]` (python, typescript, ruby: `user_profile_ids`; csharp: `UserProfileIds`; go: `UserProfileIDs`; java: `.addUserProfileId()`; php: `userProfileIDs`; cli: `--user-profile-id`; rust: `.user_profile_ids()`):

<CodeGroup>
  <CodeGroupItem>
    This request sends a Console Admin API key from `$ANTHROPIC_ADMIN_KEY`.

    ```bash cURL
    # --globoff stops curl from reading the brackets as a pattern.
    curl --globoff "https://api.anthropic.com/v1/organizations/external_storage?user_profile_ids[]=uprof_011CZkZCu8hGbp5mYRQgUmz9" \
      -H "x-api-key: $ANTHROPIC_ADMIN_KEY" \
      -H "anthropic-version: 2026-10-21" \
      -H "anthropic-beta: efs-2026-10-01"
    ```
  </CodeGroupItem>

  ```bash CLI
  ant beta:organization:external-storage list \
    --user-profile-id uprof_011CZkZCu8hGbp5mYRQgUmz9
  ```

  ```python Python
  import anthropic

  client = anthropic.Anthropic()

  storages = client.beta.organization.external_storage.list(
      user_profile_ids=["uprof_011CZkZCu8hGbp5mYRQgUmz9"],
  )

  for storage in storages:
      print(storage.id)
  ```

  ```typescript TypeScript
  import Anthropic from "@anthropic-ai/sdk";

  const client = new Anthropic();

  const storages = await client.beta.organization.externalStorage.list({
    user_profile_ids: ["uprof_011CZkZCu8hGbp5mYRQgUmz9"]
  });

  for await (const storage of storages) {
    console.log(storage.id);
  }
  ```

  ```csharp C#
  using System;
  using Anthropic;

  AnthropicClient client = new();

  var page = await client.Beta.Organization.ExternalStorage.List(new()
  {
      UserProfileIds = ["uprof_011CZkZCu8hGbp5mYRQgUmz9"],
  });

  await foreach (var storage in page.Paginate())
  {
      Console.WriteLine(storage.ID);
  }
  ```

  ```go Go
  package main

  import (
  	"context"
  	"fmt"
  	"log"

  	"github.com/anthropics/anthropic-sdk-go/v2"
  )

  func main() {
  	client := anthropic.NewClient()

  	storages := client.Beta.Organization.ExternalStorage.ListAutoPaging(
  		context.Background(),
  		anthropic.BetaOrganizationExternalStorageListParams{
  			UserProfileIDs: []string{"uprof_011CZkZCu8hGbp5mYRQgUmz9"},
  		},
  	)

  	for storages.Next() {
  		fmt.Println(storages.Current().ID)
  	}
  	if err := storages.Err(); err != nil {
  		log.Fatal(err)
  	}
  }
  ```

  ```java Java
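  import com.anthropic.client.AnthropicClient;
  import com.anthropic.client.okhttp.AnthropicOkHttpClient;
  import com.anthropic.models.beta.organization.externalstorage.ExternalStorageListParams;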

  void main() {
      AnthropicClient client = AnthropicOkHttpClient.fromEnv();

      var params = ExternalStorageListParams.builder()
          .addUserProfileId("uprof_011CZkZCu8hGbp5mYRQgUmz9")
          .build();
      var storages = client.beta().organization().externalStorage().list(params);

      for (var storage : storages.autoPager()) {
          IO.println(storage.id());
      }
  }
  ```

  ```php PHP
  <?php

  require_once __DIR__ . '/vendor/autoload.php';

  use Anthropic\Client;

  $client = new Client();

  $storages = $client->beta->organization->externalStorage->list(
      userProfileIDs: ['uprof_011CZkZCu8hGbp5mYRQgUmz9'],
  );

  foreach ($storages->pagingEachItem() as $storage) {
      echo "{$storage->id}\n";
  }
  ```

  ```ruby Ruby
  require "anthropic"

  client = Anthropic::Client.new

  storages = client.beta.organization.external_storage.list(
    user_profile_ids: ["uprof_011CZkZCu8hGbp5mYRQgUmz9"]
  )

  storages.auto_paging_each do |storage|
    puts storage.id
  end
  ```

  ```rust Rust
  // cargo add anthropic --features admin
  let client = Client::from_env()?;

  let params =
      ExternalStorageListParams::new().user_profile_ids(["uprof_011CZkZCu8hGbp5mYRQgUmz9"]);
  let external_storage = client.beta().organization().external_storage();
  let mut storages = external_storage.list(params).auto_pager();

  while let Some(storage) = storages.try_next().await? {
      println!("{}", storage.id);
  }
  ```
</CodeGroup>

An empty entry in the `user_profile_ids[]` filter matches storage that you hold yourself.

## Workspaces already linked to a customer

A [linked workspace](https://platform.claude.com/docs/en/manage-claude/enterprise-frontier-safeguards/platforms-customer-bucket-set-up#link-a-workspace) is tied to one customer’s user profile.

<Warning>
  If the customer uses a key, don’t send any request through the workspace, not even a test request, until the key is attached.
</Warning>

If the workspace is on [Legacy zero data retention (Legacy ZDR)](https://platform.claude.com/docs/en/manage-claude/enterprise-frontier-safeguards/faq#glossary), you can’t turn on EFS for it. [Create a new linked workspace](https://platform.claude.com/docs/en/manage-claude/enterprise-frontier-safeguards/platforms-customer-bucket-set-up#link-a-workspace) for the customer and move their traffic to it.

Otherwise, turn on EFS in the linked workspace with the Admin API. Use a credential that can attach storage, as described in [Authenticate your requests](https://platform.claude.com/docs/en/manage-claude/enterprise-frontier-safeguards/external-storage?cloud=claude\&method=api#api-authenticate):

<Steps>
  <Step title="Check what changes">
    Read [what turning on EFS changes](https://platform.claude.com/docs/en/manage-claude/enterprise-frontier-safeguards/platforms-set-up#set-up-key-and-bucket). If the workspace carries traffic, also read [When and where Access Transparency turns on](https://platform.claude.com/docs/en/manage-claude/enterprise-frontier-safeguards/platforms-workspace-rules#when-it-turns-on).
  </Step>

  <Step title="Attach the bucket">
    In one request, attach the bucket and [turn off Anthropic Human Review](https://platform.claude.com/docs/en/manage-claude/enterprise-frontier-safeguards/human-review-and-access-transparency#turn-off-anthropic-human-review), as [Attach your bucket to a workspace](https://platform.claude.com/docs/en/manage-claude/enterprise-frontier-safeguards/external-storage?cloud=claude\&method=api#api-attach) describes. In that request, set `transcripts_storage` (java, php: `transcriptsStorage`; csharp, go: `TranscriptsStorage`) to the same bucket as `safeguards_storage` (java, php: `safeguardsStorage`; csharp, go: `SafeguardsStorage`). If the request returns `baa_confirmation_required`, [create a new linked workspace in the Claude Console](https://platform.claude.com/docs/en/manage-claude/enterprise-frontier-safeguards/platforms-customer-bucket-set-up?method=console#console-workspace) instead.
  </Step>

  <Step title="Attach any key">
    If the customer uses a key, attach it in that request or a later one, as the last step of [Create, validate, and attach the key](https://platform.claude.com/docs/en/manage-claude/cmek-admin-api#create-validate-attach) shows.
  </Step>
</Steps>
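
If you track many linked workspaces, the rules in this section can be written down as a checklist. The following is a minimal sketch that makes no API calls. `LinkedWorkspace`, its fields, the functions, and the step wording are hypothetical, and it assumes that you already know each workspace’s state.

```python
from dataclasses import dataclass


# Hypothetical record: these are not Admin API fields.
@dataclass(frozen=True)
class LinkedWorkspace:
    legacy_zdr: bool
    carries_traffic: bool
    customer_uses_key: bool
    key_attached: bool = False


def plan_steps(ws):
    """Return the steps to take, in order (hypothetical helper)."""
    if ws.legacy_zdr:
        # EFS can't be turned on for a Legacy ZDR workspace.
        return ["create a new linked workspace", "move the traffic"]
    steps = ["read what turning on EFS changes"]
    if ws.carries_traffic:
        steps.append("read when Access Transparency turns on")
    # One request, with transcripts_storage and safeguards_storage
    # set to the same bucket.
    steps.append("attach the bucket and turn off Anthropic Human Review")
    if ws.customer_uses_key and not ws.key_attached:
        steps.append("attach the key")
    return steps


def waiting_for_key(ws):
    """True while the key rule forbids every request, including tests."""
    return ws.customer_uses_key and not ws.key_attached


ws = LinkedWorkspace(legacy_zdr=False, carries_traffic=False, customer_uses_key=True)
print(plan_steps(ws))
print(waiting_for_key(ws))  # True
```

The sketch doesn’t cover `baa_confirmation_required`, because you only see it after you send the attach request.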

## Amazon S3 setup files

The copies of the seven-role CloudFormation template and Terraform file in this section show each role’s full policy and are for review only. Your customer runs only the file from the [Create in AWS](https://platform.claude.com/docs/en/manage-claude/enterprise-frontier-safeguards/external-storage?cloud=claude#create-in-aws) step of the **Connect storage** dialog box. That step’s commands already include your organization ID and the customer’s user profile ID.

<Warning>
  The copies show `o-xxxxxxxxxx` in place of Anthropic’s AWS organization ID, and a setup made from them fails **Test setup**. Don’t deploy them or copy a trust policy from them, even though both files’ headers say how to deploy.
</Warning>
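
One way to catch a review copy before it’s deployed is to search the file for the placeholder. The following is a minimal sketch with a hypothetical `placeholder_lines` helper and a made-up three-line sample.

```python
PLACEHOLDER_ORG_ID = "o-xxxxxxxxxx"


# Hypothetical helper. The review copies contain the placeholder.
def placeholder_lines(text):
    """Return the 1-based numbers of the lines that contain the placeholder."""
    return [
        number
        for number, line in enumerate(text.splitlines(), start=1)
        if PLACEHOLDER_ORG_ID in line
    ]


# Made-up sample. In practice, read the text of the file you are about to deploy.
sample = "Condition:\n  StringEquals:\n    aws:PrincipalOrgID: o-xxxxxxxxxx\n"
found = placeholder_lines(sample)
print(found)  # [3]
```

An empty result only shows that the placeholder is absent. It doesn’t prove that the file came from the dialog box.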

[Template reference](https://platform.claude.com/docs/en/manage-claude/enterprise-frontier-safeguards/external-storage?cloud=claude#template-reference) names the value you can set in the dialog box’s file.
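
While you review the CloudFormation template, it can help to see how its names fit together. The following is a minimal sketch that mirrors the `printf` command for `RoleDigest` in the template’s header and the two bucket policy statements that refuse roles by name. The function names, organization ID, bucket name, and AWS account ID are hypothetical. It assumes the `aws` partition and approximates IAM’s `ArnLike` operator with `fnmatch`.

```python
import hashlib
from fnmatch import fnmatchcase


def external_id(organization_id, user_profile_id=""):
    """The value that the roles require as sts:ExternalId."""
    base = f"anthropic-efs:{organization_id}"
    return f"{base}:{user_profile_id}" if user_profile_id else base


def role_digest(organization_id, bucket_name, user_profile_id=""):
    """The first 20 hex characters of the SHA-256, as in the printf command."""
    text = f"{external_id(organization_id, user_profile_id)}/{bucket_name}"
    return hashlib.sha256(text.encode("utf-8")).hexdigest()[:20]


def arn_like(arn, pattern):
    # Assumption: fnmatch on each of the six ARN parts stands in for ArnLike.
    parts, wanted = arn.split(":", 5), pattern.split(":", 5)
    return len(parts) == len(wanted) == 6 and all(
        fnmatchcase(part, want) for part, want in zip(parts, wanted)
    )


def refused_by_role_name(arn, account_id, digest):
    # OnlyThisStacksAnthropicRoles: a reserved name that isn't this stack's.
    reserved = arn_like(arn, "arn:aws:iam::*:role/anthropic-efs-*")
    own = arn_like(arn, f"arn:aws:iam::{account_id}:role/anthropic-efs-{digest}-*")
    # NoAnthropicRoleUnderAPath: a reserved name under any path.
    under_path = arn_like(arn, "arn:aws:iam::*:role/*/anthropic-efs-*")
    return (reserved and not own) or under_path


# Hypothetical values, except the user profile ID used earlier on this page.
account_id = "111122223333"
digest = role_digest(
    "00000000-0000-0000-0000-000000000000",
    "example-customer-bucket",
    "uprof_011CZkZCu8hGbp5mYRQgUmz9",
)
ingest_arn = f"arn:aws:iam::{account_id}:role/anthropic-efs-{digest}-ingest"
print(f"anthropic-storage-{digest}")  # The name that the stack must have.
print(refused_by_role_name(ingest_arn, account_id, digest))  # False
```

The digest depends on the organization ID, the user profile ID, and the bucket name, so changing any of them changes the role names that Anthropic looks for. A result of `False` only means that these two statements don’t refuse the role. It doesn’t grant access.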

<Tabs>
  <Tab title="CloudFormation template">
    <File filename="customer-bucket-setup.yaml">
      ```yaml
      # A copy for reading, from Anthropic's documentation. Don't deploy it: o-xxxxxxxxxx stands in for Anthropic's AWS organization ID. Use the file that the Claude Console gives you.
      ---
      # Anthropic storage setup (CloudFormation): one bucket for retained data,
      # transcripts and review files.
      # Documentation:
      # https://platform.claude.com/docs/en/manage-claude/enterprise-frontier-safeguards/external-storage
      #
      # Deploy it as one stack in us-east-1. If the Console shows another region, use
      # that one in the command: a bucket in any region but the one entered in the
      # Console fails "Test setup". Deploy the file as it is. The lines below are one
      # command; join them to run it:
      #   aws cloudformation deploy --stack-name anthropic-storage-<RoleDigest value>
      #     --region us-east-1 --template-file <this file>
      #     --capabilities CAPABILITY_NAMED_IAM
      #     --parameter-overrides OrganizationId=... BucketName=... RoleDigest=...
      # The Console's command is this one with your values filled in, and it may add
      # options. If you have no command from the Console, put the organization id, a
      # new bucket name and the RoleDigest for that bucket in place of "...".
      # Then press "Test setup" in the Console.
      #
      # If another company gave you the OrganizationId, add to the end of the command
      # UserProfileId=<your user profile ID, which that company has>. Before you
      # deploy, give that company your AWS account's ID, the bucket's name and the AWS
      # region. Afterwards, tell it that you have deployed: it, not you, presses
      # "Test setup". Where this file speaks of the Console or sends you to Anthropic,
      # turn to that company.
      # If you deploy this for one of your own customers, add that customer's
      # UserProfileId in the same way. If your copy already has a UserProfileId
      # written in, pass that same value in the command.
      #
      # To get RoleDigest, fill in this bash or zsh command. With a UserProfileId,
      # you must. If you need none, leave out <UserProfileId> and the colon before
      # it. On a Mac with no sha256sum, use shasum -a 256.
      #   printf %s 'anthropic-efs:<OrganizationId>:<UserProfileId>/<BucketName>' |
      #     sha256sum | cut -c1-20
      #
      # "Test setup", and later checks, read the bucket's configuration, try the
      # roles (some tries are meant to be refused), and write, read and delete one
      # small test object under verify/ or safeguards-data/verify/.
      # The check for transcripts writes and deletes one under transcripts/test-setup/.
      #
      # TranscriptsExpiryDays and ReviewExpiryDays have defaults. To set the second,
      # see its Description and add ReviewExpiryDays=<days> to --parameter-overrides.
      # To update the stack, rerun your command with its --parameter-overrides part:
      # a parameter left out keeps its old value, even if this file has another.
      # An error about Fn::Select means that the stack is not named
      # anthropic-storage-<RoleDigest value>. Nothing changed: use the right value in
      # both places. A stack with another name cannot take this file: keep it as it
      # is and contact Anthropic.
      # To correct RoleDigest before "Test setup" has passed, delete the stack and its
      # unused bucket, then deploy again. Later, changing BucketName, OrganizationId
      # or UserProfileId cuts off Anthropic's access to that bucket.
      # To end Anthropic's access, first read "Stop using your bucket" in the
      # documentation, then delete the stack. The bucket, its policy, its lifecycle
      # rules and the key stay. Retained data stays until you delete it.
      #
      # The bucket policy refuses every IAM role whose name starts with
      # anthropic-efs-, except roles in this AWS account with no path whose names
      # start with anthropic-efs-<RoleDigest value>-. If a role of yours needs the
      # bucket, such as the role that deploys this file, keep anthropic-efs- out of
      # its name and path.
      #
      # Do not edit the bucket configuration, the bucket policy, the key's policy, the
      # roles or their policies after deploying, except to set ReviewExpiryDays. Keep
      # the lifecycle rules below as written: a bucket that lacks one of the required
      # rules, or adds an expiry rule, fails "Test setup" or a later check.
      #
      # The role descriptions below name the folders at the top of the bucket; each
      # grant and rule for retained data holds under safeguards-data/ too.
      # Transcripts are under transcripts/. Review files are under review-cases/,
      # review-responses/, review-summaries/ and review-notices/.
      #
      # Every stack has all seven roles, used or not, so that a later choice of what
      # to keep in this bucket needs no update to the stack.
      #
      # When this file was written, Anthropic did not use the statements
      # ListUnfinishedMultipartUploads, ReadInventoryManifests, ListInventoryReports,
      # ReadBucketTags, ReadIntelligentTieringConfiguration and DescribeBucketKey.
      # They are there so that a later use needs no update.
      #
      # To let your own users read transcripts and review files, allow them, in their
      # own IAM policies, s3:GetObject under transcripts/ and the review folders,
      # s3:ListBucket limited to those folders by an s3:prefix condition, and
      # kms:Decrypt on the key. The key also encrypts the files of retained data, so
      # give them no S3 grant on other folders. Nothing in this stack needs to change
      # for that. To read a file's earlier versions, they also need
      # s3:GetObjectVersion and s3:ListBucketVersions, with the same limits. To write
      # responses, they also need s3:PutObject on review-responses/* and
      # kms:GenerateDataKey and kms:Decrypt on the key. Write responses under
      # review-responses/ with the bucket's default encryption: Anthropic cannot read
      # one under another KMS key.
      #
      # Anyone in this AWS account who can create IAM roles, or has wide S3 and KMS
      # rights, can read transcripts, review files and file metadata, delete files and
      # cut off Anthropic's access. Weigh that before you share the account.
      #
      # To record each delete that a role makes, turn on CloudTrail data events for
      # this bucket: an event names the role and its source identity. Lifecycle
      # expiry is not in those events.

      AWSTemplateFormatVersion: "2010-09-09"
      Description: >-
        Customer-managed storage for retained data, transcripts and review files: the
        bucket, its KMS key, and the roles Anthropic assumes to write, read, maintain,
        purge and verify retained data, to write and delete transcripts, to write and
        delete review cases, summaries and notices, and to read cases and your
        responses. No role can write, change or delete your responses.

      Metadata:
        AWS::CloudFormation::Interface:
          ParameterGroups:
            - Label:
                default: Values you are given
              Parameters:
                - OrganizationId
                - UserProfileId
                - RoleDigest
            - Label:
                default: Your choices
              Parameters:
                - BucketName
            - Label:
                default: Values with a default
              Parameters:
                - TranscriptsExpiryDays
                - ReviewExpiryDays

      Parameters:
        OrganizationId:
          Type: String
          Description: >-
            The Anthropic organization id, not your AWS Organizations id, exactly as
            you were given it: 1 to 128 lower-case letters, digits, ".", "_" and "-",
            starting and ending with a letter or digit (a lower-case hyphenated UUID
            is one). The roles require an external id made from this value on every
            assume-role call, so with any other value Anthropic cannot use the roles.
          AllowedPattern: "^[a-z0-9]([a-z0-9._-]{0,126}[a-z0-9])?$"
          ConstraintDescription: >-
            1 to 128 lower-case letters, digits, ".", "_" and "-", starting and
            ending with a letter or digit
        UserProfileId:
          Type: String
          Default: ""
          Description: >-
            Leave this empty unless the bucket is for one customer of a company
            that offers Claude to its own customers. For such a bucket, enter that
            customer's user profile ID, which starts with "uprof_" and which that
            company has, and do not deploy without it. With a value, the roles
            accept only the calls that Anthropic makes for that customer. Left
            empty, they accept the calls that it makes for the whole organization
            that the OrganizationId names, which can include that company's other
            customers. That company registers the bucket and tests the setup:
            before the deploy it needs the AWS account's ID, the bucket's name and
            the AWS region, and afterwards it needs to be told that the deploy is
            done.
          AllowedPattern: "^(uprof_[A-Za-z0-9_]{1,58})?$"
          ConstraintDescription: >-
            empty, or "uprof_" followed by 1 to 58 letters, digits and "_"
        RoleDigest:
          Type: String
          Description: >-
            The 20 characters that make this stack's role names its own. The value
            belongs to one organization id, user profile ID and bucket name. Take it
            from the printf command at the top of this file or, with no user profile
            ID, the Console's. With any other value Anthropic cannot find the roles.
          AllowedPattern: "^[0-9a-f]{20}$"
          ConstraintDescription: 20 characters, each a digit or a lower-case letter from a to f
        BucketName:
          Type: String
          Description: >-
            The name of the bucket this template creates in your
            account: lower-case letters, digits and hyphens, no dots. If you got
            this file from the Claude Console, it is the name you entered there.
            If another company registers the bucket for you, it is the name that
            you gave that company.
          AllowedPattern: "^[a-z0-9][a-z0-9-]{1,61}[a-z0-9]$"
          ConstraintDescription: an S3 bucket name of lower-case letters, digits and hyphens
        TranscriptsExpiryDays:
          Type: String
          Default: "28"
          Description: >-
            The number of days after which a transcript expires. A review summary
            expires after the same number of days, or after ReviewExpiryDays if that
            is shorter. Keep the default unless Anthropic gives you another number.
            An expired file becomes a noncurrent version, which expires 3 days
            later. S3 rounds each step up to the next midnight UTC and removes what
            has expired in the background, so removal can lag.
          AllowedPattern: "^([1-9]|1[0-9]|2[0-8])$"
          ConstraintDescription: a whole number of days from 1 to 28
        ReviewExpiryDays:
          Type: String
          Default: "2555"
          Description: >-
            The number of days after which a review file expires, counted from the
            time it is written or replaced. Review files are cases, summaries,
            notices and your own responses. The default is about 7 years. You can
            set another number, up to 9999. Set it at least 8 days longer than
            the time to respond to a case (ask Anthropic for it): a file expires
            even if its review is not complete. A new number also applies to the
            files already in the bucket, so a lower number can expire older files
            and remove earlier versions.
            Every object whose name starts with review- expires; a summary expires
            after TranscriptsExpiryDays if that is shorter. An expired, replaced or
            deleted file stays as a noncurrent version for the same number of days
            again (at most 3 for a summary), so you can read a case's earlier
            versions. To remove a file at once, delete all its versions.
          AllowedPattern: "^[1-9][0-9]{0,3}$"
          ConstraintDescription: a whole number of days from 1 to 9999

      Conditions:
        HasUserProfileId:
          Fn::Not:
            - Fn::Equals:
                - Ref: UserProfileId
                - ""
        NamedAfterDigest: {"Fn::Equals": [{"Ref": "AWS::StackName"}, {"Fn::Sub": "anthropic-storage-${RoleDigest}"}]}

      Resources:

        # The KMS key that encrypts the bucket.
        RetentionKey:
          Type: AWS::KMS::Key
          DependsOn: StackNameCheck
          DeletionPolicy: RetainExceptOnCreate
          UpdateReplacePolicy: Retain
          Properties:
            Description:
              Fn::Sub: "Encryption key for the bucket ${BucketName}"
            Enabled: true
            EnableKeyRotation: true
            KeySpec: SYMMETRIC_DEFAULT
            KeyUsage: ENCRYPT_DECRYPT
            KeyPolicy:
              Version: "2012-10-17"
              Statement:
                - Sid: AccountRootAdministersTheKey
                  Effect: Allow
                  Principal:
                    AWS: {"Fn::Sub": "arn:${AWS::Partition}:iam::${AWS::AccountId}:root"}
                  Action: "kms:*"
                  Resource: "*"
                - Sid: S3InventoryEncryptsReportsWithTheKey
                  Effect: Allow
                  Principal:
                    Service: s3.amazonaws.com
                  Action: kms:GenerateDataKey
                  Resource: "*"
                  Condition:
                    StringEquals:
                      aws:SourceAccount:
                        Ref: AWS::AccountId
                    ArnLike:
                      aws:SourceArn: {"Fn::Sub": "arn:${AWS::Partition}:s3:::${BucketName}"}

        # The bucket.
        RetentionBucket:
          Type: AWS::S3::Bucket
          DeletionPolicy: RetainExceptOnCreate
          UpdateReplacePolicy: Retain
          Properties:
            BucketName:
              Ref: BucketName
            Tags:
              - Key: anthropic-efs-template-version
                Value: "2"
            VersioningConfiguration:
              Status: Enabled
            OwnershipControls:
              Rules:
                - ObjectOwnership: BucketOwnerEnforced
            PublicAccessBlockConfiguration:
              BlockPublicAcls: true
              BlockPublicPolicy: true
              IgnorePublicAcls: true
              RestrictPublicBuckets: true
            BucketEncryption:
              ServerSideEncryptionConfiguration:
                - BucketKeyEnabled: true
                  ServerSideEncryptionByDefault:
                    SSEAlgorithm: aws:kms
                    KMSMasterKeyID: {"Fn::GetAtt": [RetentionKey, Arn]}
            LifecycleConfiguration:
              Rules:
                - Id: anthropic-slab-noncurrent-expiry
                  Status: Enabled
                  Prefix: slab/
                  NoncurrentVersionExpiration:
                    NoncurrentDays: 3
                - Id: anthropic-media-noncurrent-expiry
                  Status: Enabled
                  Prefix: media/
                  NoncurrentVersionExpiration:
                    NoncurrentDays: 3
                - Id: anthropic-abort-incomplete-multipart
                  Status: Enabled
                  AbortIncompleteMultipartUpload:
                    DaysAfterInitiation: 7
                - Id: anthropic-inventory-report-expiry
                  Status: Enabled
                  Prefix: inventory/
                  ExpirationInDays: 14
                  NoncurrentVersionExpiration:
                    NoncurrentDays: 3
                - Id: anthropic-expire-delete-markers
                  Status: Enabled
                  ExpiredObjectDeleteMarker: true
                - Id: anthropic-efs-transcripts-expiry
                  Status: Enabled
                  Prefix: transcripts/
                  ExpirationInDays:
                    Ref: TranscriptsExpiryDays
                  NoncurrentVersionExpiration:
                    NoncurrentDays: 3
                - Id: anthropic-efs-review-expiry
                  Status: Enabled
                  Prefix: review-
                  ExpirationInDays:
                    Ref: ReviewExpiryDays
                  NoncurrentVersionExpiration:
                    NoncurrentDays:
                      Ref: ReviewExpiryDays
                - Id: anthropic-efs-review-summaries-expiry
                  Status: Enabled
                  Prefix: review-summaries/
                  ExpirationInDays:
                    Ref: TranscriptsExpiryDays
                  NoncurrentVersionExpiration:
                    NoncurrentDays: 3
                - Id: anthropic-safeguards-slab-noncurrent-expiry
                  Status: Enabled
                  Prefix: safeguards-data/slab/
                  NoncurrentVersionExpiration:
                    NoncurrentDays: 3
                - Id: anthropic-safeguards-media-noncurrent-expiry
                  Status: Enabled
                  Prefix: safeguards-data/media/
                  NoncurrentVersionExpiration:
                    NoncurrentDays: 3
                - Id: anthropic-safeguards-inventory-report-expiry
                  Status: Enabled
                  Prefix: safeguards-data/inventory/
                  ExpirationInDays: 14
                  NoncurrentVersionExpiration:
                    NoncurrentDays: 3
            InventoryConfigurations:
              - Id: anthropic-slab
                Enabled: true
                Prefix: slab/
                IncludedObjectVersions: All
                ScheduleFrequency: Daily
                OptionalFields: [Size, LastModifiedDate, ETag, StorageClass, IsMultipartUploaded, EncryptionStatus]
                Destination:
                  BucketAccountId:
                    Ref: AWS::AccountId
                  BucketArn: {"Fn::Sub": "arn:${AWS::Partition}:s3:::${BucketName}"}
                  Format: Parquet
                  Prefix: inventory
              - Id: anthropic-media
                Enabled: true
                Prefix: media/
                IncludedObjectVersions: All
                ScheduleFrequency: Daily
                OptionalFields: [Size, LastModifiedDate, ETag, StorageClass, IsMultipartUploaded, EncryptionStatus]
                Destination:
                  BucketAccountId:
                    Ref: AWS::AccountId
                  BucketArn: {"Fn::Sub": "arn:${AWS::Partition}:s3:::${BucketName}"}
                  Format: Parquet
                  Prefix: inventory
              - Id: anthropic-safeguards-slab
                Enabled: true
                Prefix: safeguards-data/slab/
                IncludedObjectVersions: All
                ScheduleFrequency: Daily
                OptionalFields: [Size, LastModifiedDate, ETag, StorageClass, IsMultipartUploaded, EncryptionStatus]
                Destination:
                  BucketAccountId:
                    Ref: AWS::AccountId
                  BucketArn: {"Fn::Sub": "arn:${AWS::Partition}:s3:::${BucketName}"}
                  Format: Parquet
                  Prefix: safeguards-data/inventory
              - Id: anthropic-safeguards-media
                Enabled: true
                Prefix: safeguards-data/media/
                IncludedObjectVersions: All
                ScheduleFrequency: Daily
                OptionalFields: [Size, LastModifiedDate, ETag, StorageClass, IsMultipartUploaded, EncryptionStatus]
                Destination:
                  BucketAccountId:
                    Ref: AWS::AccountId
                  BucketArn: {"Fn::Sub": "arn:${AWS::Partition}:s3:::${BucketName}"}
                  Format: Parquet
                  Prefix: safeguards-data/inventory

        # The bucket policy. While NobodyHardDeletesSlabVersions stands, no request can
        # permanently delete a version under slab/ or safeguards-data/slab/; the
        # lifecycle rules still remove versions. To empty the bucket, remove that
        # statement first.
        RetentionBucketPolicy:
          Type: AWS::S3::BucketPolicy
          DeletionPolicy: RetainExceptOnCreate
          UpdateReplacePolicy: Retain
          Properties:
            Bucket:
              Ref: RetentionBucket
            PolicyDocument:
              Version: "2012-10-17"
              Statement:
                - Sid: NobodyHardDeletesSlabVersions
                  Effect: Deny
                  Principal: "*"
                  Action: s3:DeleteObjectVersion
                  Resource:
                    - Fn::Sub: "${RetentionBucket.Arn}/slab/*"
                    - Fn::Sub: "${RetentionBucket.Arn}/safeguards-data/slab/*"
                # The next two statements refuse IAM roles named anthropic-efs-*, except roles
                # in this AWS account with no path that fit the pattern under ArnNotLike.
                - Sid: OnlyThisStacksAnthropicRoles
                  Effect: Deny
                  Principal: "*"
                  Action: "s3:*"
                  Resource:
                    - Fn::Sub: "${RetentionBucket.Arn}"
                    - Fn::Sub: "${RetentionBucket.Arn}/*"
                  Condition:
                    ArnLike:
                      aws:PrincipalArn: {"Fn::Sub": "arn:${AWS::Partition}:iam::*:role/anthropic-efs-*"}
                    ArnNotLike:
                      aws:PrincipalArn: {"Fn::Sub": "arn:${AWS::Partition}:iam::${AWS::AccountId}:role/anthropic-efs-${RoleDigest}-*"}
                - Sid: NoAnthropicRoleUnderAPath
                  Effect: Deny
                  Principal: "*"
                  Action: "s3:*"
                  Resource:
                    - Fn::Sub: "${RetentionBucket.Arn}"
                    - Fn::Sub: "${RetentionBucket.Arn}/*"
                  Condition:
                    ArnLike:
                      aws:PrincipalArn: {"Fn::Sub": "arn:${AWS::Partition}:iam::*:role/*/anthropic-efs-*"}
                - Sid: RequireTls
                  Effect: Deny
                  Principal: "*"
                  Action: "s3:*"
                  Resource:
                    - Fn::Sub: "${RetentionBucket.Arn}"
                    - Fn::Sub: "${RetentionBucket.Arn}/*"
                  Condition:
                    Bool:
                      aws:SecureTransport: "false"
                - Sid: S3DeliversInventoryReports
                  Effect: Allow
                  Principal:
                    Service: s3.amazonaws.com
                  Action: s3:PutObject
                  Resource:
                    - Fn::Sub: "${RetentionBucket.Arn}/inventory/*"
                    - Fn::Sub: "${RetentionBucket.Arn}/safeguards-data/inventory/*"
                  Condition:
                    StringEquals:
                      aws:SourceAccount:
                        Ref: AWS::AccountId
                      s3:x-amz-acl: bucket-owner-full-control
                    ArnLike:
                      aws:SourceArn: {"Fn::Sub": "${RetentionBucket.Arn}"}

        # The role for writing.
        IngestRole:
          Type: AWS::IAM::Role
          Properties:
            RoleName:
              Fn::Sub: "anthropic-efs-${RoleDigest}-ingest"
            Description: Anthropic writes retained data under slab/ and media/ through this role.
            AssumeRolePolicyDocument:
              Version: "2012-10-17"
              Statement:
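                # Every condition must hold: the caller is a broker role in Anthropic's
                # AWS organization, sends this stack's external ID, and names its job
                # in the source identity.
                - Sid: AnthropicRolesAssumeWithExternalIdAndPurpose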
                  Effect: Allow
                  Principal: {"AWS": "arn:aws:iam::804820989669:root"}
                  Action: sts:AssumeRole
                  Condition:
                    StringEquals:
                      aws:PrincipalOrgID: o-xxxxxxxxxx
                      sts:ExternalId: {"Fn::If": [HasUserProfileId, {"Fn::Sub": "anthropic-efs:${OrganizationId}:${UserProfileId}"}, {"Fn::Sub": "anthropic-efs:${OrganizationId}"}]}
                      sts:SourceIdentity: [anthropic-efs-ingest]
                    ArnLike: {"aws:PrincipalArn": "arn:aws:iam::804820989669:role/anthropic-storage-broker-*"}
                # STS requires this grant before a caller can set a source identity.
                - Sid: AnthropicRolesNameTheirPurpose
                  Effect: Allow
                  Principal: {"AWS": "arn:aws:iam::804820989669:root"}
                  Action: sts:SetSourceIdentity
                  Condition:
                    StringEquals:
                      aws:PrincipalOrgID: o-xxxxxxxxxx
                      sts:SourceIdentity: [anthropic-efs-ingest]
                    ArnLike: {"aws:PrincipalArn": "arn:aws:iam::804820989669:role/anthropic-storage-broker-*"}
            Policies:
              - PolicyName: anthropic-ingest
                PolicyDocument:
                  Version: "2012-10-17"
                  Statement:
                    - Sid: WriteSlabAndMedia
                      Effect: Allow
                      Action: ["s3:PutObject", "s3:AbortMultipartUpload", "s3:ListMultipartUploadParts"]
                      Resource:
                        - Fn::Sub: "${RetentionBucket.Arn}/slab/*"
                        - Fn::Sub: "${RetentionBucket.Arn}/safeguards-data/slab/*"
                        - Fn::Sub: "${RetentionBucket.Arn}/media/*"
                        - Fn::Sub: "${RetentionBucket.Arn}/safeguards-data/media/*"
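                    # S3 needs kms:Decrypt for multipart uploads under SSE-KMS.
                    # kms:ViaService limits both actions to calls that S3 makes.
                    - Sid: EncryptThroughS3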
                      Effect: Allow
                      Action: ["kms:GenerateDataKey", "kms:Decrypt"]
                      Resource: {"Fn::GetAtt": [RetentionKey, Arn]}
                      Condition:
                        StringEquals:
                          kms:ViaService: {"Fn::Sub": "s3.${AWS::Region}.${AWS::URLSuffix}"}

        # The role for reading.
        ReadRole:
          Type: AWS::IAM::Role
          Properties:
            RoleName:
              Fn::Sub: "anthropic-efs-${RoleDigest}-read"
            Description: Anthropic reads under slab/, media/ and slab-manifest/ through this role, and lists those three prefixes.
            AssumeRolePolicyDocument:
              Version: "2012-10-17"
              Statement:
                - Sid: AnthropicRolesAssumeWithExternalIdAndPurpose
                  Effect: Allow
                  Principal: {"AWS": "arn:aws:iam::804820989669:root"}
                  Action: sts:AssumeRole
                  Condition:
                    StringEquals:
                      aws:PrincipalOrgID: o-xxxxxxxxxx
                      sts:ExternalId: {"Fn::If": [HasUserProfileId, {"Fn::Sub": "anthropic-efs:${OrganizationId}:${UserProfileId}"}, {"Fn::Sub": "anthropic-efs:${OrganizationId}"}]}
                      sts:SourceIdentity: [anthropic-efs-read]
                    ArnLike: {"aws:PrincipalArn": "arn:aws:iam::804820989669:role/anthropic-storage-broker-*"}
                - Sid: AnthropicRolesNameTheirPurpose
                  Effect: Allow
                  Principal: {"AWS": "arn:aws:iam::804820989669:root"}
                  Action: sts:SetSourceIdentity
                  Condition:
                    StringEquals:
                      aws:PrincipalOrgID: o-xxxxxxxxxx
                      sts:SourceIdentity: [anthropic-efs-read]
                    ArnLike: {"aws:PrincipalArn": "arn:aws:iam::804820989669:role/anthropic-storage-broker-*"}
            Policies:
              - PolicyName: anthropic-read
                PolicyDocument:
                  Version: "2012-10-17"
                  Statement:
                    - Sid: ReadRetentionPrefixes
                      Effect: Allow
                      Action: ["s3:GetObject", "s3:GetObjectVersion"]
                      Resource:
                        - Fn::Sub: "${RetentionBucket.Arn}/slab/*"
                        - Fn::Sub: "${RetentionBucket.Arn}/safeguards-data/slab/*"
                        - Fn::Sub: "${RetentionBucket.Arn}/media/*"
                        - Fn::Sub: "${RetentionBucket.Arn}/safeguards-data/media/*"
                        - Fn::Sub: "${RetentionBucket.Arn}/slab-manifest/*"
                        - Fn::Sub: "${RetentionBucket.Arn}/safeguards-data/slab-manifest/*"
                    - Sid: ListRetentionPrefixes
                      Effect: Allow
                      Action: ["s3:ListBucket", "s3:ListBucketVersions"]
                      Resource: {"Fn::Sub": "${RetentionBucket.Arn}"}
                      Condition:
                        StringLike:
                          s3:prefix: ["slab/*", "safeguards-data/slab/*", "media/*", "safeguards-data/media/*", "slab-manifest/*", "safeguards-data/slab-manifest/*"]
                    - Sid: DecryptThroughS3
                      Effect: Allow
                      Action: ["kms:Decrypt"]
                      Resource: {"Fn::GetAtt": [RetentionKey, Arn]}
                      Condition:
                        StringEquals:
                          kms:ViaService: {"Fn::Sub": "s3.${AWS::Region}.${AWS::URLSuffix}"}

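        # The role for maintenance. It has s3:DeleteObject but not
        # s3:DeleteObjectVersion, so in a versioned bucket its deletes add a delete
        # marker and leave the object's versions in place.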
        MaintenanceRole:
          Type: AWS::IAM::Role
          Properties:
            RoleName:
              Fn::Sub: "anthropic-efs-${RoleDigest}-maintenance"
            Description: Anthropic's maintenance reads, writes and soft-deletes objects under slab/, media/ and slab-manifest/ through this role, and reads the bucket's inventory reports under inventory/; it never removes an object version.
            AssumeRolePolicyDocument:
              Version: "2012-10-17"
              Statement:
                - Sid: AnthropicRolesAssumeWithExternalIdAndPurpose
                  Effect: Allow
                  Principal: {"AWS": "arn:aws:iam::804820989669:root"}
                  Action: sts:AssumeRole
                  Condition:
                    StringEquals:
                      aws:PrincipalOrgID: o-xxxxxxxxxx
                      sts:ExternalId: {"Fn::If": [HasUserProfileId, {"Fn::Sub": "anthropic-efs:${OrganizationId}:${UserProfileId}"}, {"Fn::Sub": "anthropic-efs:${OrganizationId}"}]}
                      sts:SourceIdentity: [anthropic-efs-maint-manifest, anthropic-efs-maint-rewrite, anthropic-efs-maint-reclaim, anthropic-efs-maint-backstop]
                    ArnLike: {"aws:PrincipalArn": "arn:aws:iam::804820989669:role/anthropic-storage-broker-*"}
                - Sid: AnthropicRolesNameTheirPurpose
                  Effect: Allow
                  Principal: {"AWS": "arn:aws:iam::804820989669:root"}
                  Action: sts:SetSourceIdentity
                  Condition:
                    StringEquals:
                      aws:PrincipalOrgID: o-xxxxxxxxxx
                      sts:SourceIdentity: [anthropic-efs-maint-manifest, anthropic-efs-maint-rewrite, anthropic-efs-maint-reclaim, anthropic-efs-maint-backstop]
                    ArnLike: {"aws:PrincipalArn": "arn:aws:iam::804820989669:role/anthropic-storage-broker-*"}
            Policies:
              - PolicyName: anthropic-maintenance
                PolicyDocument:
                  Version: "2012-10-17"
                  Statement:
                    - Sid: ReadWriteSoftDeleteRetentionPrefixes
                      Effect: Allow
                      Action: ["s3:GetObject", "s3:GetObjectVersion", "s3:PutObject", "s3:DeleteObject", "s3:AbortMultipartUpload", "s3:ListMultipartUploadParts"]
                      Resource:
                        - Fn::Sub: "${RetentionBucket.Arn}/slab/*"
                        - Fn::Sub: "${RetentionBucket.Arn}/safeguards-data/slab/*"
                        - Fn::Sub: "${RetentionBucket.Arn}/media/*"
                        - Fn::Sub: "${RetentionBucket.Arn}/safeguards-data/media/*"
                        - Fn::Sub: "${RetentionBucket.Arn}/slab-manifest/*"
                        - Fn::Sub: "${RetentionBucket.Arn}/safeguards-data/slab-manifest/*"
                    - Sid: ReadInventoryReports
                      Effect: Allow
                      Action: s3:GetObject
                      Resource:
                        - Fn::Sub: "${RetentionBucket.Arn}/inventory/*"
                        - Fn::Sub: "${RetentionBucket.Arn}/safeguards-data/inventory/*"
                    - Sid: ListRetentionPrefixes
                      Effect: Allow
                      Action: s3:ListBucket
                      Resource: {"Fn::Sub": "${RetentionBucket.Arn}"}
                      Condition:
                        StringLike:
                          s3:prefix: ["slab/*", "safeguards-data/slab/*", "media/*", "safeguards-data/media/*", "slab-manifest/*", "safeguards-data/slab-manifest/*", "inventory/*", "safeguards-data/inventory/*"]
                    - Sid: ReadBucketConfiguration
                      Effect: Allow
                      Action: ["s3:GetBucketLocation", "s3:GetBucketVersioning", "s3:GetLifecycleConfiguration", "s3:GetEncryptionConfiguration", "s3:GetBucketPublicAccessBlock", "s3:GetBucketOwnershipControls", "s3:GetBucketObjectLockConfiguration", "s3:GetBucketRequestPayment", "s3:GetReplicationConfiguration", "s3:GetMetricsConfiguration", "s3:GetInventoryConfiguration", "s3:GetBucketPolicy"]
                      Resource: {"Fn::Sub": "${RetentionBucket.Arn}"}
                    - Sid: ListUnfinishedMultipartUploads
                      Effect: Allow
                      Action: s3:ListBucketMultipartUploads
                      Resource: {"Fn::Sub": "${RetentionBucket.Arn}"}
                    - Sid: EncryptAndDecryptThroughS3
                      Effect: Allow
                      Action: ["kms:GenerateDataKey", "kms:Decrypt"]
                      Resource: {"Fn::GetAtt": [RetentionKey, Arn]}
                      Condition:
                        StringEquals:
                          kms:ViaService: {"Fn::Sub": "s3.${AWS::Region}.${AWS::URLSuffix}"}

        # The role for erasing media.
        MediaErasureRole:
          Type: AWS::IAM::Role
          Properties:
            RoleName:
              Fn::Sub: "anthropic-efs-${RoleDigest}-media-erasure"
            Description: Anthropic's media purge lists media/ and permanently deletes object versions under it through this role, and nothing else.
            AssumeRolePolicyDocument:
              Version: "2012-10-17"
              Statement:
                - Sid: AnthropicRolesAssumeWithExternalIdAndPurpose
                  Effect: Allow
                  Principal: {"AWS": "arn:aws:iam::804820989669:root"}
                  Action: sts:AssumeRole
                  Condition:
                    StringEquals:
                      aws:PrincipalOrgID: o-xxxxxxxxxx
                      sts:ExternalId: {"Fn::If": [HasUserProfileId, {"Fn::Sub": "anthropic-efs:${OrganizationId}:${UserProfileId}"}, {"Fn::Sub": "anthropic-efs:${OrganizationId}"}]}
                      sts:SourceIdentity: [anthropic-efs-purge]
                    ArnLike: {"aws:PrincipalArn": "arn:aws:iam::804820989669:role/anthropic-storage-broker-*"}
                - Sid: AnthropicRolesNameTheirPurpose
                  Effect: Allow
                  Principal: {"AWS": "arn:aws:iam::804820989669:root"}
                  Action: sts:SetSourceIdentity
                  Condition:
                    StringEquals:
                      aws:PrincipalOrgID: o-xxxxxxxxxx
                      sts:SourceIdentity: [anthropic-efs-purge]
                    ArnLike: {"aws:PrincipalArn": "arn:aws:iam::804820989669:role/anthropic-storage-broker-*"}
            Policies:
              - PolicyName: anthropic-media-erasure
                PolicyDocument:
                  Version: "2012-10-17"
                  Statement:
                    - Sid: ListMediaVersions
                      Effect: Allow
                      Action: s3:ListBucketVersions
                      Resource: {"Fn::Sub": "${RetentionBucket.Arn}"}
                      Condition:
                        StringLike:
                          s3:prefix: ["media/*", "safeguards-data/media/*"]
                    - Sid: HardDeleteMediaVersions
                      Effect: Allow
                      Action: s3:DeleteObjectVersion
                      Resource:
                        - Fn::Sub: "${RetentionBucket.Arn}/media/*"
                        - Fn::Sub: "${RetentionBucket.Arn}/safeguards-data/media/*"

        # The role for "Test setup" and later checks.
        VerifyRole:
          Type: AWS::IAM::Role
          Properties:
            RoleName:
              Fn::Sub: "anthropic-efs-${RoleDigest}-verify"
            Description: Anthropic's verifier writes, reads and deletes test objects under verify/ through this role, reads the bucket configuration, and may read the inventory report manifests under inventory/.
            AssumeRolePolicyDocument:
              Version: "2012-10-17"
              Statement:
                - Sid: AnthropicRolesAssumeWithExternalIdAndPurpose
                  Effect: Allow
                  Principal: {"AWS": "arn:aws:iam::804820989669:root"}
                  Action: sts:AssumeRole
                  Condition:
                    StringEquals:
                      aws:PrincipalOrgID: o-xxxxxxxxxx
                      sts:ExternalId: {"Fn::If": [HasUserProfileId, {"Fn::Sub": "anthropic-efs:${OrganizationId}:${UserProfileId}"}, {"Fn::Sub": "anthropic-efs:${OrganizationId}"}]}
                      sts:SourceIdentity: [anthropic-efs-verify]
                    ArnLike: {"aws:PrincipalArn": "arn:aws:iam::804820989669:role/anthropic-storage-broker-*"}
                - Sid: AnthropicRolesNameTheirPurpose
                  Effect: Allow
                  Principal: {"AWS": "arn:aws:iam::804820989669:root"}
                  Action: sts:SetSourceIdentity
                  Condition:
                    StringEquals:
                      aws:PrincipalOrgID: o-xxxxxxxxxx
                      sts:SourceIdentity: [anthropic-efs-verify]
                    ArnLike: {"aws:PrincipalArn": "arn:aws:iam::804820989669:role/anthropic-storage-broker-*"}
            Policies:
              - PolicyName: anthropic-verify
                PolicyDocument:
                  Version: "2012-10-17"
                  Statement:
                    - Sid: ProbeUnderVerifyPrefix
                      Effect: Allow
                      Action: ["s3:PutObject", "s3:GetObject", "s3:GetObjectVersion", "s3:DeleteObject", "s3:DeleteObjectVersion"]
                      Resource:
                        - Fn::Sub: "${RetentionBucket.Arn}/verify/*"
                        - Fn::Sub: "${RetentionBucket.Arn}/safeguards-data/verify/*"
                    - Sid: ListVerifyVersions
                      Effect: Allow
                      Action: s3:ListBucketVersions
                      Resource: {"Fn::Sub": "${RetentionBucket.Arn}"}
                      Condition:
                        StringLike:
                          s3:prefix: ["verify/*", "safeguards-data/verify/*"]
                    - Sid: ReadInventoryManifests
                      Effect: Allow
                      Action: s3:GetObject
                      Resource:
                        - Fn::Sub: "${RetentionBucket.Arn}/inventory/*/manifest.json"
                        - Fn::Sub: "${RetentionBucket.Arn}/safeguards-data/inventory/*/manifest.json"
                        - Fn::Sub: "${RetentionBucket.Arn}/inventory/*/manifest.checksum"
                        - Fn::Sub: "${RetentionBucket.Arn}/safeguards-data/inventory/*/manifest.checksum"
                    - Sid: ListInventoryReports
                      Effect: Allow
                      Action: s3:ListBucket
                      Resource: {"Fn::Sub": "${RetentionBucket.Arn}"}
                      Condition:
                        StringLike:
                          s3:prefix: ["inventory/*", "safeguards-data/inventory/*"]
                    - Sid: ReadBucketConfiguration
                      Effect: Allow
                      Action: ["s3:GetBucketLocation", "s3:GetBucketVersioning", "s3:GetLifecycleConfiguration", "s3:GetEncryptionConfiguration", "s3:GetBucketPublicAccessBlock", "s3:GetBucketOwnershipControls", "s3:GetBucketObjectLockConfiguration", "s3:GetBucketRequestPayment", "s3:GetReplicationConfiguration", "s3:GetMetricsConfiguration", "s3:GetInventoryConfiguration", "s3:GetBucketPolicy"]
                      Resource: {"Fn::Sub": "${RetentionBucket.Arn}"}
                    - Sid: ReadBucketTags
                      Effect: Allow
                      Action: s3:GetBucketTagging
                      Resource: {"Fn::Sub": "${RetentionBucket.Arn}"}
                    - Sid: ReadIntelligentTieringConfiguration
                      Effect: Allow
                      Action: s3:GetIntelligentTieringConfiguration
                      Resource: {"Fn::Sub": "${RetentionBucket.Arn}"}
                    - Sid: EncryptAndDecryptThroughS3
                      Effect: Allow
                      Action: ["kms:GenerateDataKey", "kms:Decrypt"]
                      Resource: {"Fn::GetAtt": [RetentionKey, Arn]}
                      Condition:
                        StringEquals:
                          kms:ViaService: {"Fn::Sub": "s3.${AWS::Region}.${AWS::URLSuffix}"}
                    - Sid: DescribeBucketKey
                      Effect: Allow
                      Action: kms:DescribeKey
                      Resource: {"Fn::GetAtt": [RetentionKey, Arn]}

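        # The role for transcripts. Each session's source identity selects its S3
        # grants: write transcripts, remove them, or run the setup check.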
        TranscriptsRole:
          Type: AWS::IAM::Role
          Properties:
            RoleName:
              Fn::Sub: "anthropic-efs-${RoleDigest}-transcripts"
            Description: Anthropic writes transcripts under transcripts/ through this role, and lists and permanently deletes them there; it cannot read one.
            AssumeRolePolicyDocument:
              Version: "2012-10-17"
              Statement:
                - Sid: AnthropicRolesAssumeWithExternalIdAndPurpose
                  Effect: Allow
                  Principal: {"AWS": "arn:aws:iam::804820989669:root"}
                  Action: sts:AssumeRole
                  Condition:
                    StringEquals:
                      aws:PrincipalOrgID: o-xxxxxxxxxx
                      sts:ExternalId: {"Fn::If": [HasUserProfileId, {"Fn::Sub": "anthropic-efs:${OrganizationId}:${UserProfileId}"}, {"Fn::Sub": "anthropic-efs:${OrganizationId}"}]}
                      sts:SourceIdentity: [anthropic-efs-transcripts, anthropic-efs-transcripts-removal, anthropic-efs-transcripts-check]
                    ArnLike: {"aws:PrincipalArn": "arn:aws:iam::804820989669:role/anthropic-storage-broker-*"}
                    ArnNotLike: {"aws:PrincipalArn": "arn:aws:iam::804820989669:role/*/*"}
                - Sid: AnthropicRolesNameTheirPurpose
                  Effect: Allow
                  Principal: {"AWS": "arn:aws:iam::804820989669:root"}
                  Action: sts:SetSourceIdentity
                  Condition:
                    StringEquals:
                      aws:PrincipalOrgID: o-xxxxxxxxxx
                      sts:SourceIdentity: [anthropic-efs-transcripts, anthropic-efs-transcripts-removal, anthropic-efs-transcripts-check]
                    ArnLike: {"aws:PrincipalArn": "arn:aws:iam::804820989669:role/anthropic-storage-broker-*"}
                    ArnNotLike: {"aws:PrincipalArn": "arn:aws:iam::804820989669:role/*/*"}
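                # An explicit Deny overrides any Allow, so only the role named here can
                # start a session with the removal identity.
                - Sid: OnlyNamedRolesMayRemove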
                  Effect: Deny
                  Principal: {"AWS": "*"}
                  Action: sts:AssumeRole
                  Condition:
                    ArnNotEquals:
                      aws:PrincipalArn: ["arn:aws:iam::804820989669:role/anthropic-storage-broker-transcripts"]
                    StringEquals:
                      sts:SourceIdentity: anthropic-efs-transcripts-removal

        TranscriptsRolePolicy:
          Type: AWS::IAM::RolePolicy
          Properties:
            RoleName:
              Ref: TranscriptsRole
            PolicyName:
              Fn::Sub: "anthropic-efs-transcripts-${BucketName}"
            PolicyDocument:
              Version: "2012-10-17"
              Statement:
                # A write must ask for SSE-KMS and name this stack's key by its full
                # ARN, so every transcript is encrypted under that key, and must carry
                # If-None-Match, so S3 refuses a write onto a name that is taken.
                - Sid: TranscriptsWritesNamingTheKey
                  Effect: Allow
                  Action: s3:PutObject
                  Resource: {"Fn::Sub": "${RetentionBucket.Arn}/transcripts/*"}
                  Condition:
                    StringEquals:
                      aws:SourceIdentity: anthropic-efs-transcripts
                      s3:x-amz-server-side-encryption: aws:kms
                      s3:x-amz-server-side-encryption-aws-kms-key-id: {"Fn::GetAtt": [RetentionKey, Arn]}
                    "Null":
                      s3:if-none-match: "false"
                - Sid: TranscriptsRemovalListsVersions
                  Effect: Allow
                  Action: s3:ListBucketVersions
                  Resource: {"Fn::Sub": "${RetentionBucket.Arn}"}
                  Condition:
                    StringEquals:
                      aws:SourceIdentity: anthropic-efs-transcripts-removal
                    StringLike:
                      s3:prefix: "transcripts/*"
                - Sid: TranscriptsRemovalDeletesVersions
                  Effect: Allow
                  Action: s3:DeleteObjectVersion
                  Resource: {"Fn::Sub": "${RetentionBucket.Arn}/transcripts/*"}
                  Condition:
                    StringEquals:
                      aws:SourceIdentity: anthropic-efs-transcripts-removal
                # The setup check writes, lists and deletes only under
                # transcripts/test-setup/.
                - Sid: SetupCheckWritesItsProbe
                  Effect: Allow
                  Action: s3:PutObject
                  Resource: {"Fn::Sub": "${RetentionBucket.Arn}/transcripts/test-setup/*"}
                  Condition:
                    StringEquals:
                      aws:SourceIdentity: anthropic-efs-transcripts-check
                      s3:x-amz-server-side-encryption: aws:kms
                      s3:x-amz-server-side-encryption-aws-kms-key-id: {"Fn::GetAtt": [RetentionKey, Arn]}
                    "Null":
                      s3:if-none-match: "false"
                - Sid: SetupCheckListsItsProbe
                  Effect: Allow
                  Action: s3:ListBucketVersions
                  Resource: {"Fn::Sub": "${RetentionBucket.Arn}"}
                  Condition:
                    StringEquals:
                      aws:SourceIdentity: anthropic-efs-transcripts-check
                    StringLike:
                      s3:prefix: "transcripts/test-setup/*"
                - Sid: SetupCheckRemovesItsProbe
                  Effect: Allow
                  Action: ["s3:DeleteObject", "s3:DeleteObjectVersion"]
                  Resource: {"Fn::Sub": "${RetentionBucket.Arn}/transcripts/test-setup/*"}
                  Condition:
                    StringEquals:
                      aws:SourceIdentity: anthropic-efs-transcripts-check
                - Sid: EncryptAndDecryptThroughS3
                  Effect: Allow
                  Action: ["kms:GenerateDataKey", "kms:Decrypt"]
                  Resource: {"Fn::GetAtt": [RetentionKey, Arn]}
                  Condition:
                    StringEquals:
                      kms:ViaService: {"Fn::Sub": "s3.${AWS::Region}.${AWS::URLSuffix}"}

        # One role writes cases and reads your responses. Anthropic names each
        # session's job in its source identity, which CloudTrail records. Only the
        # identity anthropic-efs-review-removal can delete, and its only S3 actions
        # are to list versions and delete. The identities anthropic-efs-review-cases
        # and anthropic-efs-review-responses each hold all the role's other grants.
        ReviewRole:
          Type: AWS::IAM::Role
          Properties:
            RoleName:
              Fn::Sub: "anthropic-efs-${RoleDigest}-review"
            Description: Anthropic writes, reads and lists review cases, writes summaries and notices, and reads and lists your responses through this role. A session with source identity anthropic-efs-review-removal can only list and permanently delete review cases, summaries and notices. This role cannot read a transcript, or write, change or delete your responses.
            AssumeRolePolicyDocument:
              Version: "2012-10-17"
              Statement:
                - Sid: AnthropicRolesAssumeWithExternalIdAndPurpose
                  Effect: Allow
                  Principal: {"AWS": "arn:aws:iam::804820989669:root"}
                  Action: sts:AssumeRole
                  Condition:
                    StringEquals:
                      aws:PrincipalOrgID: o-xxxxxxxxxx
                      sts:ExternalId: {"Fn::If": [HasUserProfileId, {"Fn::Sub": "anthropic-efs:${OrganizationId}:${UserProfileId}"}, {"Fn::Sub": "anthropic-efs:${OrganizationId}"}]}
                      sts:SourceIdentity: [anthropic-efs-review-cases, anthropic-efs-review-responses, anthropic-efs-review-removal]
                    ArnLike: {"aws:PrincipalArn": "arn:aws:iam::804820989669:role/anthropic-review-broker-*"}
                    ArnNotLike: {"aws:PrincipalArn": "arn:aws:iam::804820989669:role/*/*"}
                - Sid: AnthropicRolesNameTheirPurpose
                  Effect: Allow
                  Principal: {"AWS": "arn:aws:iam::804820989669:root"}
                  Action: sts:SetSourceIdentity
                  Condition:
                    StringEquals:
                      aws:PrincipalOrgID: o-xxxxxxxxxx
                      sts:SourceIdentity: [anthropic-efs-review-cases, anthropic-efs-review-responses, anthropic-efs-review-removal]
                    ArnLike: {"aws:PrincipalArn": "arn:aws:iam::804820989669:role/anthropic-review-broker-*"}
                    ArnNotLike: {"aws:PrincipalArn": "arn:aws:iam::804820989669:role/*/*"}
                # Only the two roles named here can start a removal session.
                - Sid: OnlyNamedRolesMayRemove
                  Effect: Deny
                  Principal: {"AWS": "*"}
                  Action: sts:AssumeRole
                  Condition:
                    ArnNotEquals:
                      aws:PrincipalArn: ["arn:aws:iam::804820989669:role/anthropic-review-broker-cases", "arn:aws:iam::804820989669:role/anthropic-review-broker-aws"]
                    StringEquals:
                      sts:SourceIdentity: anthropic-efs-review-removal

        ReviewRolePolicy:
          Type: AWS::IAM::RolePolicy
          Properties:
            RoleName:
              Ref: ReviewRole
            PolicyName:
              Fn::Sub: "anthropic-efs-review-${BucketName}"
            PolicyDocument:
              Version: "2012-10-17"
              Statement:
                - Sid: ReviewWritesCasesNamingTheKey
                  Effect: Allow
                  Action: s3:PutObject
                  Resource: {"Fn::Sub": "${RetentionBucket.Arn}/review-cases/*"}
                  Condition:
                    StringEquals:
                      s3:x-amz-server-side-encryption: aws:kms
                      s3:x-amz-server-side-encryption-aws-kms-key-id: {"Fn::GetAtt": [RetentionKey, Arn]}
                    StringNotEquals:
                      aws:SourceIdentity: anthropic-efs-review-removal
                - Sid: ReviewReadsCasesAndResponses
                  Effect: Allow
                  Action: s3:GetObject
                  Resource:
                    - Fn::Sub: "${RetentionBucket.Arn}/review-cases/*"
                    - Fn::Sub: "${RetentionBucket.Arn}/review-responses/*"
                  Condition:
                    StringNotEquals:
                      aws:SourceIdentity: anthropic-efs-review-removal
                - Sid: ReviewListsCasesAndResponses
                  Effect: Allow
                  Action: s3:ListBucket
                  Resource: {"Fn::Sub": "${RetentionBucket.Arn}"}
                  Condition:
                    StringLike:
                      s3:prefix: ["review-cases/*", "review-responses/*"]
                    StringNotEquals:
                      aws:SourceIdentity: anthropic-efs-review-removal
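                # Unlike a case, a summary or notice must carry If-None-Match, so S3
                # refuses a write onto a name that is taken.
                - Sid: ReviewCreatesSummariesAndNotices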
                  Effect: Allow
                  Action: s3:PutObject
                  Resource:
                    - Fn::Sub: "${RetentionBucket.Arn}/review-summaries/*"
                    - Fn::Sub: "${RetentionBucket.Arn}/review-notices/*"
                  Condition:
                    StringEquals:
                      s3:x-amz-server-side-encryption: aws:kms
                      s3:x-amz-server-side-encryption-aws-kms-key-id: {"Fn::GetAtt": [RetentionKey, Arn]}
                    "Null":
                      s3:if-none-match: "false"
                    StringNotEquals:
                      aws:SourceIdentity: anthropic-efs-review-removal
                - Sid: ReviewRemovalListsVersions
                  Effect: Allow
                  Action: s3:ListBucketVersions
                  Resource: {"Fn::Sub": "${RetentionBucket.Arn}"}
                  Condition:
                    StringEquals:
                      aws:SourceIdentity: anthropic-efs-review-removal
                    StringLike:
                      s3:prefix: ["review-cases/*", "review-summaries/*", "review-notices/*"]
                - Sid: ReviewRemovalDeletesVersions
                  Effect: Allow
                  Action: s3:DeleteObjectVersion
                  Resource:
                    - Fn::Sub: "${RetentionBucket.Arn}/review-cases/*"
                    - Fn::Sub: "${RetentionBucket.Arn}/review-summaries/*"
                    - Fn::Sub: "${RetentionBucket.Arn}/review-notices/*"
                  Condition:
                    StringEquals:
                      aws:SourceIdentity: anthropic-efs-review-removal
                - Sid: EncryptAndDecryptThroughS3
                  Effect: Allow
                  Action: ["kms:GenerateDataKey", "kms:Decrypt"]
                  Resource: {"Fn::GetAtt": [RetentionKey, Arn]}
                  Condition:
                    StringEquals:
                      kms:ViaService: {"Fn::Sub": "s3.${AWS::Region}.${AWS::URLSuffix}"}

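        # A guard, not a real wait. When NamedAfterDigest is false, Fn::Select asks
        # for index 1 of a one-item list, so CloudFormation fails the operation.
        StackNameCheck: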
          Type: AWS::CloudFormation::WaitConditionHandle
          Metadata:
            Check: {"Fn::Select": [1, {"Fn::If": [NamedAfterDigest, [a, b], [a]]}]}

      Outputs:
        BucketName:
          Description: The bucket.
          Value:
            Ref: RetentionBucket
        BucketRegion:
          Description: The region of the bucket and key.
          Value:
            Ref: AWS::Region
        KeyArn:
          Description: The KMS key that encrypts the bucket.
          Value:
            Fn::GetAtt: [RetentionKey, Arn]
        IngestRoleArn:
          Description: The ingest role.
          Value:
            Fn::GetAtt: [IngestRole, Arn]
        ReadRoleArn:
          Description: The read role.
          Value:
            Fn::GetAtt: [ReadRole, Arn]
        MaintenanceRoleArn:
          Description: The maintenance role.
          Value:
            Fn::GetAtt: [MaintenanceRole, Arn]
        MediaErasureRoleArn:
          Description: The media-erasure role.
          Value:
            Fn::GetAtt: [MediaErasureRole, Arn]
        VerifyRoleArn:
          Description: The verifier role.
          Value:
            Fn::GetAtt: [VerifyRole, Arn]
        TemplateVersion:
          Description: The version of this file.
          Value: "2"
        TranscriptsRoleArn:
          Description: The transcripts role.
          Value:
            Fn::GetAtt: [TranscriptsRole, Arn]
        ReviewRoleArn:
          Description: The review role.
          Value:
            Fn::GetAtt: [ReviewRole, Arn]
      ```
    </File>
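
    The template's `Outputs` section reports the bucket, region, key, and role ARNs. The following is a minimal sketch for printing them after the stack is created, assuming the AWS CLI is installed and has credentials for the account that owns the stack. The function name `stack_outputs` is hypothetical.

    ```bash
    # Hypothetical helper: prints one "OutputKey<TAB>OutputValue" line per stack output.
    # Assumes the AWS CLI is installed and has credentials for the stack's account.
    stack_outputs() {
      local stack_name="$1" region="$2"
      aws cloudformation describe-stacks \
        --stack-name "$stack_name" \
        --region "$region" \
        --query 'Stacks[0].Outputs[].[OutputKey,OutputValue]' \
        --output text
    }
    ```

    Call it with the name and region that you created the stack with, for example `stack_outputs "<stack name>" us-east-1`.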
  </Tab>

  <Tab title="Terraform file">
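    The Terraform file derives a 20-character digest (`local.role_digest`) from the organization ID, the optional user profile ID, and the bucket name, and its bucket policy refuses `anthropic-efs-` roles that don't carry that digest. The following sketch reproduces both rules locally, assuming `sha256sum` is available (on macOS, `shasum -a 256` gives the same digest) and the standard `aws` partition. The function names and all example values are hypothetical, and shell patterns only approximate IAM's ARN matching.

    ```bash
    # Hypothetical helper: first 20 hex characters of sha256("<external id>/<bucket name>").
    role_digest() {
      local org="$1" bucket="$2" profile="${3:-}"
      local external_id="anthropic-efs:${org}"
      # A user profile ID, if given, becomes part of the external ID.
      if [ -n "$profile" ]; then
        external_id="${external_id}:${profile}"
      fi
      printf '%s/%s' "$external_id" "$bucket" | sha256sum | cut -c1-20
    }

    # Hypothetical helper: succeeds if either role-name Deny statement matches the ARN.
    # Assumes the standard aws partition.
    role_is_refused() {
      local arn="$1" account="$2" digest="$3"
      case "$arn" in
        # NoAnthropicRoleUnderAPath
        arn:aws:iam::*:role/*/anthropic-efs-*) return 0 ;;
        # The ArnNotLike exception: this account and this bucket's digest
        "arn:aws:iam::${account}:role/anthropic-efs-${digest}-"*) return 1 ;;
        # OnlyThisStacksAnthropicRoles
        arn:aws:iam::*:role/anthropic-efs-*) return 0 ;;
        *) return 1 ;;
      esac
    }

    # Example values only.
    digest=$(role_digest example-org example-bucket uprof_example)
    echo "Role name prefix: anthropic-efs-${digest}-"
    ```

    Changing any of the three inputs changes the digest, which is why a later apply must use the same values.
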
    <File filename="customer-bucket-setup.tf">
      ```hcl
      # A copy for reading, from Anthropic's documentation. Don't deploy it: o-xxxxxxxxxx stands in for Anthropic's AWS organization ID. Use the file that the Claude Console gives you.
      # Anthropic storage setup (Terraform): one bucket for retained data, transcripts
      # and review files.
      # Documentation:
      # https://platform.claude.com/docs/en/manage-claude/enterprise-frontier-safeguards/external-storage
      #
      # The commands below are for bash or zsh. In PowerShell, first run
      # $env:AWS_REGION = "us-east-1", with your region in place of us-east-1, leave
      # AWS_REGION=... off each terraform command, and make each backslash a backtick.
      #
      # Apply it with Terraform 1.5 or later and AWS provider 5.x or 6.x, with
      # credentials for the AWS account that will own the bucket, from a directory
      # that holds only this file, one directory for each bucket. Apply the file as it
      # is. The bucket and key are created in the region that AWS_REGION sets. This
      # command sets us-east-1, which Anthropic recommends; if the Console's command
      # names another region, use that one:
      #   terraform init
      #   AWS_REGION=us-east-1 terraform apply -var "bucket_name=<bucket name>" \
      #     -var "organization_id=<organization id>" -var "region=us-east-1"
      # Apply it in the AWS region shown in the Console's command. A bucket in any
      # region but the one entered in the Console fails "Test setup". The apply stops
      # without creating anything if your region is in AWS GovCloud (US), China or
      # another separate part of AWS, or if the bucket name is already taken, in your
      # AWS account or anyone else's.
      # Read every plan before you apply it.
      # When the apply finishes, press "Test setup" in the Console.
      #
      # If another company gave you the organization id, add
      # -var "user_profile_id=<your user profile ID, which that company has>" every
      # time, unless your copy has that value written in. A later apply with neither
      # stops before it changes anything.
      # Before you apply, give that company your AWS account's ID, the bucket's name
      # and the AWS region. Afterwards, tell it that you have applied: it, not you,
      # presses "Test setup". Where this file speaks of the Console or sends you to
      # Anthropic, turn to that company.
      # If you apply this for one of your own customers, pass that customer's
      # user_profile_id in the same way.
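      #
      # A minimal sketch of such an apply, assuming us-east-1, that saves the plan so
      # you can read it first. The file name setup.tfplan is an arbitrary example:
      #   AWS_REGION=us-east-1 terraform plan -out=setup.tfplan \
      #     -var "bucket_name=<bucket name>" -var "organization_id=<organization id>" \
      #     -var "region=us-east-1" -var "user_profile_id=<user profile ID>"
      #   AWS_REGION=us-east-1 terraform apply setup.tfplan
      # A saved plan applies without asking for confirmation, so read it before you
      # run the second command.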
      #
      # "Test setup", and later checks, read the bucket's configuration, try the
      # roles (some tries are meant to be refused), and write, read and delete one
      # small test object under verify/ or safeguards-data/verify/.
      # The check for transcripts writes and deletes one under transcripts/test-setup/.
      #
      # transcripts_expiry_days and review_expiry_days have defaults. To set the
      # second, see its description and add -var "review_expiry_days=<days>".
      # When you apply again, use the same region and the same values. Only
      # review_expiry_days may change, and transcripts_expiry_days if Anthropic gives
      # you another number. The role names hold 20 characters made from
      # organization_id, user_profile_id and bucket_name. If either id changes, the
      # apply stops and says why. Forcing the change replaces the roles: once "Test
      # setup" has passed, Anthropic can then no longer reach your bucket.
      # Do not apply this file in a directory where you applied an older file. If the
      # role names in your Terraform outputs lack those 20 characters, as
      # anthropic-efs-ingest does, the apply would delete those roles and cut off
      # Anthropic's access to that bucket. Leave those roles as they are and contact
      # Anthropic.
      # Do not edit the bucket configuration, the bucket policy, the key's policy, the
      # roles or their policies after applying, except to set review_expiry_days.
      #
      # To let your own users read transcripts and review files, allow them, in their
      # own IAM policies, s3:GetObject under transcripts/ and the review folders,
      # s3:ListBucket limited to those folders by an s3:prefix condition, and
      # kms:Decrypt on the key. The key also encrypts the files of retained data, so
      # give them no S3 grant on other folders. Nothing this file creates needs to
      # change for that. To read a file's earlier versions, they also need
      # s3:GetObjectVersion and s3:ListBucketVersions, with the same limits. To write
      # responses, they also need s3:PutObject on review-responses/* and
      # kms:GenerateDataKey and kms:Decrypt on the key. Write responses under
      # review-responses/ with the bucket's default encryption: Anthropic cannot read
      # one under another KMS key.
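      #
      # A minimal sketch of the read-only grant, assuming the AWS CLI and users in
      # this AWS account. The policy name example-review-reader is hypothetical:
      #   aws iam create-policy --policy-name example-review-reader --policy-document '{
      #     "Version": "2012-10-17",
      #     "Statement": [
      #       {"Effect": "Allow", "Action": "s3:GetObject", "Resource": [
      #         "arn:aws:s3:::<bucket name>/transcripts/*",
      #         "arn:aws:s3:::<bucket name>/review-cases/*",
      #         "arn:aws:s3:::<bucket name>/review-responses/*",
      #         "arn:aws:s3:::<bucket name>/review-summaries/*",
      #         "arn:aws:s3:::<bucket name>/review-notices/*"]},
      #       {"Effect": "Allow", "Action": "s3:ListBucket",
      #        "Resource": "arn:aws:s3:::<bucket name>",
      #        "Condition": {"StringLike": {"s3:prefix": [
      #          "transcripts/*", "review-cases/*", "review-responses/*",
      #          "review-summaries/*", "review-notices/*"]}}},
      #       {"Effect": "Allow", "Action": "kms:Decrypt", "Resource": "<key ARN>"}
      #     ]
      #   }'
      # The key policy allows the account root, so an IAM policy in this account can
      # grant kms:Decrypt without a change to the key policy.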
      #
      # Anyone in this AWS account who can create IAM roles, or has wide S3 and KMS
      # rights, can read transcripts, review files and file metadata, delete files and
      # cut off Anthropic's access. Weigh that before you share the account.
      #
      # To record each delete that a role makes, turn on CloudTrail data events for
      # this bucket: an event names the role and its source identity. Lifecycle
      # expiry is not in those events.
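      #
      # One way to do that, assuming the AWS CLI and an existing trail used only for
      # this bucket (the command replaces the trail's current event selectors). It
      # logs object writes and deletes; the selector name is an arbitrary example:
      #   aws cloudtrail put-event-selectors --trail-name "<trail name>" \
      #     --advanced-event-selectors '[{
      #       "Name": "Writes and deletes in the bucket",
      #       "FieldSelectors": [
      #         {"Field": "eventCategory", "Equals": ["Data"]},
      #         {"Field": "resources.type", "Equals": ["AWS::S3::Object"]},
      #         {"Field": "readOnly", "Equals": ["false"]},
      #         {"Field": "resources.ARN", "StartsWith": ["arn:aws:s3:::<bucket name>/"]}
      #       ]
      #     }]'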
      #
      # The bucket policy refuses every IAM role whose name starts with
      # anthropic-efs-, except roles in this AWS account with no path whose names
      # start with anthropic-efs-, those 20 characters and a hyphen. If a role of
      # yours needs the bucket, such as the role that runs Terraform, keep
      # anthropic-efs- out of its name and path.
      #
      # The key, the bucket, its settings and its policy are marked
      # prevent_destroy: Terraform refuses any plan that deletes or replaces them,
      # terraform destroy included, as long as their blocks are in this file. If
      # you delete one of those blocks, the next apply destroys what it describes.
      # To stop managing them with Terraform but keep them, first run terraform
      # state rm on each of them.
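      # A sketch of that step, assuming the resource addresses in this file. With
      # -dry-run it only lists what it would remove from the state; check the list
      # against terraform state list, then run it again without -dry-run:
      #   terraform state rm -dry-run aws_kms_key.retention aws_s3_bucket.retention \
      #     aws_s3_bucket_ownership_controls.retention \
      #     aws_s3_bucket_public_access_block.retention \
      #     aws_s3_bucket_versioning.retention \
      #     aws_s3_bucket_server_side_encryption_configuration.retention \
      #     aws_s3_bucket_lifecycle_configuration.retention \
      #     aws_s3_bucket_inventory.slab aws_s3_bucket_inventory.media \
      #     aws_s3_bucket_inventory.safeguards_slab \
      #     aws_s3_bucket_inventory.safeguards_media aws_s3_bucket_policy.retention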
      #
      # To end Anthropic's access to this bucket, first read "Stop using your bucket"
      # in the documentation, then remove only the seven roles and their policies.
      # The bucket, its lifecycle rules and the key stay, so transcripts and review
      # files still expire. Retained data stays until you delete it. Use the same
      # values and the region you applied in (change us-east-1 here if you applied
      # elsewhere):
      #   AWS_REGION=us-east-1 terraform destroy "-target=aws_iam_role.anthropic" \
      #     "-target=aws_iam_role.transcripts_and_review" \
      #     -var "bucket_name=<bucket name>" -var "organization_id=<organization id>" \
      #     -var "region=us-east-1"
      # If you applied with user_profile_id, pass it here too.
      # Terraform's warnings about -target are expected here.
      # A later terraform apply with the same values creates them again.
      #
      # The role descriptions below name the folders at the top of the bucket; each
      # grant and rule for retained data holds under safeguards-data/ too.
      # Transcripts are under transcripts/. Review files are under review-cases/,
      # review-responses/, review-summaries/ and review-notices/.
      #
      # Every setup has all seven roles, used or not, so that a later choice of what
      # to keep in this bucket needs no update to the setup.

      terraform {
        required_version = ">= 1.5.0"
        required_providers {
          aws = {
            source = "hashicorp/aws"

            # Test any provider version outside this range first.
            version = ">= 5.0, <= 6.75.0"
          }
        }
      }

      variable "bucket_name" {
        type        = string
        description = "The name of the bucket this file creates in your account. If you entered a name in the Claude Console, use that one. If another company registers the bucket for you, use the name that you gave that company."
        validation {
          condition     = can(regex("^[a-z0-9][a-z0-9-]{1,61}[a-z0-9]$", var.bucket_name))
          error_message = "bucket_name must be an S3 bucket name of 3 to 63 lower-case letters, digits and hyphens, starting and ending with a letter or digit."
        }
      }

      variable "organization_id" {
        type        = string
        description = "The Anthropic organization id, not your AWS Organizations id, copied exactly from the Claude Console or as you were given it. If it differs, Anthropic cannot use the roles."
        validation {
          condition     = can(regex("^[a-z0-9]([a-z0-9._-]{0,126}[a-z0-9])?$", var.organization_id))
          error_message = "organization_id must be 1 to 128 lower-case letters, digits, \".\", \"_\" and \"-\", starting and ending with a letter or digit."
        }
      }

      variable "region" {
        type        = string
        description = "The AWS region of the bucket, as the Console's command gives it. The apply stops if AWS_REGION or your AWS profile sets another region."
        validation {
          condition     = can(regex("^[a-z]{2}(-[a-z]+)+-[0-9]+$", var.region))
          error_message = "region must be the name of an AWS region, such as us-east-1."
        }
      }

      variable "user_profile_id" {
        type        = string
        default     = ""
        description = "Leave this empty unless the bucket is for one customer of a company that offers Claude to its own customers. For such a bucket, pass that customer's user profile ID, which starts with \"uprof_\" and which that company has, every time you apply, and do not apply without it. With a value, the roles accept only the calls that Anthropic makes for that customer. Left empty, they accept the calls that it makes for the whole organization that organization_id names, which can include that company's other customers. That company registers the bucket and tests the setup: before the apply it needs the AWS account's ID, the bucket's name and the AWS region, and afterwards it needs to be told that the apply is done."
        validation {
          condition     = can(regex("^(uprof_[A-Za-z0-9_]{1,58})?$", var.user_profile_id))
          error_message = "user_profile_id must be empty, or \"uprof_\" followed by 1 to 58 letters, digits and \"_\"."
        }
      }

      variable "transcripts_expiry_days" {
        type        = number
        default     = 28
        description = "The number of days after which a transcript expires. A review summary expires after the same number of days, or after review_expiry_days if that is shorter. Keep the default unless Anthropic gives you another number. An expired file becomes a noncurrent version, which expires 3 days later."
        validation {
          condition     = var.transcripts_expiry_days >= 1 && var.transcripts_expiry_days <= 28 && floor(var.transcripts_expiry_days) == var.transcripts_expiry_days
          error_message = "transcripts_expiry_days must be a whole number of days from 1 to 28."
        }
      }

      variable "review_expiry_days" {
        type        = number
        default     = 2555
        description = "The number of days after which a review file expires, counted from the time it is written or replaced. Review files are cases, summaries, notices and your own responses. The default is about 7 years. You can set another number, up to 9999. Set it at least 8 days longer than the time to respond to a case (ask Anthropic for it): a file expires even if its review is not complete. A new number also applies to the files already in the bucket, so a lower number can expire older files and remove earlier versions. Every object whose name starts with review- expires; a summary expires after transcripts_expiry_days if that is shorter. An expired, replaced or deleted file stays as a noncurrent version for the same number of days again (at most 3 for a summary), so you can read a case's earlier versions. To remove a file at once, delete all its versions."
        validation {
          condition     = var.review_expiry_days >= 1 && var.review_expiry_days <= 9999 && floor(var.review_expiry_days) == var.review_expiry_days
          error_message = "review_expiry_days must be a whole number of days from 1 to 9999."
        }
      }
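
      # A sketch of removing one review file at once, assuming the AWS CLI and
      # credentials allowed to list and delete versions. The first command lists each
      # version and delete marker. --prefix also matches longer keys, so check the key
      # column, then run the second command once for each version ID of that file:
      #   aws s3api list-object-versions --bucket "<bucket name>" --prefix "<key>" \
      #     --query '[Versions, DeleteMarkers][].[Key, VersionId]' --output text
      #   aws s3api delete-object --bucket "<bucket name>" --key "<key>" \
      #     --version-id "<version ID>"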

      data "aws_caller_identity" "current" {}
      data "aws_partition" "current" {}
      data "aws_region" "current" {}

      locals {
        anthropic_account_id          = "804820989669"
        anthropic_aws_organization_id = "o-xxxxxxxxxx"

        template_version = "2"

        account_id = data.aws_caller_identity.current.account_id
        partition  = data.aws_partition.current.partition

        region     = aws_s3_bucket.retention.region
        url_suffix = data.aws_partition.current.dns_suffix

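        # The endpoint has the form ec2.<region>.amazonaws.com, so its second part is
        # the region that the AWS provider is set to.
        provider_region = split(".", data.aws_region.current.endpoint)[1]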

        bucket_arn  = "arn:${local.partition}:s3:::${var.bucket_name}"
        external_id = var.user_profile_id == "" ? "anthropic-efs:${var.organization_id}" : "anthropic-efs:${var.organization_id}:${var.user_profile_id}"
        # Makes the role names this bucket's own. Do not change this line.
        role_digest = substr(sha256("${local.external_id}/${var.bucket_name}"), 0, 20)

        anthropic_root  = "arn:aws:iam::${local.anthropic_account_id}:root"
        anthropic_role  = "arn:aws:iam::${local.anthropic_account_id}:role"
        storage_callers = "arn:aws:iam::${local.anthropic_account_id}:role/anthropic-storage-broker-*"
        review_callers  = "arn:aws:iam::${local.anthropic_account_id}:role/anthropic-review-broker-*"

        # Matches any role under a path in Anthropic's AWS account.
        pathed_roles = "arn:aws:iam::${local.anthropic_account_id}:role/*/*"

        s3_via_service   = "s3.${local.region}.${local.url_suffix}"
        inventory_fields = ["Size", "LastModifiedDate", "ETag", "StorageClass", "IsMultipartUploaded", "EncryptionStatus"]

        roles = {
          "ingest" = {
            description       = "Anthropic writes retained data under slab/ and media/ through this role."
            source_identities = ["anthropic-efs-ingest"]
          }
          "read" = {
            description       = "Anthropic reads under slab/, media/ and slab-manifest/ through this role, and lists those three prefixes."
            source_identities = ["anthropic-efs-read"]
          }
          "maintenance" = {
            description       = "Anthropic's maintenance reads, writes and soft-deletes objects under slab/, media/ and slab-manifest/ through this role, and reads the bucket's inventory reports under inventory/; it never removes an object version."
            source_identities = ["anthropic-efs-maint-manifest", "anthropic-efs-maint-rewrite", "anthropic-efs-maint-reclaim", "anthropic-efs-maint-backstop"]
          }
          "media-erasure" = {
            description       = "Anthropic's media purge lists media/ and permanently deletes object versions under it through this role, and nothing else."
            source_identities = ["anthropic-efs-purge"]
          }
          "verify" = {
            description       = "Anthropic's verifier writes, reads and deletes test objects under verify/ through this role, reads the bucket configuration, and may read the inventory report manifests under inventory/."
            source_identities = ["anthropic-efs-verify"]
          }
        }

        transcripts_and_review_roles = {
          "transcripts" = {
            description       = "Anthropic writes transcripts under transcripts/ through this role, and lists and permanently deletes them there; it cannot read one."
            source_identities = ["anthropic-efs-transcripts", "anthropic-efs-transcripts-removal", "anthropic-efs-transcripts-check"]
            caller_pattern    = local.storage_callers
            removal_identity  = "anthropic-efs-transcripts-removal"
            removal_callers   = ["${local.anthropic_role}/anthropic-storage-broker-transcripts"]
          }
          # One role writes cases and reads your responses. Anthropic names each
          # session's job in its source identity, which CloudTrail records. Only the
          # identity anthropic-efs-review-removal can delete, and its only S3 actions
          # are to list versions and delete. Each of the other two identities holds
          # all the role's other grants.
          "review" = {
            description       = "Anthropic writes, reads and lists review cases, writes summaries and notices, and reads and lists your responses through this role. A session with source identity anthropic-efs-review-removal can only list and permanently delete review cases, summaries and notices. This role cannot read a transcript, or write, change or delete your responses."
            source_identities = ["anthropic-efs-review-cases", "anthropic-efs-review-responses", "anthropic-efs-review-removal"]
            caller_pattern    = local.review_callers
            removal_identity  = "anthropic-efs-review-removal"
            removal_callers   = ["${local.anthropic_role}/anthropic-review-broker-cases", "${local.anthropic_role}/anthropic-review-broker-aws"]
          }
        }

        bucket_configuration_reads = [
          "s3:GetBucketLocation",
          "s3:GetBucketVersioning",
          "s3:GetLifecycleConfiguration",
          "s3:GetEncryptionConfiguration",
          "s3:GetBucketPublicAccessBlock",
          "s3:GetBucketOwnershipControls",
          "s3:GetBucketObjectLockConfiguration",
          "s3:GetBucketRequestPayment",
          "s3:GetReplicationConfiguration",
          "s3:GetMetricsConfiguration",
          "s3:GetInventoryConfiguration",
          "s3:GetBucketPolicy",
        ]
      }

      # The KMS key that encrypts the bucket.
      resource "aws_kms_key" "retention" {
        depends_on = [aws_s3_bucket.retention]

        description              = "Encryption key for the bucket ${var.bucket_name}"
        is_enabled               = true
        enable_key_rotation      = true
        customer_master_key_spec = "SYMMETRIC_DEFAULT"
        key_usage                = "ENCRYPT_DECRYPT"
        deletion_window_in_days  = 30

        policy = jsonencode({
          Version = "2012-10-17"
          Statement = [
            {
              Sid       = "AccountRootAdministersTheKey"
              Effect    = "Allow"
              Principal = { AWS = "arn:${local.partition}:iam::${local.account_id}:root" }
              Action    = "kms:*"
              Resource  = "*"
            },
            {
              Sid       = "S3InventoryEncryptsReportsWithTheKey"
              Effect    = "Allow"
              Principal = { Service = "s3.amazonaws.com" }
              Action    = "kms:GenerateDataKey"
              Resource  = "*"
              Condition = {
                StringEquals = { "aws:SourceAccount" = local.account_id }
                ArnLike      = { "aws:SourceArn" = local.bucket_arn }
              }
            },
          ]
        })

        lifecycle {
          prevent_destroy = true
        }
      }

      # The bucket.
      resource "aws_s3_bucket" "retention" {
        bucket              = var.bucket_name
        force_destroy       = false
        object_lock_enabled = false
        tags                = { "anthropic-efs-template-version" = local.template_version }

        lifecycle {
          prevent_destroy = true

          precondition {
            condition     = data.aws_partition.current.partition == "aws"
            error_message = "Your AWS region is in AWS GovCloud (US), China or another separate part of AWS. This file works only in the standard AWS regions, because the Anthropic AWS account that its IAM roles trust exists only there. Nothing was changed. With credentials for a standard AWS account, run the command again with AWS_REGION set to the region you applied in before or, for a first apply, to the region in the Console's command. If you have no command from the Console, use AWS_REGION=us-east-1, which Anthropic recommends."
          }
          precondition {
            condition     = local.provider_region == var.region
            error_message = "Your AWS provider is set to the region ${local.provider_region}, but the region variable is ${var.region}. Nothing was changed. Set AWS_REGION and the region variable to the region you applied in before or, for a first apply, to the region in the Console's command. If you have no command from the Console, use us-east-1, which Anthropic recommends."
          }
        }
      }

      # The bucket's object ownership.
      resource "aws_s3_bucket_ownership_controls" "retention" {
        bucket = aws_s3_bucket.retention.id
        rule {
          object_ownership = "BucketOwnerEnforced"
        }

        lifecycle {
          prevent_destroy = true
        }
      }

      # The bucket's block on public access.
      resource "aws_s3_bucket_public_access_block" "retention" {
        bucket                  = aws_s3_bucket.retention.id
        block_public_acls       = true
        block_public_policy     = true
        ignore_public_acls      = true
        restrict_public_buckets = true

        depends_on = [aws_s3_bucket_ownership_controls.retention]

        lifecycle {
          prevent_destroy = true
        }
      }

      # The bucket's versioning.
      resource "aws_s3_bucket_versioning" "retention" {
        bucket = aws_s3_bucket.retention.id
        versioning_configuration {
          status = "Enabled"
        }

        depends_on = [aws_s3_bucket_public_access_block.retention]

        lifecycle {
          prevent_destroy = true
        }
      }

      # The bucket's default encryption.
      resource "aws_s3_bucket_server_side_encryption_configuration" "retention" {
        bucket = aws_s3_bucket.retention.id
        rule {
          bucket_key_enabled = true
          apply_server_side_encryption_by_default {
            sse_algorithm     = "aws:kms"
            kms_master_key_id = aws_kms_key.retention.arn
          }
        }

        depends_on = [aws_s3_bucket_versioning.retention]

        lifecycle {
          prevent_destroy = true
        }
      }

      # The bucket's lifecycle rules. Keep them as written: a bucket that lacks one of
      # the required rules, or adds an expiry rule, fails "Test setup" or a later check.
      resource "aws_s3_bucket_lifecycle_configuration" "retention" {
        bucket = aws_s3_bucket.retention.id

        rule {
          id     = "anthropic-slab-noncurrent-expiry"
          status = "Enabled"
          filter {
            prefix = "slab/"
          }
          noncurrent_version_expiration {
            noncurrent_days = 3
          }
        }

        rule {
          id     = "anthropic-media-noncurrent-expiry"
          status = "Enabled"
          filter {
            prefix = "media/"
          }
          noncurrent_version_expiration {
            noncurrent_days = 3
          }
        }

        rule {
          id     = "anthropic-abort-incomplete-multipart"
          status = "Enabled"
          filter {}
          abort_incomplete_multipart_upload {
            days_after_initiation = 7
          }
        }

        rule {
          id     = "anthropic-inventory-report-expiry"
          status = "Enabled"
          filter {
            prefix = "inventory/"
          }
          expiration {
            days = 14
          }
          noncurrent_version_expiration {
            noncurrent_days = 3
          }
        }

        rule {
          id     = "anthropic-safeguards-slab-noncurrent-expiry"
          status = "Enabled"
          filter {
            prefix = "safeguards-data/slab/"
          }
          noncurrent_version_expiration {
            noncurrent_days = 3
          }
        }

        rule {
          id     = "anthropic-safeguards-media-noncurrent-expiry"
          status = "Enabled"
          filter {
            prefix = "safeguards-data/media/"
          }
          noncurrent_version_expiration {
            noncurrent_days = 3
          }
        }

        rule {
          id     = "anthropic-safeguards-inventory-report-expiry"
          status = "Enabled"
          filter {
            prefix = "safeguards-data/inventory/"
          }
          expiration {
            days = 14
          }
          noncurrent_version_expiration {
            noncurrent_days = 3
          }
        }

        rule {
          id     = "anthropic-expire-delete-markers"
          status = "Enabled"
          filter {}
          expiration {
            expired_object_delete_marker = true
          }
        }

        rule {
          id     = "anthropic-efs-transcripts-expiry"
          status = "Enabled"
          filter {
            prefix = "transcripts/"
          }
          expiration {
            days = var.transcripts_expiry_days
          }
          noncurrent_version_expiration {
            noncurrent_days = 3
          }
        }

        rule {
          id     = "anthropic-efs-review-expiry"
          status = "Enabled"
          filter {
            prefix = "review-"
          }
          expiration {
            days = var.review_expiry_days
          }
          noncurrent_version_expiration {
            noncurrent_days = var.review_expiry_days
          }
        }

        rule {
          id     = "anthropic-efs-review-summaries-expiry"
          status = "Enabled"
          filter {
            prefix = "review-summaries/"
          }
          expiration {
            days = var.transcripts_expiry_days
          }
          noncurrent_version_expiration {
            noncurrent_days = 3
          }
        }

        depends_on = [aws_s3_bucket_server_side_encryption_configuration.retention]

        lifecycle {
          prevent_destroy = true
        }
      }

      # S3 Inventory of slab/.
      resource "aws_s3_bucket_inventory" "slab" {
        bucket                   = aws_s3_bucket.retention.id
        name                     = "anthropic-slab"
        enabled                  = true
        included_object_versions = "All"
        optional_fields          = local.inventory_fields
        schedule {
          frequency = "Daily"
        }
        filter {
          prefix = "slab/"
        }
        destination {
          bucket {
            account_id = local.account_id
            bucket_arn = local.bucket_arn
            format     = "Parquet"
            prefix     = "inventory"
          }
        }

        depends_on = [aws_s3_bucket_lifecycle_configuration.retention]

        lifecycle {
          prevent_destroy = true
        }
      }

      # S3 Inventory of media/.
      resource "aws_s3_bucket_inventory" "media" {
        bucket                   = aws_s3_bucket.retention.id
        name                     = "anthropic-media"
        enabled                  = true
        included_object_versions = "All"
        optional_fields          = local.inventory_fields
        schedule {
          frequency = "Daily"
        }
        filter {
          prefix = "media/"
        }
        destination {
          bucket {
            account_id = local.account_id
            bucket_arn = local.bucket_arn
            format     = "Parquet"
            prefix     = "inventory"
          }
        }

        depends_on = [aws_s3_bucket_inventory.slab]

        lifecycle {
          prevent_destroy = true
        }
      }

      # S3 Inventory of safeguards-data/slab/.
      resource "aws_s3_bucket_inventory" "safeguards_slab" {
        bucket                   = aws_s3_bucket.retention.id
        name                     = "anthropic-safeguards-slab"
        enabled                  = true
        included_object_versions = "All"
        optional_fields          = local.inventory_fields
        schedule {
          frequency = "Daily"
        }
        filter {
          prefix = "safeguards-data/slab/"
        }
        destination {
          bucket {
            account_id = local.account_id
            bucket_arn = local.bucket_arn
            format     = "Parquet"
            prefix     = "safeguards-data/inventory"
          }
        }

        depends_on = [aws_s3_bucket_inventory.media]

        lifecycle {
          prevent_destroy = true
        }
      }

      # S3 Inventory of safeguards-data/media/.
      resource "aws_s3_bucket_inventory" "safeguards_media" {
        bucket                   = aws_s3_bucket.retention.id
        name                     = "anthropic-safeguards-media"
        enabled                  = true
        included_object_versions = "All"
        optional_fields          = local.inventory_fields
        schedule {
          frequency = "Daily"
        }
        filter {
          prefix = "safeguards-data/media/"
        }
        destination {
          bucket {
            account_id = local.account_id
            bucket_arn = local.bucket_arn
            format     = "Parquet"
            prefix     = "safeguards-data/inventory"
          }
        }

        depends_on = [aws_s3_bucket_inventory.safeguards_slab]

        lifecycle {
          prevent_destroy = true
        }
      }

      # Creates nothing in AWS. It keeps the first apply's ids in the Terraform state,
      # for the check at the end of the bucket policy.
      resource "terraform_data" "first_external_id" {
        depends_on = [aws_s3_bucket.retention]

        input = local.external_id
        lifecycle {
          ignore_changes = [input]
        }
      }

      # The bucket policy. While NobodyHardDeletesSlabVersions stands, no request can
      # permanently delete a version under slab/ or safeguards-data/slab/; the
      # lifecycle rules still remove versions. To empty the bucket, remove that
      # statement first.
      resource "aws_s3_bucket_policy" "retention" {
        bucket = aws_s3_bucket.retention.id
        policy = jsonencode({
          Version = "2012-10-17"
          Statement = [
            {
              Sid       = "NobodyHardDeletesSlabVersions"
              Effect    = "Deny"
              Principal = "*"
              Action    = "s3:DeleteObjectVersion"
              Resource  = ["${local.bucket_arn}/slab/*", "${local.bucket_arn}/safeguards-data/slab/*"]
            },
            # The next two statements refuse IAM roles named anthropic-efs-*, except roles
            # in this AWS account with no path that fit the pattern under ArnNotLike.
            {
              Sid       = "OnlyThisStacksAnthropicRoles"
              Effect    = "Deny"
              Principal = "*"
              Action    = "s3:*"
              Resource  = [local.bucket_arn, "${local.bucket_arn}/*"]
              Condition = {
                ArnLike    = { "aws:PrincipalArn" = "arn:${local.partition}:iam::*:role/anthropic-efs-*" }
                ArnNotLike = { "aws:PrincipalArn" = "arn:${local.partition}:iam::${local.account_id}:role/anthropic-efs-${local.role_digest}-*" }
              }
            },
            {
              Sid       = "NoAnthropicRoleUnderAPath"
              Effect    = "Deny"
              Principal = "*"
              Action    = "s3:*"
              Resource  = [local.bucket_arn, "${local.bucket_arn}/*"]
              Condition = {
                ArnLike = { "aws:PrincipalArn" = "arn:${local.partition}:iam::*:role/*/anthropic-efs-*" }
              }
            },
            # Refuses any request that is not sent over TLS.
            {
              Sid       = "RequireTls"
              Effect    = "Deny"
              Principal = "*"
              Action    = "s3:*"
              Resource  = [local.bucket_arn, "${local.bucket_arn}/*"]
              Condition = {
                Bool = { "aws:SecureTransport" = "false" }
              }
            },
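            # Lets the S3 service write this bucket's inventory reports, and only on
            # behalf of this AWS account and this bucket.
            {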
              Sid       = "S3DeliversInventoryReports"
              Effect    = "Allow"
              Principal = { Service = "s3.amazonaws.com" }
              Action    = "s3:PutObject"
              Resource  = ["${local.bucket_arn}/inventory/*", "${local.bucket_arn}/safeguards-data/inventory/*"]
              Condition = {
                StringEquals = {
                  "aws:SourceAccount" = local.account_id
                  "s3:x-amz-acl"      = "bucket-owner-full-control"
                }
                ArnLike = { "aws:SourceArn" = local.bucket_arn }
              }
            },
          ]
        })

        depends_on = [aws_s3_bucket_inventory.safeguards_media]

        lifecycle {
          prevent_destroy = true

          precondition {
            condition     = terraform_data.first_external_id.output == local.external_id
            error_message = "organization_id or user_profile_id is not what this directory keeps from an earlier apply, so this apply would change the names of the roles and cut off Anthropic's access. Nothing was changed. The kept value is ${terraform_data.first_external_id.output} (the organization id follows the first colon, and the user profile ID, if any, follows the second). If that value is right, run the command again with those ids, and leave user_profile_id out if the value has no second colon. To change the value on purpose, pass the new values with -var and add \"-replace=terraform_data.first_external_id\" to the command."
          }
        }
      }

      # The five roles for retained data: ingest, read, maintenance, media-erasure,
      # and verify.
      resource "aws_iam_role" "anthropic" {
        for_each   = local.roles
        depends_on = [aws_s3_bucket_policy.retention]

        name        = "anthropic-efs-${local.role_digest}-${each.key}"
        description = each.value.description
        assume_role_policy = jsonencode({
          Version = "2012-10-17"
          Statement = [
            {
              Sid       = "AnthropicRolesAssumeWithExternalIdAndPurpose"
              Effect    = "Allow"
              Principal = { AWS = local.anthropic_root }
              Action    = "sts:AssumeRole"
              Condition = {
                StringEquals = {
                  "aws:PrincipalOrgID" = local.anthropic_aws_organization_id
                  "sts:ExternalId"     = local.external_id
                  "sts:SourceIdentity" = each.value.source_identities
                }
                ArnLike = {
                  "aws:PrincipalArn" = local.storage_callers
                }
              }
            },
            {
              Sid       = "AnthropicRolesNameTheirPurpose"
              Effect    = "Allow"
              Principal = { AWS = local.anthropic_root }
              Action    = "sts:SetSourceIdentity"
              Condition = {
                StringEquals = {
                  "aws:PrincipalOrgID" = local.anthropic_aws_organization_id
                  "sts:SourceIdentity" = each.value.source_identities
                }
                ArnLike = {
                  "aws:PrincipalArn" = local.storage_callers
                }
              }
            },
          ]
        })
      }

      # The policy of the role for writing.
      resource "aws_iam_role_policy" "ingest" {
        name = "anthropic-ingest"
        role = aws_iam_role.anthropic["ingest"].id
        policy = jsonencode({
          Version = "2012-10-17"
          Statement = [
            {
              Sid      = "WriteSlabAndMedia"
              Effect   = "Allow"
              Action   = ["s3:PutObject", "s3:AbortMultipartUpload", "s3:ListMultipartUploadParts"]
              Resource = ["${local.bucket_arn}/slab/*", "${local.bucket_arn}/safeguards-data/slab/*", "${local.bucket_arn}/media/*", "${local.bucket_arn}/safeguards-data/media/*"]
            },
            {
              Sid       = "EncryptThroughS3"
              Effect    = "Allow"
              Action    = ["kms:GenerateDataKey", "kms:Decrypt"]
              Resource  = aws_kms_key.retention.arn
              Condition = { StringEquals = { "kms:ViaService" = local.s3_via_service } }
            },
          ]
        })
      }

      # The policy of the role for reading.
      resource "aws_iam_role_policy" "read" {
        name = "anthropic-read"
        role = aws_iam_role.anthropic["read"].id
        policy = jsonencode({
          Version = "2012-10-17"
          Statement = [
            {
              Sid    = "ReadRetentionPrefixes"
              Effect = "Allow"
              Action = ["s3:GetObject", "s3:GetObjectVersion"]
              Resource = [
                "${local.bucket_arn}/slab/*",
                "${local.bucket_arn}/safeguards-data/slab/*",
                "${local.bucket_arn}/media/*",
                "${local.bucket_arn}/safeguards-data/media/*",
                "${local.bucket_arn}/slab-manifest/*",
                "${local.bucket_arn}/safeguards-data/slab-manifest/*",
              ]
            },
            {
              Sid       = "ListRetentionPrefixes"
              Effect    = "Allow"
              Action    = ["s3:ListBucket", "s3:ListBucketVersions"]
              Resource  = local.bucket_arn
              Condition = { StringLike = { "s3:prefix" = ["slab/*", "safeguards-data/slab/*", "media/*", "safeguards-data/media/*", "slab-manifest/*", "safeguards-data/slab-manifest/*"] } }
            },
            {
              Sid       = "DecryptThroughS3"
              Effect    = "Allow"
              Action    = ["kms:Decrypt"]
              Resource  = aws_kms_key.retention.arn
              Condition = { StringEquals = { "kms:ViaService" = local.s3_via_service } }
            },
          ]
        })
      }

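      # The policy of the role for maintenance. It grants s3:DeleteObject but not
      # s3:DeleteObjectVersion, so this role cannot permanently delete a version.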
      resource "aws_iam_role_policy" "maintenance" {
        name = "anthropic-maintenance"
        role = aws_iam_role.anthropic["maintenance"].id
        policy = jsonencode({
          Version = "2012-10-17"
          Statement = [
            {
              Sid    = "ReadWriteSoftDeleteRetentionPrefixes"
              Effect = "Allow"
              Action = [
                "s3:GetObject",
                "s3:GetObjectVersion",
                "s3:PutObject",
                "s3:DeleteObject",
                "s3:AbortMultipartUpload",
                "s3:ListMultipartUploadParts",
              ]
              Resource = [
                "${local.bucket_arn}/slab/*",
                "${local.bucket_arn}/safeguards-data/slab/*",
                "${local.bucket_arn}/media/*",
                "${local.bucket_arn}/safeguards-data/media/*",
                "${local.bucket_arn}/slab-manifest/*",
                "${local.bucket_arn}/safeguards-data/slab-manifest/*",
              ]
            },
            {
              Sid      = "ReadInventoryReports"
              Effect   = "Allow"
              Action   = "s3:GetObject"
              Resource = ["${local.bucket_arn}/inventory/*", "${local.bucket_arn}/safeguards-data/inventory/*"]
            },
            {
              Sid       = "ListRetentionPrefixes"
              Effect    = "Allow"
              Action    = "s3:ListBucket"
              Resource  = local.bucket_arn
              Condition = { StringLike = { "s3:prefix" = ["slab/*", "safeguards-data/slab/*", "media/*", "safeguards-data/media/*", "slab-manifest/*", "safeguards-data/slab-manifest/*", "inventory/*", "safeguards-data/inventory/*"] } }
            },
            {
              Sid      = "ReadBucketConfiguration"
              Effect   = "Allow"
              Action   = local.bucket_configuration_reads
              Resource = local.bucket_arn
            },
            # When this file was written, Anthropic did not make this call. It is
            # granted so that a later use needs no update.
            {
              Sid      = "ListUnfinishedMultipartUploads"
              Effect   = "Allow"
              Action   = "s3:ListBucketMultipartUploads"
              Resource = local.bucket_arn
            },
            {
              Sid       = "EncryptAndDecryptThroughS3"
              Effect    = "Allow"
              Action    = ["kms:GenerateDataKey", "kms:Decrypt"]
              Resource  = aws_kms_key.retention.arn
              Condition = { StringEquals = { "kms:ViaService" = local.s3_via_service } }
            },
          ]
        })
      }

      # The policy of the role for erasing media.
      resource "aws_iam_role_policy" "media_erasure" {
        name = "anthropic-media-erasure"
        role = aws_iam_role.anthropic["media-erasure"].id
        policy = jsonencode({
          Version = "2012-10-17"
          Statement = [
            {
              Sid       = "ListMediaVersions"
              Effect    = "Allow"
              Action    = "s3:ListBucketVersions"
              Resource  = local.bucket_arn
              Condition = { StringLike = { "s3:prefix" = ["media/*", "safeguards-data/media/*"] } }
            },
            {
              Sid      = "HardDeleteMediaVersions"
              Effect   = "Allow"
              Action   = "s3:DeleteObjectVersion"
              Resource = ["${local.bucket_arn}/media/*", "${local.bucket_arn}/safeguards-data/media/*"]
            },
          ]
        })
      }

      # The policy of the role for "Test setup" and later checks.
      resource "aws_iam_role_policy" "verify" {
        name = "anthropic-verify"
        role = aws_iam_role.anthropic["verify"].id
        policy = jsonencode({
          Version = "2012-10-17"
          Statement = [
            {
              Sid    = "ProbeUnderVerifyPrefix"
              Effect = "Allow"
              Action = [
                "s3:PutObject",
                "s3:GetObject",
                "s3:GetObjectVersion",
                "s3:DeleteObject",
                "s3:DeleteObjectVersion",
              ]
              Resource = ["${local.bucket_arn}/verify/*", "${local.bucket_arn}/safeguards-data/verify/*"]
            },
            {
              Sid       = "ListVerifyVersions"
              Effect    = "Allow"
              Action    = "s3:ListBucketVersions"
              Resource  = local.bucket_arn
              Condition = { StringLike = { "s3:prefix" = ["verify/*", "safeguards-data/verify/*"] } }
            },
            # When this file was written, Anthropic did not make this call. It is
            # granted so that a later use needs no update.
            {
              Sid    = "ReadInventoryManifests"
              Effect = "Allow"
              Action = "s3:GetObject"
              Resource = [
                "${local.bucket_arn}/inventory/*/manifest.json",
                "${local.bucket_arn}/safeguards-data/inventory/*/manifest.json",
                "${local.bucket_arn}/inventory/*/manifest.checksum",
                "${local.bucket_arn}/safeguards-data/inventory/*/manifest.checksum",
              ]
            },
            # When this file was written, Anthropic did not make this call. It is
            # granted so that a later use needs no update.
            {
              Sid       = "ListInventoryReports"
              Effect    = "Allow"
              Action    = "s3:ListBucket"
              Resource  = local.bucket_arn
              Condition = { StringLike = { "s3:prefix" = ["inventory/*", "safeguards-data/inventory/*"] } }
            },
            {
              Sid      = "ReadBucketConfiguration"
              Effect   = "Allow"
              Action   = local.bucket_configuration_reads
              Resource = local.bucket_arn
            },
            # When this file was written, Anthropic did not make this call. It is
            # granted so that a later use needs no update.
            {
              Sid      = "ReadBucketTags"
              Effect   = "Allow"
              Action   = "s3:GetBucketTagging"
              Resource = local.bucket_arn
            },
            # When this file was written, Anthropic did not make this call. It is
            # granted so that a later use needs no update.
            {
              Sid      = "ReadIntelligentTieringConfiguration"
              Effect   = "Allow"
              Action   = "s3:GetIntelligentTieringConfiguration"
              Resource = local.bucket_arn
            },
            {
              Sid       = "EncryptAndDecryptThroughS3"
              Effect    = "Allow"
              Action    = ["kms:GenerateDataKey", "kms:Decrypt"]
              Resource  = aws_kms_key.retention.arn
              Condition = { StringEquals = { "kms:ViaService" = local.s3_via_service } }
            },
            # When this file was written, Anthropic did not make this call. It is
            # granted so that a later use needs no update.
            {
              Sid      = "DescribeBucketKey"
              Effect   = "Allow"
              Action   = "kms:DescribeKey"
              Resource = aws_kms_key.retention.arn
            },
          ]
        })
      }

      # The transcripts and review roles. A destroy of the other five removes them too.
      resource "aws_iam_role" "transcripts_and_review" {
        for_each   = local.transcripts_and_review_roles
        depends_on = [aws_s3_bucket_policy.retention, aws_iam_role.anthropic]

        name        = "anthropic-efs-${local.role_digest}-${each.key}"
        description = each.value.description
        assume_role_policy = jsonencode({
          Version = "2012-10-17"
          Statement = [
            {
              Sid       = "AnthropicRolesAssumeWithExternalIdAndPurpose"
              Effect    = "Allow"
              Principal = { AWS = local.anthropic_root }
              Action    = "sts:AssumeRole"
              Condition = {
                StringEquals = {
                  "aws:PrincipalOrgID" = local.anthropic_aws_organization_id
                  "sts:ExternalId"     = local.external_id
                  "sts:SourceIdentity" = each.value.source_identities
                }
                ArnLike = {
                  "aws:PrincipalArn" = each.value.caller_pattern
                }
                ArnNotLike = {
                  "aws:PrincipalArn" = local.pathed_roles
                }
              }
            },
            {
              Sid       = "AnthropicRolesNameTheirPurpose"
              Effect    = "Allow"
              Principal = { AWS = local.anthropic_root }
              Action    = "sts:SetSourceIdentity"
              Condition = {
                StringEquals = {
                  "aws:PrincipalOrgID" = local.anthropic_aws_organization_id
                  "sts:SourceIdentity" = each.value.source_identities
                }
                ArnLike = {
                  "aws:PrincipalArn" = each.value.caller_pattern
                }
                ArnNotLike = {
                  "aws:PrincipalArn" = local.pathed_roles
                }
              }
            },
            # Only the callers in removal_callers may assume this role with the
            # removal source identity.
            {
              Sid       = "OnlyNamedRolesMayRemove"
              Effect    = "Deny"
              Principal = { AWS = "*" }
              Action    = "sts:AssumeRole"
              Condition = {
                ArnNotEquals = {
                  "aws:PrincipalArn" = each.value.removal_callers
                }
                StringEquals = {
                  "sts:SourceIdentity" = each.value.removal_identity
                }
              }
            },
          ]
        })
      }

      # The policy of the role for transcripts. A write must ask for SSE-KMS, name this
      # bucket's key by its full ARN and carry If-None-Match, so S3 refuses a write
      # onto a name that is taken.
      resource "aws_iam_role_policy" "transcripts" {
        name = "anthropic-efs-transcripts-${var.bucket_name}"
        role = aws_iam_role.transcripts_and_review["transcripts"].id
        policy = jsonencode({
          Version = "2012-10-17"
          Statement = [
            {
              Sid      = "TranscriptsWritesNamingTheKey"
              Effect   = "Allow"
              Action   = "s3:PutObject"
              Resource = "${local.bucket_arn}/transcripts/*"
              Condition = {
                StringEquals = {
                  "aws:SourceIdentity"                             = "anthropic-efs-transcripts"
                  "s3:x-amz-server-side-encryption"                = "aws:kms"
                  "s3:x-amz-server-side-encryption-aws-kms-key-id" = aws_kms_key.retention.arn
                }
                Null = { "s3:if-none-match" = "false" }
              }
            },
            {
              Sid      = "TranscriptsRemovalListsVersions"
              Effect   = "Allow"
              Action   = "s3:ListBucketVersions"
              Resource = local.bucket_arn
              Condition = {
                StringEquals = { "aws:SourceIdentity" = "anthropic-efs-transcripts-removal" }
                StringLike   = { "s3:prefix" = "transcripts/*" }
              }
            },
            {
              Sid       = "TranscriptsRemovalDeletesVersions"
              Effect    = "Allow"
              Action    = "s3:DeleteObjectVersion"
              Resource  = "${local.bucket_arn}/transcripts/*"
              Condition = { StringEquals = { "aws:SourceIdentity" = "anthropic-efs-transcripts-removal" } }
            },
            {
              Sid      = "SetupCheckWritesItsProbe"
              Effect   = "Allow"
              Action   = "s3:PutObject"
              Resource = "${local.bucket_arn}/transcripts/test-setup/*"
              Condition = {
                StringEquals = {
                  "aws:SourceIdentity"                             = "anthropic-efs-transcripts-check"
                  "s3:x-amz-server-side-encryption"                = "aws:kms"
                  "s3:x-amz-server-side-encryption-aws-kms-key-id" = aws_kms_key.retention.arn
                }
                Null = { "s3:if-none-match" = "false" }
              }
            },
            {
              Sid      = "SetupCheckListsItsProbe"
              Effect   = "Allow"
              Action   = "s3:ListBucketVersions"
              Resource = local.bucket_arn
              Condition = {
                StringEquals = { "aws:SourceIdentity" = "anthropic-efs-transcripts-check" }
                StringLike   = { "s3:prefix" = "transcripts/test-setup/*" }
              }
            },
            {
              Sid       = "SetupCheckRemovesItsProbe"
              Effect    = "Allow"
              Action    = ["s3:DeleteObject", "s3:DeleteObjectVersion"]
              Resource  = "${local.bucket_arn}/transcripts/test-setup/*"
              Condition = { StringEquals = { "aws:SourceIdentity" = "anthropic-efs-transcripts-check" } }
            },
            {
              Sid       = "EncryptAndDecryptThroughS3"
              Effect    = "Allow"
              Action    = ["kms:GenerateDataKey", "kms:Decrypt"]
              Resource  = aws_kms_key.retention.arn
              Condition = { StringEquals = { "kms:ViaService" = local.s3_via_service } }
            },
          ]
        })
      }

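      # The policy of the role for review files. In S3, a session whose source identity
      # is anthropic-efs-review-removal can only list and delete versions; every other
      # session gets the read, write, and list statements instead.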
      resource "aws_iam_role_policy" "review" {
        name = "anthropic-efs-review-${var.bucket_name}"
        role = aws_iam_role.transcripts_and_review["review"].id
        policy = jsonencode({
          Version = "2012-10-17"
          Statement = [
            {
              Sid      = "ReviewWritesCasesNamingTheKey"
              Effect   = "Allow"
              Action   = "s3:PutObject"
              Resource = "${local.bucket_arn}/review-cases/*"
              Condition = {
                StringEquals = {
                  "s3:x-amz-server-side-encryption"                = "aws:kms"
                  "s3:x-amz-server-side-encryption-aws-kms-key-id" = aws_kms_key.retention.arn
                }
                StringNotEquals = { "aws:SourceIdentity" = "anthropic-efs-review-removal" }
              }
            },
            {
              Sid       = "ReviewReadsCasesAndResponses"
              Effect    = "Allow"
              Action    = "s3:GetObject"
              Resource  = ["${local.bucket_arn}/review-cases/*", "${local.bucket_arn}/review-responses/*"]
              Condition = { StringNotEquals = { "aws:SourceIdentity" = "anthropic-efs-review-removal" } }
            },
            {
              Sid      = "ReviewListsCasesAndResponses"
              Effect   = "Allow"
              Action   = "s3:ListBucket"
              Resource = local.bucket_arn
              Condition = {
                StringLike      = { "s3:prefix" = ["review-cases/*", "review-responses/*"] }
                StringNotEquals = { "aws:SourceIdentity" = "anthropic-efs-review-removal" }
              }
            },
            {
              Sid      = "ReviewCreatesSummariesAndNotices"
              Effect   = "Allow"
              Action   = "s3:PutObject"
              Resource = ["${local.bucket_arn}/review-summaries/*", "${local.bucket_arn}/review-notices/*"]
              Condition = {
                StringEquals = {
                  "s3:x-amz-server-side-encryption"                = "aws:kms"
                  "s3:x-amz-server-side-encryption-aws-kms-key-id" = aws_kms_key.retention.arn
                }
                Null            = { "s3:if-none-match" = "false" }
                StringNotEquals = { "aws:SourceIdentity" = "anthropic-efs-review-removal" }
              }
            },
            {
              Sid      = "ReviewRemovalListsVersions"
              Effect   = "Allow"
              Action   = "s3:ListBucketVersions"
              Resource = local.bucket_arn
              Condition = {
                StringEquals = { "aws:SourceIdentity" = "anthropic-efs-review-removal" }
                StringLike   = { "s3:prefix" = ["review-cases/*", "review-summaries/*", "review-notices/*"] }
              }
            },
            {
              Sid    = "ReviewRemovalDeletesVersions"
              Effect = "Allow"
              Action = "s3:DeleteObjectVersion"
              Resource = [
                "${local.bucket_arn}/review-cases/*",
                "${local.bucket_arn}/review-summaries/*",
                "${local.bucket_arn}/review-notices/*",
              ]
              Condition = { StringEquals = { "aws:SourceIdentity" = "anthropic-efs-review-removal" } }
            },
            {
              Sid       = "EncryptAndDecryptThroughS3"
              Effect    = "Allow"
              Action    = ["kms:GenerateDataKey", "kms:Decrypt"]
              Resource  = aws_kms_key.retention.arn
              Condition = { StringEquals = { "kms:ViaService" = local.s3_via_service } }
            },
          ]
        })
      }

      output "BucketName" {
        description = "The bucket."
        value       = aws_s3_bucket.retention.id
      }

      output "BucketRegion" {
        description = "The region of the bucket and key."
        value       = local.region
      }

      output "KeyArn" {
        description = "The KMS key that encrypts the bucket."
        value       = aws_kms_key.retention.arn
      }

      output "IngestRoleArn" {
        description = "The ingest role."
        value       = aws_iam_role.anthropic["ingest"].arn
      }

      output "ReadRoleArn" {
        description = "The read role."
        value       = aws_iam_role.anthropic["read"].arn
      }

      output "MaintenanceRoleArn" {
        description = "The maintenance role."
        value       = aws_iam_role.anthropic["maintenance"].arn
      }

      output "MediaErasureRoleArn" {
        description = "The media-erasure role."
        value       = aws_iam_role.anthropic["media-erasure"].arn
      }

      output "VerifyRoleArn" {
        description = "The verifier role."
        value       = aws_iam_role.anthropic["verify"].arn
      }

      output "TranscriptsRoleArn" {
        description = "The transcripts role."
        value       = aws_iam_role.transcripts_and_review["transcripts"].arn
      }

      output "ReviewRoleArn" {
        description = "The review role."
        value       = aws_iam_role.transcripts_and_review["review"].arn
      }

      output "TemplateVersion" {
        description = "The version of this file."
        value       = local.template_version
      }
      ```
    </File>
  </Tab>
</Tabs>
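
The following sketch approximates how the bucket policy statements `OnlyThisStacksAnthropicRoles` and `NoAnthropicRoleUnderAPath` in the Terraform file treat a calling role. It assumes `ArnLike` compares the six colon-separated ARN parts one at a time, with `*` and `?` as wildcards. The helper names, account IDs, and digest are hypothetical, and the sketch does not replace IAM's own policy evaluation.

```python
import re


def arn_like(pattern: str, arn: str) -> bool:
    """Hypothetical helper: match each of the six ARN parts, with * and ? as wildcards."""
    pattern_parts, arn_parts = pattern.split(":", 5), arn.split(":", 5)
    if len(pattern_parts) != 6 or len(arn_parts) != 6:
        return False
    for part_pattern, part in zip(pattern_parts, arn_parts):
        regex = re.escape(part_pattern).replace(r"\*", ".*").replace(r"\?", ".")
        if not re.fullmatch(regex, part):
            return False
    return True


def denying_statements(arn: str, account_id: str, role_digest: str, partition: str = "aws") -> list:
    """Hypothetical helper: return the Sids of the role-name statements that deny this ARN."""
    denied = []
    own_roles = f"arn:{partition}:iam::{account_id}:role/anthropic-efs-{role_digest}-*"
    # Both conditions must hold for the first Deny: ArnLike and ArnNotLike.
    if arn_like(f"arn:{partition}:iam::*:role/anthropic-efs-*", arn) and not arn_like(own_roles, arn):
        denied.append("OnlyThisStacksAnthropicRoles")
    # The second Deny catches the same role names under any path.
    if arn_like(f"arn:{partition}:iam::*:role/*/anthropic-efs-*", arn):
        denied.append("NoAnthropicRoleUnderAPath")
    return denied


# Assumed example values, not real identifiers.
ACCOUNT, DIGEST = "111122223333", "abc123"
for role_arn in [
    "arn:aws:iam::111122223333:role/anthropic-efs-abc123-read",
    "arn:aws:iam::444455556666:role/anthropic-efs-abc123-read",
    "arn:aws:iam::111122223333:role/team/anthropic-efs-abc123-read",
]:
    print(role_arn, denying_statements(role_arn, ACCOUNT, DIGEST))
```

The second statement matters because a role under a path, such as `role/team/anthropic-efs-abc123-read`, does not match the first statement's `role/anthropic-efs-*` pattern.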
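
The transcripts role policy in the Terraform file allows a write only when the session's source identity, the object prefix, and the request headers all line up. This minimal sketch models the conditions of its two `s3:PutObject` statements and nothing else (no bucket policy, no key policy). The function name, key ARN, and object names are hypothetical.

```python
from typing import Optional


def allowing_write_statement(
    object_key: str, source_identity: str, headers: dict, key_arn: str
) -> Optional[str]:
    """Hypothetical helper: return the Sid that would allow this PutObject, or None."""
    headers = {name.lower(): value for name, value in headers.items()}
    names_the_key = (
        headers.get("x-amz-server-side-encryption") == "aws:kms"
        and headers.get("x-amz-server-side-encryption-aws-kms-key-id") == key_arn
    )
    # Null = "false" in the policy means the If-None-Match header must be present.
    if not names_the_key or "if-none-match" not in headers:
        return None
    if source_identity == "anthropic-efs-transcripts" and object_key.startswith("transcripts/"):
        return "TranscriptsWritesNamingTheKey"
    if source_identity == "anthropic-efs-transcripts-check" and object_key.startswith(
        "transcripts/test-setup/"
    ):
        return "SetupCheckWritesItsProbe"
    return None


# Assumed example values, not real identifiers.
KEY_ARN = "arn:aws:kms:us-east-1:111122223333:key/example-key-id"
HEADERS = {
    "x-amz-server-side-encryption": "aws:kms",
    "x-amz-server-side-encryption-aws-kms-key-id": KEY_ARN,
    "If-None-Match": "*",
}
print(allowing_write_statement("transcripts/example.json", "anthropic-efs-transcripts", HEADERS, KEY_ARN))
```

Because the condition is an exact string comparison with the key's ARN, a request that names the key in any other form would not match.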

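If the Terraform precondition on the bucket policy stops an apply, its error message prints the kept value, with the organization ID after the first colon and the user profile ID, if any, after the second. This sketch turns that value back into `-var` flags. The function name, `PREFIX`, and `ORG_ID` are placeholders, and it assumes you add the file's other variables, such as `bucket_name`, the same way you did before.

```python
import shlex


def var_flags(kept_value: str) -> list:
    """Hypothetical helper: build -var flags from the kept external ID."""
    parts = kept_value.split(":", 2)
    if len(parts) < 2 or not parts[1]:
        raise ValueError("expected an organization ID after the first colon")
    flags = ["-var", f"organization_id={parts[1]}"]
    # Leave user_profile_id out when the value has no second colon.
    if len(parts) == 3:
        flags += ["-var", f"user_profile_id={parts[2]}"]
    return flags


# PREFIX and ORG_ID are placeholders; copy the real value from the error message.
kept = "PREFIX:ORG_ID:uprof_011CZkZCu8hGbp5mYRQgUmz9"
command = shlex.join(["terraform", "apply", *var_flags(kept)])
print(command)
```

To change the IDs on purpose instead, the error message says to pass the new values with `-var` and add `-replace=terraform_data.first_external_id`.
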
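The Terraform file names all seven roles `anthropic-efs-<digest>-<role>` and exports their ARNs as outputs. As a rough sanity check after an apply, this sketch reads the JSON that `terraform output -json` prints (each output's value is under `value`) and confirms that the role ARNs share one account and one digest. The function name and the sample account ID and digest are hypothetical.

```python
import json

# Output name to role key, as defined in the Terraform file.
ROLE_OUTPUTS = {
    "IngestRoleArn": "ingest",
    "ReadRoleArn": "read",
    "MaintenanceRoleArn": "maintenance",
    "MediaErasureRoleArn": "media-erasure",
    "VerifyRoleArn": "verify",
    "TranscriptsRoleArn": "transcripts",
    "ReviewRoleArn": "review",
}


def shared_role_prefix(output_json: str) -> str:
    """Hypothetical helper: return the ARN prefix common to all seven roles."""
    outputs = json.loads(output_json)
    prefixes = set()
    for name, role_key in ROLE_OUTPUTS.items():
        arn, suffix = outputs[name]["value"], f"-{role_key}"
        if not arn.endswith(suffix):
            raise ValueError(f"{name} does not end with {suffix}")
        # What remains covers the partition, the account, and the digest.
        prefixes.add(arn[: -len(suffix)])
    if len(prefixes) != 1:
        raise ValueError(f"role ARNs do not share one prefix: {sorted(prefixes)}")
    return prefixes.pop()


# Assumed sample data standing in for real `terraform output -json` text.
sample = json.dumps({
    name: {"value": f"arn:aws:iam::111122223333:role/anthropic-efs-abc123-{role_key}"}
    for name, role_key in ROLE_OUTPUTS.items()
})
print(shared_role_prefix(sample))
```
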
## More on customer-held buckets

<CardGroup cols={2}>
  <Card title="Use a customer’s own bucket and key" icon="database" href="https://platform.claude.com/docs/en/manage-claude/enterprise-frontier-safeguards/platforms-customer-bucket">
    When it fits, and what your customer can see.
  </Card>

  <Card title="Set up a customer’s own bucket and key" icon="settings" href="https://platform.claude.com/docs/en/manage-claude/enterprise-frontier-safeguards/platforms-customer-bucket-set-up">
    Bucket, key, and linked workspace.
  </Card>
</CardGroup>