---
title: Enterprise Frontier Safeguards status fields and events
url: https://platform.claude.com/docs/en/manage-claude/enterprise-frontier-safeguards/platforms-status-fields-and-events
description: Look up a customer's status values, features, and status change events when you offer Enterprise Frontier Safeguards.
---

This page lists the [user profile](https://platform.claude.com/docs/en/manage-claude/enterprise-frontier-safeguards/platforms#how-it-works) field and the events that report your customers’ status in [Enterprise Frontier Safeguards (EFS)](https://platform.claude.com/docs/en/manage-claude/enterprise-frontier-safeguards/platforms).

## The `programs.efs` field

When you retrieve a customer’s user profile with `GET /v1/user_profiles/{id}`, their status is in `programs.efs` (csharp, go: `Programs.Efs`). Listing user profiles returns that field as `null` (python, rust: `None`; ruby: `nil`; java: `Optional.empty()`), so retrieve each profile individually to read its status.

(See `user_profile_efs_program` on `user_profiles` in [the API reference](https://platform.claude.com/docs/en/api/user_profiles#user_profile_efs_program).)
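
This minimal sketch retrieves one profile and reads `programs.efs` from the JSON response. It sends an access token in the `Authorization` header. The function names are hypothetical.

```python
import json
import urllib.parse
import urllib.request
from typing import Optional

API_BASE = "https://api.anthropic.com"


def build_profile_request(profile_id: str, access_token: str) -> urllib.request.Request:
    """Hypothetical helper: build GET /v1/user_profiles/{id}."""
    path = "/v1/user_profiles/" + urllib.parse.quote(profile_id, safe="")
    headers = {
        "Authorization": "Bearer " + access_token,
        "anthropic-version": "2026-10-21",
    }
    return urllib.request.Request(API_BASE + path, headers=headers)


def read_efs(profile: dict) -> Optional[dict]:
    """Hypothetical helper: return programs.efs, or None if it's null or absent."""
    programs = profile.get("programs") or {}
    return programs.get("efs")


def fetch_efs(profile_id: str, access_token: str) -> Optional[dict]:
    """Hypothetical helper: retrieve one profile and return its EFS field."""
    request = build_profile_request(profile_id, access_token)
    with urllib.request.urlopen(request, timeout=30) as response:
        return read_efs(json.load(response))
```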

For an approved user profile, `programs.efs` looks like this:

```json
{
  "status": "active",
  "features": {
    "data_retention_exemption": { "status": "active" },
    "cmek": { "status": "active" },
    "storage": { "status": "active" },
    "human_review_exemption": { "status": "active" }
  }
}
```

The `status` field is `pending`, `active`, or `rejected`, as [Wait for Anthropic’s approval](https://platform.claude.com/docs/en/manage-claude/enterprise-frontier-safeguards/platforms-onboard#check-status) explains.

The `features` field shows what the approval covers. Each feature’s `status` is `active` or `inactive`. Each feature lets the customer’s traffic use the following:

* `data_retention_exemption`: Models that normally [require data retention](https://platform.claude.com/docs/en/manage-claude/api-and-data-retention#model-specific-data-retention-requirements)
* `cmek`: An [encryption key that you or the customer holds](https://platform.claude.com/docs/en/manage-claude/enterprise-frontier-safeguards/customer-managed-keys)
* `storage`: A [bucket that you or the customer holds](https://platform.claude.com/docs/en/manage-claude/enterprise-frontier-safeguards/customer-owned-storage)
* `human_review_exemption`: A workspace with [Anthropic Human Review turned off](https://platform.claude.com/docs/en/manage-claude/enterprise-frontier-safeguards/human-review-and-access-transparency#turn-off-anthropic-human-review)
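
As a minimal sketch, you might check both levels of status before you rely on a feature. The helper names are hypothetical, and they treat a feature as approved only when the overall `status` and the feature’s own `status` are both `active`. An `active` feature isn’t necessarily set up or switched on, which is a separate step.

```python
from typing import Optional


def active_features(efs: Optional[dict]) -> set:
    """Hypothetical helper: names of the features this customer is approved for."""
    # No feature counts as approved here unless the overall status is active.
    if efs is None or efs.get("status") != "active":
        return set()
    features = efs.get("features") or {}
    return {
        name
        for name, feature in features.items()
        if feature.get("status") == "active"
    }


def is_approved(efs: Optional[dict], feature: str) -> bool:
    """Hypothetical helper: True if the named feature is reported as active."""
    return feature in active_features(efs)


# Illustrative value: approved overall, but with storage inactive.
example = {
    "status": "active",
    "features": {"cmek": {"status": "active"}, "storage": {"status": "inactive"}},
}
print(is_approved(example, "cmek"))  # True
print(is_approved(example, "storage"))  # False
```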

These rules apply to the field:

* For a customer you marked, all four features usually become `active` within seconds of approval, but activation can take a few minutes.
* A feature can become `inactive` while `programs.efs.status` (csharp, go: `Programs.Efs.Status`) stays `active`.
* A status change doesn’t always update the user profile’s `updated_at` (java, php: `updatedAt`; csharp, go: `UpdatedAt`), so don’t rely on that field to decide which customers to check again.
* The `programs.edc` field doesn’t apply. It reports [Enterprise Data Controls](https://platform.claude.com/docs/en/manage-claude/enterprise-frontier-safeguards/human-review-and-access-transparency#enterprise-data-controls), which you can’t offer to your customers.
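
Because a feature can change on its own and `updated_at` might not move, one way to detect a change is to compare the `programs.efs` value you stored with the one you just retrieved. This sketch assumes you keep the last value for each customer. The function names are hypothetical.

```python
from typing import Optional


def flatten(efs: Optional[dict]) -> dict:
    """Hypothetical helper: map the overall and per-feature statuses to flat keys."""
    if efs is None:
        return {}
    flat = {"status": efs.get("status")}
    for name, feature in (efs.get("features") or {}).items():
        flat[f"features.{name}"] = feature.get("status")
    return flat


def diff_efs(stored: Optional[dict], current: Optional[dict]) -> dict:
    """Hypothetical helper: return {key: (old, new)} for each status that differs."""
    old, new = flatten(stored), flatten(current)
    return {
        key: (old.get(key), new.get(key))
        for key in sorted(old.keys() | new.keys())
        if old.get(key) != new.get(key)
    }


# Illustrative values: the overall status stays active while cmek turns inactive.
before = {"status": "active", "features": {"cmek": {"status": "active"}}}
after = {"status": "active", "features": {"cmek": {"status": "inactive"}}}
print(diff_efs(before, after))  # {'features.cmek': ('active', 'inactive')}
```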

## Status change events

A `user_profile.program_status_updated` event means that a customer’s EFS status might have changed. For example, Anthropic sends one when it grants or withdraws approval, when a feature becomes `inactive`, or after you [end EFS for a customer](https://platform.claude.com/docs/en/manage-claude/enterprise-frontier-safeguards/platforms-offboard#remove-a-mark). To subscribe a webhook endpoint and act on each event, follow [Receive status change events](https://platform.claude.com/docs/en/manage-claude/enterprise-frontier-safeguards/platforms-manage-customers#receive-status-change-events).

The event carries no status, so retrieve the user profile to read it. The event’s `data.user_profile_id` identifies that profile:

```json
{
  "type": "event",
  "id": "whe_8c1d3e7a2f9b4d6e0a5c7f1b3d9e2a4c",
  "created_at": "2026-11-20T17:02:41Z",
  "data": {
    "type": "user_profile.program_status_updated",
    "user_profile_id": "uprof_011CZkZCu8hGbp5mYRQgUmz9",
    "id": "uprof_011CZkZCu8hGbp5mYRQgUmz9",
    "organization_id": "org_011CZkZBj9RsYd3wNcHvKq6t"
  }
}
```

You might get several events for one change, with different top-level `id` values, or an event with no visible change in `programs.efs` (csharp, go: `Programs.Efs`).
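
A handler can therefore treat each event as a prompt to retrieve the profile again and act only on a visible change. This minimal sketch assumes a hypothetical `fetch_efs` callable that retrieves a profile and returns `programs.efs`, and a hypothetical `store` that holds the last value for each profile. It leaves out any verification of the incoming webhook request.

```python
from typing import Callable, Optional

EVENT_TYPE = "user_profile.program_status_updated"


def handle_event(
    event: dict,
    fetch_efs: Callable[[str], Optional[dict]],  # Hypothetical: retrieves programs.efs
    store: dict,  # Hypothetical: last known programs.efs per profile ID
) -> bool:
    """Return True if the event revealed a change in programs.efs."""
    data = event["data"]
    if data["type"] != EVENT_TYPE:
        return False

    # The event has no status, so read the current value from the profile.
    profile_id = data["user_profile_id"]
    current = fetch_efs(profile_id)

    # Repeat events and events with no visible change match the stored value.
    if profile_id in store and store[profile_id] == current:
        return False

    store[profile_id] = current
    return True
```

Comparing values instead of top-level `id` values matters here, because several events for one change can carry different IDs.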

You get no event for these changes, so catch them with a [scheduled check](https://platform.claude.com/docs/en/manage-claude/enterprise-frontier-safeguards/platforms-manage-customers#respond-to-status-changes):

* A change to `pending` because you [mark a customer](https://platform.claude.com/docs/en/manage-claude/enterprise-frontier-safeguards/platforms-onboard#mark-eligible)
* A decline of a user profile that doesn’t have EFS approval
* A change before you register the webhook endpoint or while it’s disabled
* A change whose last delivery retry fails
* A user profile’s deletion
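
A scheduled check might look like this sketch, which retrieves every tracked profile one at a time because listing returns `programs.efs` as `null`. The `store`, `fetch_efs`, and `ProfileNotFound` names are hypothetical, and the sketch assumes your `fetch_efs` raises `ProfileNotFound` when a profile no longer exists.

```python
from typing import Callable, Optional


class ProfileNotFound(Exception):
    """Hypothetical: raised by fetch_efs when a profile was deleted."""


def scheduled_check(
    store: dict,  # Hypothetical: last known programs.efs per profile ID
    fetch_efs: Callable[[str], Optional[dict]],  # Hypothetical: retrieves programs.efs
) -> tuple:
    """Return (changed IDs, deleted IDs) and bring the store up to date."""
    changed, deleted = [], []
    # Iterate over a copy of the keys because the loop removes deleted profiles.
    for profile_id in list(store):
        try:
            current = fetch_efs(profile_id)
        except ProfileNotFound:
            deleted.append(profile_id)
            del store[profile_id]
            continue
        if current != store[profile_id]:
            changed.append(profile_id)
            store[profile_id] = current
    return changed, deleted
```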

## More on EFS for your customers

<CardGroup cols={3}>
  <Card title="Offer EFS to your customers" icon="shield" href="https://platform.claude.com/docs/en/manage-claude/enterprise-frontier-safeguards/platforms">
    How it works, and which path fits.
  </Card>

  <Card title="Set up your organization" icon="settings" href="https://platform.claude.com/docs/en/manage-claude/enterprise-frontier-safeguards/platforms-set-up">
    Terms, bucket, and workspaces, once.
  </Card>

  <Card title="Troubleshooting" icon="wrench" href="https://platform.claude.com/docs/en/manage-claude/enterprise-frontier-safeguards/platforms-troubleshooting">
    Refused changes, missing controls, and error codes.
  </Card>
</CardGroup>

## More reference

<CardGroup cols={2}>
  <Card title="Workspace and platform rules" icon="sitemap" href="https://platform.claude.com/docs/en/manage-claude/enterprise-frontier-safeguards/platforms-workspace-rules">
    Credentials, Access Transparency, and other platforms.
  </Card>

  <Card title="Bucket lookup and setup files" icon="file" href="https://platform.claude.com/docs/en/manage-claude/enterprise-frontier-safeguards/platforms-customer-bucket-setup-files">
    Find buckets, reuse a linked workspace, and review the files.
  </Card>
</CardGroup>