---
title: Workspace and platform rules for offering Enterprise Frontier Safeguards
url: https://platform.claude.com/docs/en/manage-claude/enterprise-frontier-safeguards/platforms-workspace-rules
description: Look up credentials, workspace choice, Access Transparency, existing workspaces, and other platforms when you offer Enterprise Frontier Safeguards.
---

This page lists the credential, workspace, and platform rules for offering [Enterprise Frontier Safeguards (EFS)](https://platform.claude.com/docs/en/manage-claude/enterprise-frontier-safeguards/platforms) to your customers.

## Credentials for onboarding calls

Onboarding calls are the user profile and eligibility list calls that [onboard a customer](https://platform.claude.com/docs/en/manage-claude/enterprise-frontier-safeguards/platforms-onboard). They work with a credential for any workspace in the organization that carries your customers’ traffic.

Use one of these credentials:

* **On your own machine:** [CLI sign-in](https://platform.claude.com/docs/en/cli-sdks-libraries/cli/authentication)
* **For a workload:** A [Workload Identity Federation](https://platform.claude.com/docs/en/manage-claude/workload-identity-federation#set-up-federation) token with the `workspace:developer` scope

## The workspace for a request

A Messages API request goes through the workspace that its credential acts on. A request sent through the wrong workspace can succeed without EFS, so a successful response doesn’t confirm that EFS applied. How you choose the workspace depends on the kind of credential:

* **CLI sign-in:** [Sign in under a CLI profile for that workspace](https://platform.claude.com/docs/en/cli-sdks-libraries/cli/authentication#switch-between-workspaces), activate it with `ant profile activate <profile>`, and confirm with `ant auth status`.
* **Federation token:** If your federation rule covers more than one workspace, set `workspace_id` in the [federation token exchange](https://platform.claude.com/docs/en/manage-claude/workload-identity-federation#authenticate-from-your-workload).
* **A credential for more than one workspace:** Choose the workspace with the `anthropic-workspace-id` header.
* **A Developer API key for one workspace:** The [key’s scope](https://platform.claude.com/docs/en/manage-claude/api-keys#scope) sets the workspace.
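
Because a wrong workspace doesn’t always cause an error, it can help to fail in your own code when a multi-workspace credential has no workspace set. The following minimal sketch builds a request without sending it. Only the `anthropic-workspace-id` header comes from this page. The endpoint, the version header, and bearer authentication follow the API overview. The function name, its parameters, and the placeholder values are hypothetical.

```python
import json
import urllib.request

# The Messages API endpoint.
MESSAGES_URL = "https://api.anthropic.com/v1/messages"


def build_messages_request(token, body, multi_workspace, workspace_id=None):
    """Hypothetical helper: build (but don't send) a Messages API request."""
    # Refuse to build the request if the workspace would be left unspecified.
    if multi_workspace and not workspace_id:
        raise ValueError("Set workspace_id for a multi-workspace credential")

    headers = {
        # The credential is sent as a bearer token.
        "authorization": f"Bearer {token}",
        # The latest API version.
        "anthropic-version": "2026-10-21",
        "content-type": "application/json",
    }
    # Name the workspace only when the credential covers more than one.
    if multi_workspace:
        headers["anthropic-workspace-id"] = workspace_id

    return urllib.request.Request(
        MESSAGES_URL,
        data=json.dumps(body).encode("utf-8"),
        headers=headers,
        method="POST",
    )


# Placeholder token, model, and workspace ID, for illustration only.
request = build_messages_request(
    token="TOKEN_PLACEHOLDER",
    body={
        "model": "MODEL_PLACEHOLDER",
        "max_tokens": 64,
        "messages": [{"role": "user", "content": "Hello"}],
    },
    multi_workspace=True,
    workspace_id="WORKSPACE_ID_PLACEHOLDER",
)
```

The check catches a missing workspace, not a wrong one, so keep the ID of your EFS workspace in reviewed configuration.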

## When and where Access Transparency turns on

Access Transparency is a Compliance API record of when Anthropic personnel access your data, limited to [what Access Transparency covers](https://platform.claude.com/docs/en/manage-claude/access-transparency#what-access-transparency-covers). Where this section differs from the [Access Transparency](https://platform.claude.com/docs/en/manage-claude/access-transparency) page or the EFS guide’s [Check Access Transparency](https://platform.claude.com/docs/en/manage-claude/enterprise-frontier-safeguards/human-review-and-access-transparency#check-access-transparency) section, follow the rules here.

These rules apply on Claude Platform, Claude Platform on AWS, and Claude Models on Google Cloud (Anthropic managed). Access Transparency turns on permanently for one workspace at a time in the organization that carries your customers’ traffic:

| Topic | Rule |
| ----- | ----- |
| What turns it on | Turning on EFS or turning off [Anthropic Human Review](https://platform.claude.com/docs/en/manage-claude/enterprise-frontier-safeguards/human-review-and-access-transparency#turn-off-anthropic-human-review) for a new or existing workspace.<br />Attaching a bucket or a customer-managed key. Anthropic can refuse either attachment while Human Review is on.<br />Registering a bucket without attaching it doesn’t turn it on. |
| Where it’s on | That workspace only. Your other workspaces get no records unless Access Transparency is already on for your whole organization. |
| When it starts recording | Up to 2 hours after it turns on, in new workspaces too. Access in those hours might get no record. |
| A new workspace | A workspace you create with EFS on has Access Transparency on before its first request, but recording can still start up to 2 hours later. |
| A workspace that already carries traffic | Requests sent soon after Access Transparency turns on can stay uncovered for as long as those requests are retained. Moving that traffic to a new workspace avoids this lasting gap. |
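
The trigger and timing rules in the table can be modeled for a single workspace, for example to estimate when records should start. This is a minimal sketch, assuming you keep your own log of changes that Anthropic accepted. The event names, function names, status strings, and times are hypothetical and aren’t API values.

```python
from datetime import datetime, timedelta, timezone

# Hypothetical names for the changes that turn Access Transparency on.
# Registering a bucket is left out because it isn't a trigger.
TRIGGERS = {"enable_efs", "disable_human_review", "attach_bucket", "attach_key"}

# Recording can start up to 2 hours after Access Transparency turns on.
MAX_RECORDING_DELAY = timedelta(hours=2)


def turned_on_at(events):
    """Return the time of the first trigger, or None if there isn't one."""
    # The first trigger is enough, because turning it on is permanent.
    return min((at for name, at in events if name in TRIGGERS), default=None)


def recording_status(events, access_at):
    """Estimate whether recording is active in this workspace at access_at."""
    start = turned_on_at(events)
    if start is None or access_at < start:
        return "off"
    if access_at < start + MAX_RECORDING_DELAY:
        return "on, might not record"
    return "recording"


# Illustrative log: a bucket is registered at 09:00 and EFS turns on at 10:00.
day = datetime(2025, 1, 1, tzinfo=timezone.utc)
events = [
    ("register_bucket", day + timedelta(hours=9)),
    ("enable_efs", day + timedelta(hours=10)),
]

print(recording_status(events, day + timedelta(hours=9, minutes=30)))  # off
print(recording_status(events, day + timedelta(hours=11)))  # on, might not record
print(recording_status(events, day + timedelta(hours=13)))  # recording
```

The sketch doesn’t model Access Transparency that’s already on for your whole organization, or the lasting gap for requests in a workspace that already carries traffic.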

## Existing workspaces and Legacy ZDR

If an existing workspace is linked to one customer, follow the [rules for linked workspaces](https://platform.claude.com/docs/en/manage-claude/enterprise-frontier-safeguards/platforms-customer-bucket-setup-files#existing-linked-workspace). If the workspace is on [Legacy zero data retention (Legacy ZDR)](https://platform.claude.com/docs/en/manage-claude/enterprise-frontier-safeguards/faq#glossary), you can’t turn on EFS for it, so [create a new workspace](https://platform.claude.com/docs/en/manage-claude/enterprise-frontier-safeguards/platforms-set-up#set-up-key-and-bucket) instead.

Otherwise, these steps turn on EFS in any existing workspace except the Default Workspace:

<Steps>
  <Step title="Check what changes">
    Read [what turning on EFS changes](https://platform.claude.com/docs/en/manage-claude/enterprise-frontier-safeguards/platforms-set-up#set-up-key-and-bucket). If the workspace carries traffic, also read [when Access Transparency turns on](https://platform.claude.com/docs/en/manage-claude/enterprise-frontier-safeguards/platforms-workspace-rules#when-it-turns-on).
  </Step>

  <Step title="Get the user profiles approved">
    If the workspace carries traffic, get its customers’ user profiles approved and [send their IDs](https://platform.claude.com/docs/en/manage-claude/enterprise-frontier-safeguards/platforms-onboard#name-the-customer) with their requests. Move any other traffic out of the workspace. Once EFS is on, Anthropic can refuse requests that don’t carry an approved ID.
  </Step>

  <Step title="Turn on EFS">
    On the workspace’s **Data retention** page in the Claude Console, select **Enterprise Frontier Safeguards**, your bucket for [both storage settings](https://platform.claude.com/docs/en/manage-claude/enterprise-frontier-safeguards/customer-owned-storage#the-two-storage-settings), and your key if you use one. Then, save. If the page asks about your end users, answer as in [Create the workspace](https://platform.claude.com/docs/en/manage-claude/enterprise-frontier-safeguards/platforms-set-up?method=console#console-workspace).

    To use the Admin API instead, turn on EFS in the same request that [attaches the bucket and turns off Human Review](https://platform.claude.com/docs/en/manage-claude/enterprise-frontier-safeguards/external-storage?cloud=claude&method=api#api-attach). In that request, [name the same bucket in both storage fields](https://platform.claude.com/docs/en/manage-claude/enterprise-frontier-safeguards/external-storage?cloud=claude&method=api#api-attach-transcripts): `safeguards_storage` (java, php: `safeguardsStorage`; csharp, go: `SafeguardsStorage`) and `transcripts_storage` (java, php: `transcriptsStorage`; csharp, go: `TranscriptsStorage`).
  </Step>
</Steps>
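
If you script this across many workspaces, the rules in this section can be sketched as a routing check. The `Workspace` class, the function, and the returned strings are hypothetical.

```python
from dataclasses import dataclass


@dataclass
class Workspace:
    """Hypothetical summary of an existing workspace, not an API object."""

    linked_to_one_customer: bool = False
    legacy_zdr: bool = False
    is_default: bool = False


def efs_path(workspace):
    """Return which setup path applies to an existing workspace."""
    # Checks run in the order this section lists them.
    if workspace.linked_to_one_customer:
        return "follow the linked workspace rules"
    if workspace.legacy_zdr:
        return "create a new workspace"
    if workspace.is_default:
        # The steps exclude the Default Workspace.
        return "these steps don't apply"
    return "turn on EFS in place"


print(efs_path(Workspace(legacy_zdr=True)))  # create a new workspace
print(efs_path(Workspace()))  # turn on EFS in place
```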

## Traffic that includes PHI

To [keep protected health information (PHI) out of EFS](https://platform.claude.com/docs/en/manage-claude/enterprise-frontier-safeguards/setup-console#phi), use two organizations for your customers’ traffic:

* **Current organization:** Continues to carry traffic with PHI and doesn’t get EFS.
* **Second organization:** Carries traffic without PHI. It’s set to **Customer use** and is separate from your internal organization.

If the Verification Portal offers an organization for customer use, create or link the second organization there. Otherwise, ask your Anthropic account team. After you accept the terms, set up EFS and onboard customers in the second organization.
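
One way to apply the two-organization split is to pick the organization before each request. This minimal sketch assumes your application already knows whether traffic includes PHI. The function, the organization labels, and the choice to treat unclassified traffic as PHI are hypothetical design decisions, not platform behavior.

```python
from typing import Optional

# Hypothetical labels for the two organizations described in this section.
CURRENT_ORG = "current-org-without-efs"
SECOND_ORG = "second-org-with-efs"


def organization_for(contains_phi: Optional[bool]) -> str:
    """Pick an organization; None means the traffic isn't classified yet."""
    # Only traffic confirmed to have no PHI goes to the EFS organization.
    if contains_phi is False:
        return SECOND_ORG
    # Assumption: unclassified traffic is handled as if it includes PHI.
    return CURRENT_ORG


print(organization_for(True))  # current-org-without-efs
print(organization_for(False))  # second-org-with-efs
print(organization_for(None))  # current-org-without-efs
```

With this default, traffic that’s missing a classification goes without EFS instead of possibly sending PHI into EFS.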

## Setup on other platforms

On Claude Models on Google Cloud (Anthropic managed) and Claude Platform on AWS, an [approved company](https://platform.claude.com/docs/en/manage-claude/enterprise-frontier-safeguards/platforms#become-a-platform-provider) doesn’t need to request access to EFS. These steps start the setup:

<Steps>
  <Step title="Accept the terms">
    As an admin, go to the Console’s [Grants or Programs](https://platform.claude.com/settings/grants) page and click **Open Verification Portal**. Then, follow [Accept the terms on Claude Models on Google Cloud (Anthropic managed)](https://platform.claude.com/docs/en/manage-claude/enterprise-frontier-safeguards/setup-claude-models-on-google-cloud-anthropic-managed#accept-the-terms) or [Accept the terms on Claude Platform on AWS](https://platform.claude.com/docs/en/manage-claude/enterprise-frontier-safeguards/setup-claude-platform-on-aws#accept-the-terms).
  </Step>

  <Step title="Contact your account team">
    Ask your Anthropic account team for the remaining setup steps. Start those steps only after the team confirms that your organization can offer EFS to your customers.
  </Step>
</Steps>

Four more things differ on these platforms:

* To use EFS for your own team’s work in an [internal organization](https://platform.claude.com/docs/en/manage-claude/enterprise-frontier-safeguards/platforms-internal-organization), contact your account team instead of using the portal.
* To use [one user profile for your whole application](https://platform.claude.com/docs/en/manage-claude/enterprise-frontier-safeguards/platforms-whole-application), ask your account team before you create any user profiles.
* To set up a customer’s [own bucket and key](https://platform.claude.com/docs/en/manage-claude/enterprise-frontier-safeguards/platforms-customer-bucket), ask your account team for the steps before the customer creates anything.
* To get the [eligibility list](https://platform.claude.com/docs/en/manage-claude/enterprise-frontier-safeguards/platforms-onboard#check-eligibility), download it with the API from a Claude Platform organization that’s approved to offer EFS and has accepted the EFS terms. Your account team can also send the file.

## More on EFS for your customers

<CardGroup cols={3}>
  <Card title="Offer EFS to your customers" icon="shield" href="https://platform.claude.com/docs/en/manage-claude/enterprise-frontier-safeguards/platforms">
    How it works, and which path fits.
  </Card>

  <Card title="Set up your organization" icon="settings" href="https://platform.claude.com/docs/en/manage-claude/enterprise-frontier-safeguards/platforms-set-up">
    Terms, bucket, and workspaces, once.
  </Card>

  <Card title="Troubleshooting" icon="wrench" href="https://platform.claude.com/docs/en/manage-claude/enterprise-frontier-safeguards/platforms-troubleshooting">
    Refused changes, missing controls, and error codes.
  </Card>
</CardGroup>

## More reference

<CardGroup cols={2}>
  <Card title="Status fields and events" icon="book" href="https://platform.claude.com/docs/en/manage-claude/enterprise-frontier-safeguards/platforms-status-fields-and-events">
    Status values, features, and the change event.
  </Card>

  <Card title="Bucket lookup and setup files" icon="file" href="https://platform.claude.com/docs/en/manage-claude/enterprise-frontier-safeguards/platforms-customer-bucket-setup-files">
    Find buckets, reuse a linked workspace, and review the files.
  </Card>
</CardGroup>
