---
title: Human Review and Access Transparency
url: https://platform.claude.com/docs/en/manage-claude/enterprise-frontier-safeguards/human-review-and-access-transparency
description: Turn off Anthropic Human Review and check your record of Anthropic's access to your data.
---

<Warning>
  Enterprise Data Controls is in beta on Claude Platform. It’s available under your agreement with Anthropic, such as the Internal use only terms, the [Commercial Terms of Service](https://www.anthropic.com/legal/commercial-terms), and the [Service Specific Terms](https://www.anthropic.com/legal/service-specific-terms).
</Warning>

Anthropic’s automated safety monitoring checks your prompts and responses, and a small, specialized team at Anthropic can review what it finds. This is called Anthropic Human Review, and it’s on by default for new workspaces that use Anthropic-managed storage.

On Claude Platform, Enterprise Data Controls lets you [turn off Anthropic Human Review](https://platform.claude.com/docs/en/manage-claude/enterprise-frontier-safeguards/human-review-and-access-transparency#turn-off-anthropic-human-review) on Anthropic-managed storage. [Enterprise Frontier Safeguards (EFS)](https://platform.claude.com/docs/en/manage-claude/enterprise-frontier-safeguards/overview) lets you [bring your own storage](https://platform.claude.com/docs/en/manage-claude/enterprise-frontier-safeguards/customer-owned-storage) and [do your own review](https://platform.claude.com/docs/en/manage-claude/enterprise-frontier-safeguards/flagged-cases). Eligible enterprise organizations on Claude Platform can get both by accepting the terms on the [Programs](https://platform.claude.com/settings/programs) page in the Claude Console. Before you accept, read [What getting access changes](https://platform.claude.com/docs/en/manage-claude/enterprise-frontier-safeguards/setup-console#what-getting-access-changes).

[Access Transparency](https://platform.claude.com/docs/en/manage-claude/enterprise-frontier-safeguards/human-review-and-access-transparency#check-access-transparency) gives you a record each time someone at Anthropic views your data, but it doesn’t cover every piece of data in your organization. See [what Access Transparency doesn’t cover](https://platform.claude.com/docs/en/manage-claude/access-transparency#what-access-transparency-does-not-cover).

## When does automated safety monitoring access your data?

The following table shows how and when automated safety monitoring and Anthropic Human Review can access your data:

| Who | When | What record you get |
| ----- | ----- | ----- |
| Automated safety monitoring systems | In every workspace with Anthropic-managed storage or Enterprise Frontier Safeguards, but not in workspaces on **Legacy ZDR**. These systems check your prompts and responses for misuse. The check is fully automated, so no person sees your content at this step. | No [`anthropic_access` event](https://platform.claude.com/docs/en/manage-claude/enterprise-frontier-safeguards/human-review-and-access-transparency#check-access-transparency). |
| A small, specialized team of approved reviewers at Anthropic | Only while Anthropic Human Review is on. Only this team reviews what automated safety monitoring finds. See [reason codes](https://platform.claude.com/docs/en/manage-claude/access-transparency#reason-codes) for the reasons Anthropic might access content. | An `anthropic_access` event each time someone views your data, where [Access Transparency covers](https://platform.claude.com/docs/en/manage-claude/access-transparency#what-access-transparency-covers) the access. |
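If you track workspace settings in your own inventory, the two rows of the table can be sketched as simple checks. This is a minimal sketch: the `Workspace` class, its fields, and both functions are hypothetical names, not API fields.

```python
from dataclasses import dataclass


# Hypothetical model of a workspace. These are not API fields.
@dataclass(frozen=True)
class Workspace:
    anthropic_managed_storage: bool
    uses_efs: bool
    legacy_zdr: bool
    human_review_on: bool


def automated_monitoring_runs(ws: Workspace) -> bool:
    """First row: automated checks, with no person involved."""
    if ws.legacy_zdr:
        return False
    return ws.anthropic_managed_storage or ws.uses_efs


def anthropic_reviews_findings(ws: Workspace) -> bool:
    """Second row: Anthropic's reviewers look at what monitoring finds."""
    # EFS workspaces always have Anthropic Human Review off.
    review_on = ws.human_review_on and not ws.uses_efs
    return automated_monitoring_runs(ws) and review_on
```

In this model, turning off Anthropic Human Review changes only the second check. Automated safety monitoring keeps running.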

With [customer-owned storage](https://platform.claude.com/docs/en/manage-claude/enterprise-frontier-safeguards/customer-owned-storage), Anthropic’s systems write your Sealed Safety Data to your bucket and read it back to run automated safety monitoring. For an Amazon S3 bucket, see [Anthropic’s calls in AWS CloudTrail](https://platform.claude.com/docs/en/manage-claude/enterprise-frontier-safeguards/external-storage-manage#cloudtrail).

## Turn off Anthropic Human Review

<Note>
  If you have configured Enterprise Frontier Safeguards for a workspace, your own team, not Anthropic’s, gets a [Safety Case](https://platform.claude.com/docs/en/manage-claude/enterprise-frontier-safeguards/flagged-cases) to review. Read [Review Safety Cases](https://platform.claude.com/docs/en/manage-claude/enterprise-frontier-safeguards/flagged-cases#where-cases-arrive) before you turn off Anthropic Human Review.
</Note>

You can use the [Batch API](https://platform.claude.com/docs/en/build-with-claude/batch-processing) with Anthropic Human Review off, unless your organization has a [Legacy Zero Data Retention (ZDR) arrangement](https://platform.claude.com/docs/en/manage-claude/api-and-data-retention#frequently-asked-questions). That exception also applies to your workspaces that have moved to Enterprise Frontier Safeguards. If the exception applies to you, use the Messages API instead, or send batches from a workspace with Anthropic Human Review on.
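A client that picks an API for each workspace might encode this rule as follows. This is a minimal sketch that models only the Anthropic Human Review rule, and `choose_api` and its parameters are hypothetical names.

```python
# Hypothetical helper; it models only the Human Review rule for batches.
def choose_api(*, human_review_on: bool, org_has_legacy_zdr: bool) -> str:
    """Return "batch" if batches are allowed, otherwise "messages"."""
    # The exception depends on the organization's Legacy ZDR arrangement,
    # so moving a workspace to EFS (review always off) doesn't lift it.
    if org_has_legacy_zdr and not human_review_on:
        return "messages"
    return "batch"
```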

Anthropic stores batches whether Anthropic Human Review is on or off. That includes batches from [workspaces that use Enterprise Frontier Safeguards](https://platform.claude.com/docs/en/manage-claude/enterprise-frontier-safeguards/faq#data-and-retention), where your team can’t review batch requests.

[App Attest](https://platform.claude.com/docs/en/manage-claude/app-attest) doesn’t work in a workspace with Anthropic Human Review off.

Turning off Anthropic Human Review stops Claude Managed Agents dreams in the workspace and can stop new and existing sessions. Before you turn it off, read [Limits on Claude Managed Agents](https://platform.claude.com/docs/en/manage-claude/enterprise-frontier-safeguards/human-review-and-access-transparency#managed-agents-limits).

To configure Anthropic Human Review for a workspace, go to the [Data retention](https://platform.claude.com/data-controls/retention) page as an Organization Admin. A change can take up to 2 hours to apply. Workspaces that use Enterprise Frontier Safeguards always have Anthropic Human Review off. On Claude Models on Google Cloud (Anthropic managed) and Claude Platform on AWS, using Enterprise Frontier Safeguards is the only way to turn it off.

You can enforce Anthropic Human Review settings across your new workspaces by [setting a workspace policy](https://platform.claude.com/docs/en/manage-claude/enterprise-frontier-safeguards/setup-console#set-organization-defaults) on your organization’s [Data retention](https://platform.claude.com/data-controls/retention) page.

For setup steps, see [Set up Enterprise Frontier Safeguards on Claude Platform](https://platform.claude.com/docs/en/manage-claude/enterprise-frontier-safeguards/setup-console), [Turn on EFS on Claude Platform on AWS](https://platform.claude.com/docs/en/manage-claude/enterprise-frontier-safeguards/setup-claude-platform-on-aws#turn-on-efs-for-a-workspace), or [Turn on EFS on Claude Models on Google Cloud (Anthropic managed)](https://platform.claude.com/docs/en/manage-claude/enterprise-frontier-safeguards/setup-claude-models-on-google-cloud-anthropic-managed#turn-on-efs-for-a-workspace).

### Limits on Claude Managed Agents

In a workspace with Anthropic Human Review off, Anthropic’s Claude Managed Agents service runs sessions only if all of these are true:

* You use Claude Platform directly, not through a cloud provider.
* The workspace uses Enterprise Frontier Safeguards for your own organization, not to [offer it to your customers](https://platform.claude.com/docs/en/manage-claude/enterprise-frontier-safeguards/platforms).
* The workspace has no [user profile attached](https://platform.claude.com/docs/en/manage-claude/user-profiles/attribute-requests#if-a-workspace-has-a-profile-attached).

[Dreams](https://platform.claude.com/docs/en/managed-agents/dreams) don’t run in any workspace with Anthropic Human Review off.

If a workspace can’t run sessions, creating a session or sending a message to one usually returns a 400 error with the code `workspace_human_review_disabled`. In some workspaces, the request succeeds and the session fails when it runs. To avoid these limits, use a workspace that has Anthropic Human Review on.
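These limits can be sketched as a pre-check plus an error check. The function and parameter names are hypothetical. The error code is the value of `error.details.error_code` in the response body.

```python
REVIEW_DISABLED_CODE = "workspace_human_review_disabled"


# Hypothetical helper; the parameters are not API fields.
def can_run_sessions(
    *,
    human_review_on: bool,
    uses_platform_directly: bool,
    efs_for_own_org: bool,
    user_profile_attached: bool,
) -> bool:
    """With review off, all three conditions must hold."""
    if human_review_on:
        return True
    return uses_platform_directly and efs_for_own_org and not user_profile_attached


# Hypothetical helper: dreams never run with review off.
def can_run_dreams(*, human_review_on: bool) -> bool:
    return human_review_on


# Hypothetical helper. The code is at error.details.error_code in the parsed response body.
def blocked_by_review_setting(status: int, body: dict) -> bool:
    details = (body.get("error") or {}).get("details") or {}
    return status == 400 and details.get("error_code") == REVIEW_DISABLED_CODE
```

The pre-check matters because the error check alone misses workspaces where the request succeeds and the session fails later.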

Anthropic stores each session’s data, including its prompts and responses, and [Enterprise Frontier Safeguards doesn’t cover that data](https://platform.claude.com/docs/en/manage-claude/enterprise-frontier-safeguards/faq#data-and-retention).

## Check Access Transparency

Access Transparency gives you a record whenever someone at Anthropic views your data. These records come through as `anthropic_access` events in your Compliance API Activity Feed. For the boundaries of what’s recorded, see [what Access Transparency covers](https://platform.claude.com/docs/en/manage-claude/access-transparency#what-access-transparency-covers).

With Enterprise Frontier Safeguards or Enterprise Data Controls, Access Transparency turns on automatically on the following platforms, and you can’t turn it off:

* **Claude Platform or Claude Models on Google Cloud (Anthropic managed):** It turns on for one workspace at a time, when you turn on EFS, attach a customer-managed key, or turn off Anthropic Human Review for that workspace.
* **Claude Platform on AWS:** It turns on for one workspace at a time, when you turn on EFS for the workspace or attach a customer-managed key to it.
* **Any of these, if you offer EFS to your customers:** [Different Access Transparency rules](https://platform.claude.com/docs/en/manage-claude/enterprise-frontier-safeguards/platforms-workspace-rules#when-it-turns-on) apply only in the organization that carries your customers’ traffic.

Your other workspaces get no records unless Access Transparency is on for your entire organization.

After Access Transparency turns on, it starts recording within 2 hours.
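To work out which workspaces should have records, you could model these triggers as follows. This is a minimal sketch with hypothetical names. It assumes your organization has EFS or Enterprise Data Controls, and it doesn’t model the separate rules for an organization that carries your customers’ traffic.

```python
from enum import Enum


# Hypothetical names; none of these are API values.
class Platform(Enum):
    CLAUDE_PLATFORM = "claude_platform"
    GOOGLE_CLOUD = "google_cloud_anthropic_managed"
    AWS = "claude_platform_on_aws"


def access_transparency_on(
    platform: Platform,
    *,
    efs_turned_on: bool = False,
    customer_managed_key_attached: bool = False,
    human_review_turned_off: bool = False,
    on_for_whole_org: bool = False,
) -> bool:
    """Each trigger flag means "this has happened at least once", because
    Access Transparency can't be turned off after it turns on."""
    if on_for_whole_org or efs_turned_on or customer_managed_key_attached:
        return True
    # Turning off Human Review isn't a listed trigger on Claude Platform on AWS.
    return human_review_turned_off and platform is not Platform.AWS
```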

The Compliance API must be on for you to read `anthropic_access` events. If you turn it off, Anthropic keeps recording Access Transparency events, and you can read them once you turn it back on. Your organization’s other activity isn’t recorded while the Compliance API is off, and it can’t be recovered later.

To read your Access Transparency events, you need a key that can read the Activity Feed. If you use Claude Platform on AWS, skip to [On Claude Platform on AWS](https://platform.claude.com/docs/en/manage-claude/enterprise-frontier-safeguards/human-review-and-access-transparency#check-access-transparency-on-aws).

<Steps>
  <Step title="Create a key">
    [Set up the Compliance API](https://platform.claude.com/docs/en/manage-claude/compliance-api-access) and create a Compliance Access Key or an Admin API key that can read the Activity Feed.
  </Step>

  <Step title="Read anthropic_access events">
    Read `anthropic_access` events from your [Activity Feed](https://platform.claude.com/docs/en/manage-claude/compliance-activity-feed).
  </Step>
</Steps>
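The second step might look like the following minimal sketch. The host is `api.anthropic.com`, the key goes in an `x-api-key` header, and the path, version header, and filter match the ones in the Activity Feed documentation. The function names are hypothetical, and the sketch doesn’t handle pagination.

```python
import json
import urllib.parse
import urllib.request

# Host and path for Claude Platform.
BASE_URL = "https://api.anthropic.com"
PATH = "/v1/compliance/activities"


def build_request(api_key: str) -> urllib.request.Request:
    """Hypothetical helper: build a GET request for anthropic_access events."""
    # urlencode percent-encodes the brackets as %5B%5D.
    query = urllib.parse.urlencode({"activity_types[]": "anthropic_access"})
    return urllib.request.Request(
        f"{BASE_URL}{PATH}?{query}",
        headers={"x-api-key": api_key, "anthropic-version": "2026-10-21"},
        method="GET",
    )


def fetch_access_events(api_key: str):
    """Hypothetical helper: send the request and return the parsed JSON body."""
    with urllib.request.urlopen(build_request(api_key), timeout=30) as response:
        return json.load(response)
```

Pass the key you created in the first step to `fetch_access_events`, and load it from a secret store or environment variable instead of source code.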

On Claude Platform, an empty Activity Feed result tells you nothing about data in customer-owned storage, because there’s currently no Access Transparency record for that data. To learn what AWS CloudTrail in your AWS account records about your bucket, see [Anthropic’s calls in AWS CloudTrail](https://platform.claude.com/docs/en/manage-claude/enterprise-frontier-safeguards/external-storage-manage#cloudtrail).

Here’s how to read the result:

* **No `anthropic_access` events:** Your Activity Feed shows no access to your data by Anthropic personnel, for everything [Access Transparency covers](https://platform.claude.com/docs/en/manage-claude/access-transparency#what-access-transparency-covers). An event can arrive up to 2 business days after the access it records.
* **An `anthropic_access` event:** Someone at Anthropic viewed your data. Look up its reason in the [reason codes](https://platform.claude.com/docs/en/manage-claude/access-transparency#reason-codes).
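Because an event can arrive late, an empty result isn’t final until the delivery window has passed. This minimal sketch estimates that date. It assumes business days are Monday through Friday with no holidays, and both function names are hypothetical.

```python
from datetime import date, timedelta

MAX_DELAY_BUSINESS_DAYS = 2


def add_business_days(start: date, days: int) -> date:
    """Hypothetical helper. Assumption: Monday to Friday, no holidays."""
    current = start
    while days > 0:
        current += timedelta(days=1)
        if current.weekday() < 5:  # 0 is Monday, 4 is Friday
            days -= 1
    return current


def empty_result_is_final(period_end: date, today: date) -> bool:
    """Hypothetical helper: True once events for period_end can't still be in flight."""
    return today > add_business_days(period_end, MAX_DELAY_BUSINESS_DAYS)


# Friday plus 2 business days lands on the following Tuesday.
print(add_business_days(date(2025, 1, 10), 2))  # prints 2025-01-14
```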

To verify the events themselves, see [Verify Access Transparency events with the transparency log](https://platform.claude.com/docs/en/manage-claude/access-transparency-log).

### On Claude Platform on AWS

On Claude Platform on AWS, you [sign each request with your AWS credentials](https://platform.claude.com/docs/en/build-with-claude/claude-platform-on-aws#sig-v4-authentication) instead of using a Compliance API key. To read your Activity Feed, send a `GET` request over HTTPS with these parts:

* **Host:** `aws-external-anthropic.{region}.api.aws`, where `{region}` is the region of one of your workspaces.
* **Path:** `/v1/compliance/activities`.
* **Header:** `anthropic-version: 2023-06-01`.
* **Filter (optional):** `activity_types%5B%5D=anthropic_access` in the query string, to get only Access Transparency events. Keep the brackets encoded, or the signature won’t match.

Your IAM principal needs the `aws-external-anthropic:ListComplianceActivities` action.
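The following minimal sketch assembles those parts and signs them with AWS Signature Version 4 (SigV4), using only the Python standard library. It assumes the signing service name is `aws-external-anthropic`, taken from the IAM action prefix, so confirm it in the SigV4 authentication documentation. The function names are hypothetical.

```python
import hashlib
import hmac
import urllib.request
from datetime import datetime, timezone
from typing import Optional

SERVICE = "aws-external-anthropic"  # Assumption: matches the IAM action prefix.
PATH = "/v1/compliance/activities"
QUERY = "activity_types%5B%5D=anthropic_access"  # Brackets stay encoded.


def _hmac(key: bytes, message: str) -> bytes:
    return hmac.new(key, message.encode(), hashlib.sha256).digest()


def build_signed_request(
    region: str,
    access_key: str,
    secret_key: str,
    session_token: Optional[str] = None,
    now: Optional[datetime] = None,
) -> urllib.request.Request:
    """Hypothetical helper: return a SigV4-signed Activity Feed request."""
    now = now or datetime.now(timezone.utc)
    amz_date = now.strftime("%Y%m%dT%H%M%SZ")
    date_stamp = amz_date[:8]
    host = f"aws-external-anthropic.{region}.api.aws"

    headers = {"anthropic-version": "2023-06-01", "host": host, "x-amz-date": amz_date}
    if session_token:  # Temporary credentials also send their token.
        headers["x-amz-security-token"] = session_token

    # Canonical request: lowercase header names, sorted, and an empty GET body.
    names = sorted(headers)
    canonical_headers = "".join(f"{name}:{headers[name]}\n" for name in names)
    signed_headers = ";".join(names)
    payload_hash = hashlib.sha256(b"").hexdigest()
    canonical_request = "\n".join(
        ["GET", PATH, QUERY, canonical_headers, signed_headers, payload_hash]
    )

    scope = f"{date_stamp}/{region}/{SERVICE}/aws4_request"
    request_hash = hashlib.sha256(canonical_request.encode()).hexdigest()
    string_to_sign = "\n".join(["AWS4-HMAC-SHA256", amz_date, scope, request_hash])

    # Derive the signing key from the date, region, and service.
    key = ("AWS4" + secret_key).encode()
    for part in (date_stamp, region, SERVICE, "aws4_request"):
        key = _hmac(key, part)
    signature = _hmac(key, string_to_sign).hex()

    headers["authorization"] = (
        f"AWS4-HMAC-SHA256 Credential={access_key}/{scope}, "
        f"SignedHeaders={signed_headers}, Signature={signature}"
    )
    return urllib.request.Request(
        f"https://{host}{PATH}?{QUERY}", headers=headers, method="GET"
    )
```

Send the result with `urllib.request.urlopen`. The same `QUERY` string goes into both the signature and the URL, so the two can’t drift apart. For production use, an AWS SDK signer such as botocore’s `SigV4Auth` is likely a better choice than hand-written signing.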

Here’s how to read the response:

* **A list, even an empty one:** The Compliance API is on. An event can take up to 2 business days to appear.
* **An `anthropic_access` event:** Someone at Anthropic viewed your data. The [reason codes](https://platform.claude.com/docs/en/manage-claude/access-transparency#reason-codes) explain why.
* **A 400 error, `Compliance API is not enabled for this organization`:** The Compliance API is off. Turn it on with the **Compliance API** toggle, wait about 1 minute, then send the Activity Feed request again.
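A monitoring script might sort responses into those three cases as follows. This is a minimal sketch with hypothetical names. It assumes a successful response has status 200, that the error message appears in the raw body, and that you have already extracted each event’s type from the response.

```python
from typing import Iterable

NOT_ENABLED = "Compliance API is not enabled for this organization"


# Hypothetical helper; the returned labels are not API values.
def classify_response(status: int, body: str, event_types: Iterable[str] = ()) -> str:
    # Assumption: the error message appears in the raw body text.
    if status == 400 and NOT_ENABLED in body:
        return "compliance_api_off"  # Turn it on, wait about 1 minute, retry.
    if status != 200:  # Assumption: success is a 200 response.
        return "unexpected_response"
    if "anthropic_access" in event_types:
        return "access_recorded"  # Look up the reason code for each event.
    return "no_access_recorded_yet"  # Events can take up to 2 business days.
```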

To turn on the Compliance API, use the **Compliance API** toggle on the [Compliance](https://platform.claude.com/data-controls/compliance) page in the Claude Console. Your IAM principal needs the `aws-external-anthropic:UpdateComplianceSettings` action on `Resource: "*"`. The `AnthropicFullAccess` policy includes this action.
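If you grant these actions individually instead of attaching `AnthropicFullAccess`, a policy might look like the one this minimal sketch prints. It assumes `Resource: "*"` also applies to `ListComplianceActivities`, which this page doesn’t state, and the `Sid` values are hypothetical.

```python
import json

policy = {
    "Version": "2012-10-17",
    "Statement": [
        {
            "Sid": "ReadActivityFeed",  # Hypothetical label.
            "Effect": "Allow",
            "Action": "aws-external-anthropic:ListComplianceActivities",
            "Resource": "*",  # Assumption: scope not stated for this action.
        },
        {
            "Sid": "TurnOnComplianceApi",  # Hypothetical label.
            "Effect": "Allow",
            "Action": "aws-external-anthropic:UpdateComplianceSettings",
            "Resource": "*",
        },
    ],
}

print(json.dumps(policy, indent=2))
```

A principal that only reads the Activity Feed needs just the first statement.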

## Next steps

<CardGroup cols={2}>
  <Card title="Review Safety Cases" icon="file" href="https://platform.claude.com/docs/en/manage-claude/enterprise-frontier-safeguards/flagged-cases">
    Review what automated safety monitoring finds, with your own team.
  </Card>

  <Card title="Check your setup" icon="check" href="https://platform.claude.com/docs/en/manage-claude/enterprise-frontier-safeguards/setup-console#check-your-setup">
    On Claude Platform, check that Sealed Safety Data reaches your bucket before you start production use.
  </Card>
</CardGroup>
