---
title: Safety Cases API troubleshooting
url: https://platform.claude.com/docs/en/manage-claude/enterprise-frontier-safeguards/safety-cases-api-troubleshooting
description: Fix Safety Cases API requests that fail, and investigate flagged messages that you can't read.
---

Find the section that matches what the [Safety Cases API](https://platform.claude.com/docs/en/manage-claude/enterprise-frontier-safeguards/safety-cases-api) returned. On this page, a message read is a request to [read a flagged message](https://platform.claude.com/docs/en/manage-claude/enterprise-frontier-safeguards/safety-cases-api#read-a-message). For an error that isn’t listed here, see [Handle Compliance API errors](https://platform.claude.com/docs/en/manage-claude/compliance-errors).

## Every request returns a 400 error

Check both of these:

* The Compliance API is on. To turn it on, see [Set up the Compliance API](https://platform.claude.com/docs/en/manage-claude/compliance-api-access#set-up-the-compliance-api).
* Each request sends the [`anthropic-version`](https://platform.claude.com/docs/en/api/versioning) header.
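
To catch a missing header before a request goes out, you could check it in your client. This is a minimal sketch: `missing_version_header` is a hypothetical helper.

```python
from typing import Mapping


def missing_version_header(headers: Mapping[str, str]) -> bool:
    """Hypothetical helper: True if anthropic-version is absent or blank."""
    # HTTP header names are case-insensitive, so compare them in lowercase.
    normalized = {name.lower(): value for name, value in headers.items()}
    return not normalized.get("anthropic-version", "").strip()


request_headers = {"anthropic-version": "2026-10-21"}
if missing_version_header(request_headers):
    raise ValueError("Add the anthropic-version header")
```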

## You can’t list Safety Cases

If the request returns a 401, 403, or 404 error, check your setup against each step in [Get access](https://platform.claude.com/docs/en/manage-claude/enterprise-frontier-safeguards/safety-cases-api#get-access).

## A request returns a 429 or 503 error

Retry the request later. <Where cloud="aws gcp" label="Claude Platform on AWS or Claude Models on Google Cloud (Anthropic managed)">Keep message reads within their [rate limit](https://platform.claude.com/docs/en/manage-claude/enterprise-frontier-safeguards/safety-cases-api#read-limits).</Where>
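
One common way to retry later is exponential backoff with random jitter. The sketch below assumes a hypothetical `send` function that makes your request and returns its HTTP status code. The helper name, attempt count, and delays are illustrative, not values that the API prescribes.

```python
import random
import time
from typing import Callable

RETRYABLE_STATUSES = {429, 503}


def send_with_retries(
    send: Callable[[], int],  # hypothetical: makes the request, returns the status
    max_attempts: int = 5,  # assumption: tune for your workload
    base_delay: float = 1.0,  # assumption: seconds
    sleep: Callable[[float], None] = time.sleep,
) -> int:
    """Hypothetical helper: retry on 429 or 503 and return the last status."""
    status = send()
    for attempt in range(max_attempts - 1):
        if status not in RETRYABLE_STATUSES:
            break
        # Wait a random time up to a ceiling that doubles after each failure.
        sleep(random.uniform(0, base_delay * 2**attempt))
        status = send()
    return status
```

The jitter keeps several clients from retrying at the same moment, and the attempt limit stops the loop when the error persists.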

## A message read returns a 400 error

Find `error.details.error_code` in the following list, fix the cause, and try again:

* **`cmek_key_disabled`:** Your customer-managed key refused the read. See [`cmek_key_disabled`](https://platform.claude.com/docs/en/manage-claude/cmek-troubleshooting#cmek-key-disabled).
* **`storage_bucket_unreadable`:** Your bucket refused the read. See [If your bucket stops working](https://platform.claude.com/docs/en/manage-claude/enterprise-frontier-safeguards/external-storage-manage#if-your-bucket-stops-working).
* **`customer_storage_refusal_unattributed`:** Your customer-managed key or your bucket refused the read. Anthropic can’t tell which, so check both.

If the error continues, [contact your Anthropic account team](https://platform.claude.com/docs/en/manage-claude/enterprise-frontier-safeguards/flagged-cases#get-help).
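
If you handle these errors in code, you can map each error code to the resources to check. This sketch assumes the response body is already parsed from JSON into a dictionary. `what_to_check` and the `"key"` and `"bucket"` labels are hypothetical names.

```python
from typing import Any, List, Mapping

# Hypothetical labels for the resource that may have refused the read.
CHECKS = {
    "cmek_key_disabled": ["key"],
    "storage_bucket_unreadable": ["bucket"],
    "customer_storage_refusal_unattributed": ["key", "bucket"],
}


def what_to_check(body: Mapping[str, Any]) -> List[str]:
    """Hypothetical helper: map error.details.error_code to resources."""
    # Tolerate a body that has no error or details object.
    details = (body.get("error") or {}).get("details") or {}
    # An unlisted or missing code yields an empty list.
    return CHECKS.get(details.get("error_code"), [])
```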

## A message read returns a 401 error

Your credential is invalid, expired, or revoked, so get a new one.

<Where cloud="claude" label="Claude Platform">

That credential is an [access token for flagged messages](https://platform.claude.com/docs/en/manage-claude/enterprise-frontier-safeguards/safety-cases-api#read-a-message). Unset `ANTHROPIC_AUTH_TOKEN` if it holds an old token.
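
A client can get a new token and repeat the read once when it sees a 401 error. In this sketch, `read` and `get_new_token` are hypothetical stand-ins for your own read request and token request, and `read_with_refresh` is a hypothetical helper.

```python
from typing import Callable


def read_with_refresh(
    read: Callable[[str], int],  # hypothetical: reads with a token, returns the status
    token: str,
    get_new_token: Callable[[], str],  # hypothetical: returns a fresh access token
) -> int:
    """Hypothetical helper: on a 401, retry once with a new token."""
    status = read(token)
    if status == 401:
        # Retry only once, so a persistent 401 surfaces instead of looping.
        status = read(get_new_token())
    return status
```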

</Where>

## A message read returns a 403 error

<Where cloud="aws gcp" label="Claude Platform on AWS or Claude Models on Google Cloud (Anthropic managed)">

Check your setup against each step in [Get access](https://platform.claude.com/docs/en/manage-claude/enterprise-frontier-safeguards/safety-cases-api#get-access).

</Where>

<Where cloud="claude" label="Claude Platform">

Send an [access token for flagged messages](https://platform.claude.com/docs/en/manage-claude/enterprise-frontier-safeguards/safety-cases-api#read-a-message). It needs the `flagged_messages:read` scope, and its user or service account needs the admin role. Unset `ANTHROPIC_API_KEY` and `ANTHROPIC_AUTH_TOKEN` if they hold other credentials.
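
You can also clear those variables from code. This minimal sketch removes each one unless it already holds the token you intend to send. `unset_other_credentials` is a hypothetical helper.

```python
from typing import List, MutableMapping

CREDENTIAL_VARIABLES = ("ANTHROPIC_API_KEY", "ANTHROPIC_AUTH_TOKEN")


def unset_other_credentials(env: MutableMapping[str, str], token: str) -> List[str]:
    """Hypothetical helper: delete variables that hold a different credential."""
    removed = []
    for name in CREDENTIAL_VARIABLES:
        # Keep the variable only when it matches the intended token.
        if name in env and env[name] != token:
            del env[name]
            removed.append(name)
    return removed  # names only, so the result is safe to log
```

Passing `os.environ` as `env` changes the current process and any child processes it starts afterward, but not the shell that launched it.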

If your organization has an [IP allowlist](https://platform.claude.com/docs/en/manage-claude/ip-allowlist), send the request from an address on it.
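
To test an address locally, you could compare it with a copy of your allowlist. This sketch assumes that the entries are single IP addresses or CIDR ranges and that you know the public address your requests leave from. `is_allowed` is a hypothetical helper, and the example range is a reserved documentation range.

```python
import ipaddress
from typing import Iterable


def is_allowed(address: str, allowlist: Iterable[str]) -> bool:
    """Hypothetical helper: True if the address is inside any allowlist entry."""
    ip = ipaddress.ip_address(address)
    # Assumption: entries are addresses or CIDR ranges.
    # A bare address parses as a one-address network.
    return any(ip in ipaddress.ip_network(entry, strict=False) for entry in allowlist)


example_allowlist = ["203.0.113.0/24"]  # placeholder, not a real allowlist
print(is_allowed("203.0.113.7", example_allowlist))  # prints True
```

If your traffic passes through a proxy or NAT gateway, test that gateway’s public address rather than the machine’s local one.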

</Where>

## Every message read returns a 404 error

<Where cloud="claude" label="Claude Platform">

Send an [access token for flagged messages](https://platform.claude.com/docs/en/manage-claude/enterprise-frontier-safeguards/safety-cases-api#read-a-message). A read sent with a Developer API key returns this error. Unset `ANTHROPIC_API_KEY` and `ANTHROPIC_AUTH_TOKEN` if they hold other credentials.

</Where>

Check your requests against the [limits on message reads](https://platform.claude.com/docs/en/manage-claude/enterprise-frontier-safeguards/safety-cases-api#read-limits), and try again later. If the errors continue, [contact your Anthropic account team](https://platform.claude.com/docs/en/manage-claude/enterprise-frontier-safeguards/flagged-cases#get-help) about these possible causes:

* Anthropic hasn’t turned on message reads for your organization.
* Your organization no longer has Anthropic’s approval to [turn off Anthropic Human Review](https://platform.claude.com/docs/en/manage-claude/enterprise-frontier-safeguards/human-review-and-access-transparency#turn-off-anthropic-human-review).
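
The causes differ depending on whether every read fails or only some do, so it can help to tally the results first. This sketch assumes you collected the status codes from reads of several different messages. `classify_404s` and its return values are hypothetical names.

```python
from typing import Sequence


def classify_404s(statuses: Sequence[int]) -> str:
    """Hypothetical helper: report whether none, some, or every read returned 404."""
    not_found = sum(1 for status in statuses if status == 404)
    if not_found == 0:
        return "none"
    # "every" is only as reliable as the sample of messages behind it.
    return "every" if not_found == len(statuses) else "some"
```

A single failed read can’t separate the two cases, so sample a few messages while staying within the read limits.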

## Some message reads return a 404 error

Check the request against the [limits on message reads](https://platform.claude.com/docs/en/manage-claude/enterprise-frontier-safeguards/safety-cases-api#read-limits). The error can be temporary, so try again later. If you still can’t read the message, [investigate it another way](https://platform.claude.com/docs/en/manage-claude/enterprise-frontier-safeguards/safety-cases-api-troubleshooting#unreadable-message).

If the error persists, possible causes include the following:

<Where cloud="claude" label="Claude Platform">

* The message has expired or is no longer flagged.
* None of your Safety Cases lists the message.
* You sent the message with a [user profile](https://platform.claude.com/docs/en/manage-claude/user-profiles), and your credential can’t read such messages.
* The `anthropic-user-profile-id` header doesn’t match the message.

</Where>

<Where cloud="aws gcp" label="Claude Platform on AWS or Claude Models on Google Cloud (Anthropic managed)">

* The message has expired or is no longer flagged.
* None of your Safety Cases lists the message.
* You sent the message with a [user profile](https://platform.claude.com/docs/en/manage-claude/user-profiles).
* You sent the message before the workspace started using its [safety data bucket](https://platform.claude.com/docs/en/manage-claude/enterprise-frontier-safeguards/faq#glossary).
* You sent the message before message reads became available on your platform.
* The message has no stored copy. A read of such a message can return either this error or [no content](https://platform.claude.com/docs/en/manage-claude/enterprise-frontier-safeguards/safety-cases-api-troubleshooting#read-no-content).

</Where>

## A message read keeps returning a 503 error

If the workspace has a customer-managed key, check that key (see [Troubleshoot CMEK](https://platform.claude.com/docs/en/manage-claude/cmek-troubleshooting)). If you still can’t read the message, [investigate it another way](https://platform.claude.com/docs/en/manage-claude/enterprise-frontier-safeguards/safety-cases-api-troubleshooting#unreadable-message).

<Where cloud="aws" label="Claude Platform on AWS">

A message that you sent before the workspace started using its [safety data bucket](https://platform.claude.com/docs/en/manage-claude/enterprise-frontier-safeguards/faq#glossary) can keep returning this error.

</Where>

## A message read returns no content

Investigate the message with your own logs (see [Log message IDs](https://platform.claude.com/docs/en/manage-claude/enterprise-frontier-safeguards/flagged-cases#log-message-ids)).

When Anthropic can’t return a message’s text, `details.content` is `null`, and `details.model` can be `null` too. `details.content_unavailable_reason.type` says why:

* **`not_captured`:** No copy was stored.
* **`stored_copy_unavailable`:** Anthropic can’t return the stored copy.
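
Code that reads messages needs to allow for these `null` values. This minimal sketch assumes the response is parsed from JSON and that `details` is a top-level field. `content_or_reason` is a hypothetical helper.

```python
from typing import Any, Mapping, Optional, Tuple


def content_or_reason(message: Mapping[str, Any]) -> Tuple[Any, Optional[str]]:
    """Hypothetical helper: return (content, None) or (None, reason type)."""
    # Assumption: details is a top-level field of the parsed response.
    details = message.get("details") or {}
    content = details.get("content")  # JSON null parses to None
    if content is not None:
        return content, None
    reason = details.get("content_unavailable_reason") or {}
    return None, reason.get("type")
```

The check is `is not None` rather than a truthiness test, so empty content isn’t mistaken for unavailable content.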

## You still can’t read a message

If the workspace has a [Case bucket](https://platform.claude.com/docs/en/manage-claude/enterprise-frontier-safeguards/faq#glossary), look for the message’s [Transcript](https://platform.claude.com/docs/en/manage-claude/enterprise-frontier-safeguards/safety-case-files#transcript) in that bucket. The [Safety Case file](https://platform.claude.com/docs/en/manage-claude/enterprise-frontier-safeguards/safety-case-files#safety-case-file) gives the Transcript’s location in `transcripts[].object_key`.
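
The sketch below collects those locations. It assumes the Safety Case file is JSON with a top-level `transcripts` array. `transcript_keys` is a hypothetical helper, and the sample key is a placeholder.

```python
import json
from typing import List


def transcript_keys(case_file_text: str) -> List[str]:
    """Hypothetical helper: list transcripts[].object_key values."""
    # Assumption: the file is JSON and transcripts is a top-level array.
    case = json.loads(case_file_text)
    transcripts = case.get("transcripts") or []
    # Skip entries that have no object key.
    return [item["object_key"] for item in transcripts if item.get("object_key")]


sample = '{"transcripts": [{"object_key": "example-key"}]}'  # placeholder data
print(transcript_keys(sample))  # prints ['example-key']
```

You can then fetch each key from the Case bucket with your cloud provider’s storage tools.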

If there’s no Transcript, use your own logs. Either way, [respond to the Safety Case](https://platform.claude.com/docs/en/manage-claude/enterprise-frontier-safeguards/flagged-cases#respond-to-a-case) within its 7-day window.
