---
title: Use a customer-managed key
url: https://platform.claude.com/docs/en/manage-claude/enterprise-frontier-safeguards/customer-managed-keys
description: Encrypt your data using a key you hold in your own key management service.
---

<Warning>
  Enterprise Frontier Safeguards is in beta. It’s available under your agreement with Anthropic, such as the Internal use only terms, the [Commercial Terms of Service](https://www.anthropic.com/legal/commercial-terms), and the [Service Specific Terms](https://www.anthropic.com/legal/service-specific-terms).
</Warning>

With a customer-managed key (CMEK), Anthropic encrypts your data using a key that you hold in your own key management service: AWS KMS, Google Cloud KMS, or Azure Key Vault. Within about an hour after you [disable your key](https://platform.claude.com/docs/en/manage-claude/enterprise-frontier-safeguards/customer-managed-keys#revoke-your-key), Anthropic can no longer decrypt the data it protects.

You get access to customer-managed keys through [Enterprise Frontier Safeguards](https://platform.claude.com/docs/en/manage-claude/enterprise-frontier-safeguards/overview) (EFS) or [Enterprise Data Controls](https://platform.claude.com/docs/en/manage-claude/enterprise-frontier-safeguards/overview#enterprise-data-controls). Then, in the Claude Console, you attach your key to each [workspace](https://platform.claude.com/docs/en/manage-claude/workspaces) that uses it.

## Before you attach a key

You need to be an Organization Admin to attach keys.

Your organization also needs access to customer-managed keys. To get access with EFS, follow the “Get access” section of [Set up Enterprise Frontier Safeguards on Claude Platform](https://platform.claude.com/docs/en/manage-claude/enterprise-frontier-safeguards/setup-console#get-access). To get access without EFS, contact your Anthropic account team, as [Who can use CMEK](https://platform.claude.com/docs/en/manage-claude/cmek#availability) describes. You can also [apply for Enterprise Data Controls](https://platform.claude.com/docs/en/manage-claude/enterprise-frontier-safeguards/apply).

Attaching a key to a workspace can turn on [Access Transparency](https://platform.claude.com/docs/en/manage-claude/access-transparency#access-transparency-with-customer-managed-keys) for that workspace. You can’t turn Access Transparency off.

A key turns off some features, and [attaching a key is permanent](https://platform.claude.com/docs/en/manage-claude/enterprise-frontier-safeguards/customer-managed-keys#attach-a-customer-managed-key), so Anthropic recommends reading these parts of the customer-managed encryption keys guide first:

* [What changes with a key](https://platform.claude.com/docs/en/manage-claude/cmek-coverage-claude-platform#turned-off-or-changed): the features a key turns off.
* [What a key covers](https://platform.claude.com/docs/en/manage-claude/cmek-coverage-claude-platform#encrypted-with-your-key): what your key encrypts.
* [What revoking a key means](https://platform.claude.com/docs/en/manage-claude/cmek-key-lifecycle#what-each-action-does): what revoking or disabling your key does. Deleting your key can’t be undone.

### If you use customer-owned storage

A workspace that uses both customer-owned storage and a customer-managed key has two separate keys:

| Key | Where it’s created | What it does |
| ----- | ----- | ----- |
| Your bucket’s key | With your bucket, when you [create the bucket and roles](https://platform.claude.com/docs/en/manage-claude/enterprise-frontier-safeguards/external-storage#create-the-bucket-and-roles) | Encrypts your bucket. |
| Your customer-managed key | In your key management service, following the guides later on this page | Encrypts your data. It’s the key you attach to a workspace. |

Don’t use the same key for both. Which keys encrypt what’s in your bucket depends on the type of data:

* **Sealed Safety Data:** Anthropic encrypts the content under your customer-managed key before writing it to your bucket, and your storage service encrypts the stored object again under your bucket’s key. Once your customer-managed key stops working, Anthropic can’t decrypt that stored content, even if your bucket’s key still works.
* **Transcripts and Safety Cases:** Only your bucket’s key encrypts them.
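
The layering can be sketched as a small model that shows which data stays decryptable when one key stops working. All names in it are hypothetical, and it considers only the two keys, ignoring bucket permissions and other access controls.

```python
# Illustrative model only: these names are hypothetical, not an Anthropic API.
CMEK = "customer-managed key"
BUCKET_KEY = "bucket key"

# Keys that encrypt each data type in your bucket, innermost layer first.
ENCRYPTION_LAYERS = {
    "sealed_safety_data": [CMEK, BUCKET_KEY],
    "transcripts": [BUCKET_KEY],
    "safety_cases": [BUCKET_KEY],
}


def can_decrypt(data_type: str, working_keys: set[str]) -> bool:
    """Return True only if the key for every encryption layer still works."""
    return all(key in working_keys for key in ENCRYPTION_LAYERS[data_type])


# The customer-managed key is disabled, but the bucket key still works.
for data_type in ENCRYPTION_LAYERS:
    print(data_type, can_decrypt(data_type, {BUCKET_KEY}))
# sealed_safety_data False
# transcripts True
# safety_cases True
```

In this model, disabling your customer-managed key affects only Sealed Safety Data in the bucket, because Transcripts and Safety Cases depend on your bucket’s key alone.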

## Attach a customer-managed key

<Warning>
  Attaching a key is permanent. You can’t detach the key or swap it for a different one, but you can rotate the key material within the same key. On Claude Platform, the workspace can’t switch to **Legacy ZDR**, and you need to create a new workspace to use a different key.
</Warning>

<Steps>
  <Step title="Create and register your key">
    Follow the guide for your key management service to create your key and register it with Anthropic, then come back here to attach it.

    * [AWS KMS](https://platform.claude.com/docs/en/manage-claude/cmek-aws-kms)
    * [Google Cloud KMS](https://platform.claude.com/docs/en/manage-claude/cmek-google-cloud-kms)
    * [Azure Key Vault](https://platform.claude.com/docs/en/manage-claude/cmek-azure-key-vault)
  </Step>

  <Step title="Attach your key">
    Attach your key before the workspace serves traffic. On a workspace that already serves traffic, the key can take up to a day to take effect.

    If the workspace will use customer-owned storage, first [connect a storage destination](https://platform.claude.com/docs/en/manage-claude/enterprise-frontier-safeguards/external-storage) to your organization under **Storage destinations**. If the workspace uses EFS, follow the steps in [Set up Enterprise Frontier Safeguards on Claude Platform](https://platform.claude.com/docs/en/manage-claude/enterprise-frontier-safeguards/setup-console).

    To attach your key, follow these steps for each workspace that will use it:

    1. Go to the [Data retention](https://platform.claude.com/data-controls/retention) page in the Claude Console and select the workspace at the top.
    2. Select your key under **Encryption key** and save.

    If the workspace uses Anthropic-managed storage, there’s nothing more to do.

    To set up a key on Claude Platform on AWS, follow the steps in [Set up CMEK on Claude Platform on AWS](https://platform.claude.com/docs/en/manage-claude/cmek-claude-platform-on-aws).

    To set up a key on Claude Models on Google Cloud (Anthropic managed), [open the Claude Console](https://platform.claude.com/docs/en/manage-claude/enterprise-frontier-safeguards/setup-claude-models-on-google-cloud-anthropic-managed#before-you-begin) from the Google Cloud console. Then, follow the steps for your own key in [Add cloud resources](https://platform.claude.com/docs/en/manage-claude/enterprise-frontier-safeguards/setup-claude-models-on-google-cloud-anthropic-managed#add-cloud-resources). You need the `roles/claude.admin` role instead of Organization Admin, and you don’t need a bucket to use a key.
  </Step>
</Steps>
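
Because attaching a key is permanent, it can help to check the key first. The following is a minimal sketch, assuming AWS KMS and a `boto3` KMS client. The `preflight_check` helper and its set of checks are hypothetical, and they don’t replace the requirements in the guide for your key management service.

```python
from typing import Any, Optional


# Hypothetical helper. Assumes `kms` is a boto3 KMS client.
def preflight_check(
    kms: Any, cmek_id: str, bucket_key_id: Optional[str] = None
) -> list[str]:
    """Return problems to fix before attaching the key (empty if none found)."""
    problems = []
    metadata = kms.describe_key(KeyId=cmek_id)["KeyMetadata"]

    if metadata["KeyState"] != "Enabled":
        problems.append(f"key state is {metadata['KeyState']}, not Enabled")

    # AWS reports "CUSTOMER" for keys you manage and "AWS" for AWS managed keys.
    if metadata["KeyManager"] != "CUSTOMER":
        problems.append("key is not customer managed")

    if bucket_key_id is not None:
        # Compare ARNs so an alias and a key ID for the same key still match.
        bucket_metadata = kms.describe_key(KeyId=bucket_key_id)["KeyMetadata"]
        if bucket_metadata["Arn"] == metadata["Arn"]:
            problems.append("key is the same as the bucket key")

    return problems
```

To run it, pass `boto3.client("kms")` and your key’s ID or ARN. Pass your bucket’s key as well if the workspace uses customer-owned storage.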

## Revoke your key

On Claude Platform, once your key has [taken effect](https://platform.claude.com/docs/en/manage-claude/cmek-how-it-works#when-your-key-takes-effect), requests to the workspace can keep succeeding for up to an hour after you revoke or disable it, and then they start failing. Within about an hour after you disable your key, Anthropic can no longer decrypt the data it protects. A small set of records [stays outside your key](https://platform.claude.com/docs/en/manage-claude/cmek-data-retention#limited-preservation-outside-your-key). Revoking or disabling your key doesn’t delete data or undo reads that have already happened.

Before you revoke your key, read [what revoking means and what can’t be undone](https://platform.claude.com/docs/en/manage-claude/cmek-key-lifecycle#what-each-action-does). For what happens to your requests and who’s told, see [If your key stops working](https://platform.claude.com/docs/en/manage-claude/enterprise-frontier-safeguards/customer-managed-keys#if-your-key-stops-working).
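
As a minimal sketch, assuming AWS KMS and a `boto3` KMS client, disabling and re-enabling a key could look like this. The `disable_cmek` and `reenable_cmek` helpers are hypothetical, and the returned time is only an estimate based on the one-hour window.

```python
from datetime import datetime, timedelta, timezone
from typing import Any

# Requests can keep succeeding for up to about this long after disabling.
EFFECT_WINDOW = timedelta(hours=1)


# Hypothetical helpers. Both assume `kms` is a boto3 KMS client and `key_id`
# is a key ID or key ARN.
def disable_cmek(kms: Any, key_id: str) -> datetime:
    """Disable the key and return roughly when requests should be failing."""
    kms.disable_key(KeyId=key_id)
    return datetime.now(timezone.utc) + EFFECT_WINDOW


def reenable_cmek(kms: Any, key_id: str) -> None:
    """Re-enable the key. Requests that failed meanwhile aren't retried."""
    kms.enable_key(KeyId=key_id)
```

The sketch disables the key rather than scheduling its deletion, because you can re-enable a disabled key but can’t recover a deleted one.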

## If your key stops working

The following table shows what happens on Claude Platform when a workspace can’t use your key, and what to do about it.

| Event | Requests | Your data | Who’s told | What to do |
| ----- | ----- | ----- | ----- | ----- |
| Your key is revoked or disabled | If your key has taken effect, requests can keep succeeding for up to an hour. After that, requests to the workspace fail. | Once your key stops working, Anthropic can’t decrypt what your key protects until you re-enable your key or restore Anthropic’s access to the key. You can’t undo deleting your key. | Anthropic usually emails the members of your organization who can manage encryption keys. On Claude Models on Google Cloud (Anthropic managed) and Claude Platform on AWS, Anthropic instead usually emails the person who completed your organization’s setup. | Re-enable your key, or restore Anthropic’s access to it. Requests that failed in the meantime aren’t retried, and retention periods keep running. See [what comes back when you re-enable a key](https://platform.claude.com/docs/en/manage-claude/cmek-key-lifecycle#restore-access). |
| Your key management service can’t be reached | Requests can keep succeeding for up to an hour. After that, requests to the workspace fail. On the Messages API, they return a [503 error with the code `cmek_key_unreachable`](https://platform.claude.com/docs/en/manage-claude/cmek-key-lifecycle#unreachable-key), and you can retry them. The Message Batches API retries them for you until your key is available or the batch expires. | What’s already stored is unchanged. Once your key stops working, Anthropic can’t decrypt what your key protects until your key management service can be reached again. Records Anthropic can’t encrypt during the outage aren’t kept. | No one. | Restore access to your key management service. |

If the workspace also uses customer-owned storage, see [If your bucket stops working](https://platform.claude.com/docs/en/manage-claude/enterprise-frontier-safeguards/external-storage-manage#if-your-bucket-stops-working).
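
Because you can retry Messages API requests that fail with `cmek_key_unreachable`, a client might retry only that error with exponential backoff. The following is a minimal sketch: `Result`, `send`, and the retry limits are hypothetical, and it assumes your own code extracts the HTTP status and error code from each response.

```python
import time
from dataclasses import dataclass
from typing import Callable, Optional


# Hypothetical wrapper: fill it in from your HTTP response.
@dataclass
class Result:
    status: int
    error_code: Optional[str] = None


def is_key_unreachable(result: Result) -> bool:
    """Match the 503 returned when the key management service is unreachable."""
    return result.status == 503 and result.error_code == "cmek_key_unreachable"


def send_with_retry(
    send: Callable[[], Result],
    max_retries: int = 5,  # Assumed limit; tune it for your workload.
    base_delay: float = 1.0,
    max_delay: float = 60.0,
    sleep: Callable[[float], None] = time.sleep,
) -> Result:
    """Call send, retrying only while the key is unreachable."""
    result = send()
    for attempt in range(max_retries):
        if not is_key_unreachable(result):
            break
        # Double the wait after each failure, up to max_delay seconds.
        sleep(min(base_delay * 2**attempt, max_delay))
        result = send()
    return result
```

Because no one is notified about this event, consider alerting your own team when the last result is still `cmek_key_unreachable`.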

## Rotate or replace your key

You can rotate the key material within the same key without changing anything in the Claude Console.
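
For example, here’s a minimal sketch that turns on automatic rotation, assuming AWS KMS, a `boto3` KMS client, and a symmetric key that supports automatic rotation. The `ensure_rotation` helper is hypothetical.

```python
from typing import Any


# Hypothetical helper. Assumes `kms` is a boto3 KMS client and `key_id` is a
# key ID or key ARN for a key that supports automatic rotation.
def ensure_rotation(kms: Any, key_id: str) -> bool:
    """Turn on automatic rotation if it's off. Return True if it was changed."""
    status = kms.get_key_rotation_status(KeyId=key_id)
    if status["KeyRotationEnabled"]:
        return False
    # Rotation changes the key material, not the key ID or ARN.
    kms.enable_key_rotation(KeyId=key_id)
    return True
```

Since the key’s ID and ARN stay the same after rotation, the workspace still points to the key you attached.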

Because [attaching a key is permanent](https://platform.claude.com/docs/en/manage-claude/enterprise-frontier-safeguards/customer-managed-keys#attach-a-customer-managed-key), you can’t replace the key on an existing workspace. To use a different key on Claude Platform, create a new workspace with the new key and move your traffic to it.

## Next steps

<CardGroup cols={2}>
  <Card title="Set up Enterprise Frontier Safeguards on Claude Platform" icon="settings" href="https://platform.claude.com/docs/en/manage-claude/enterprise-frontier-safeguards/setup-console">
    For a workspace on EFS, attach your key, then check your setup.
  </Card>

  <Card title="Set up customer-owned storage" icon="database" href="https://platform.claude.com/docs/en/manage-claude/enterprise-frontier-safeguards/external-storage">
    Keep your Sealed Safety Data in storage in your own cloud account.
  </Card>

  <Card title="Customer-managed encryption keys" icon="book" href="https://platform.claude.com/docs/en/manage-claude/cmek">
    What a key covers, what it turns off, and what revoking it means.
  </Card>
</CardGroup>
